Beta · Jul 16, 2026

Approve 1Password sign-ins for Claude's browser tasks

In beta on Mac, Claude can now use logins stored in 1Password to finish browser tasks that need a sign-in, without seeing the password.

Product: Claude
[Image: Claude desktop banner reading "Claude needs credentials to continue," with "Connect 1Password"]

Claude can now sign in with your 1Password logins during browser tasks, so a task doesn't stall at a login screen.

When Claude reaches a login, 1Password shows which item Claude requested, and you approve, swap, or deny it with biometrics. 1Password fills the login or one-time code outside Claude's view, and access ends when the task does.
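
The approval flow can be pictured with a minimal sketch, assuming a simplified model in which the requester names an item, you decide, and the secret goes straight to the page. Every name here (SignInBroker, ask_user, fill, the sample items and passwords) is hypothetical; this is not the Claude or 1Password API, and the biometric prompt is reduced to a plain callback.

```python
from typing import Callable, Dict, List, Optional


class SignInBroker:
    """Hypothetical model of the password manager's role during one task."""

    def __init__(
        self,
        vault: Dict[str, str],
        ask_user: Callable[[str], Optional[str]],
        fill: Callable[[str], None],
    ) -> None:
        self._vault = vault        # item name -> secret (made-up data)
        self._ask_user = ask_user  # stands in for the biometric prompt
        self._fill = fill          # stands in for filling the login form
        self._active = True        # access is scoped to the running task

    def request_sign_in(self, item: str) -> bool:
        """Return only whether a fill happened, never the secret itself."""
        if not self._active:
            return False
        # Same name = approve, another name = swap, None = deny.
        chosen = self._ask_user(item)
        if chosen is None or chosen not in self._vault:
            return False
        self._fill(self._vault[chosen])
        return True

    def end_task(self) -> None:
        """Revoke access once the task is over."""
        self._active = False


# Hypothetical run: "work" is requested and the user swaps in "personal".
page: List[str] = []
broker = SignInBroker(
    vault={"work": "pw-1", "personal": "pw-2"},
    ask_user=lambda item: "personal",
    fill=page.append,
)
during_task = broker.request_sign_in("work")  # True; page now holds "pw-2"
broker.end_task()
after_task = broker.request_sign_in("work")   # False; nothing more is filled
```

In this sketch the requester gets back only a yes or no, which is one simple way to model keeping the password out of its view. It shows the order of steps, not real isolation, since everything here runs in a single process.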

The integration is in beta in Claude Desktop on macOS, with Claude in Chrome, for Pro, Max, Team, and Enterprise plans. To use it, install and set up the required apps and extensions, then connect 1Password in Settings > Connectors. On Team and Enterprise plans, an Owner or Primary Owner must turn it on first.
