Admin API now returns Claude Academy enrollments

Through the Admin API, eligible Claude Enterprise organizations can now read their current members' Claude Academy enrollments, status, and completion dates for courses that count toward the organization.

Product: Claude
Department: IT and admins
Account type: Enterprise
Diagram: Claude Academy enrollments flow through the read-only Admin API into your own systems

The Admin API now has a read-only endpoint, GET /v1/organizations/academy/enrollments, that lets your organization's own software read nearly the same enrollment records that people with analytics access can already see and download on Claude Academy's Org reports page. To start, your organization's primary owner creates an Admin API key with the new read:academy permission.
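Here is a minimal sketch of how your software might call the endpoint. The method, the path, and the read:academy permission come from this update, and the function names are hypothetical.

```python
import json
import urllib.request

BASE_URL = "https://api.anthropic.com"
# The path comes from this update.
ENROLLMENTS_PATH = "/v1/organizations/academy/enrollments"


def build_enrollments_request(api_key: str) -> urllib.request.Request:
    """Hypothetical helper: build the read-only GET request without sending it."""
    return urllib.request.Request(
        BASE_URL + ENROLLMENTS_PATH,
        headers={
            # The key needs the read:academy permission.
            "x-api-key": api_key,
            "anthropic-version": "2026-10-21",
        },
        method="GET",
    )


def fetch_enrollments(api_key: str):
    """Hypothetical helper: send one request and decode the JSON body."""
    request = build_enrollments_request(api_key)
    with urllib.request.urlopen(request, timeout=30) as response:
        return json.load(response)
```

The sketch sends a single request and takes the key as an argument, so you can load it from a secret store instead of writing it into your code. If the endpoint splits results across pages, you would need to add that handling.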

The endpoint is generally available on Enterprise plans. The key doesn't expire and isn't tied to a person, so your systems can read these records without anyone signed in. Each record also shows when it last changed, which can tell you when someone started or withdrew from a course.
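One way a scheduled job could use that last-changed time is to keep only the records that changed since its previous run. This is a sketch: the field names (actor.user_id, status.type, updated_at), the status values, and the RFC 3339 timestamp format follow the API reference, while the function names and the sample records are hypothetical, and the samples show only some of a record's fields.

```python
from datetime import datetime, timezone


def parse_time(value: str) -> datetime:
    """Parse an RFC 3339 timestamp, treating a Z suffix as UTC."""
    return datetime.fromisoformat(value.replace("Z", "+00:00"))


def changed_since(records: list, last_sync: datetime) -> list:
    """Hypothetical helper: records changed after last_sync, oldest first."""
    # "updated_at" is the last-changed field.
    changed = [r for r in records if parse_time(r["updated_at"]) > last_sync]
    return sorted(changed, key=lambda r: parse_time(r["updated_at"]))


# Made-up sample records that show only some of an enrollment's fields.
sample = [
    {"actor": {"type": "user_actor", "user_id": "user_a"}, "status": {"type": "withdrawn"}, "updated_at": "2026-12-18T09:00:00Z"},
    {"actor": {"type": "user_actor", "user_id": "user_b"}, "status": {"type": "completed", "completed_at": "2026-12-01T12:00:00Z"}, "updated_at": "2026-12-01T12:00:00Z"},
    {"actor": {"type": "user_actor", "user_id": "user_c"}, "status": {"type": "in_progress"}, "updated_at": "2026-12-16T15:30:00Z"},
]
last_sync = datetime(2026, 12, 14, tzinfo=timezone.utc)

for record in changed_since(sample, last_sync):
    if record["actor"]["type"] == "user_actor":
        print(record["actor"]["user_id"], record["status"]["type"], record["updated_at"])
```

The timestamp tells you when a record changed, not what it looked like before. To see the kind of change, you would compare the record's status with the copy your system saved on the previous run.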

Earlier updates

Dec 19, 2026

Also shipped this week: December 14–18

Developers can now use the keyboard to select text and open links in Claude Code's fullscreen mode and bring back older messages in VS Code. Admins can now set up company sign-in for Claude Code through their LLM gateway.

Dec 18, 2026