Dec 10, 2026

Accept artifact invites with your existing Claude account

You can now accept an artifact invite with your existing Claude account, even if the invite was sent to an email address you don't use with Claude.

Product: Claude
Feature: Artifacts
Account type: Individual

If you're invited to an artifact at an email address you don't use with Claude, you can now accept with your existing Claude account: just open the invite while signed in to that account. Previously, you needed a Claude account that used the invited email address.

This works for invites to artifacts whose owner is on a Pro, Max, or Ultra plan. Company domain restrictions still apply.
