Access Transparency is now available

Eligible organizations can now request Access Transparency, which records an event when Anthropic personnel read retained Claude Messages API and Claude Code content.

Department: Security, Legal
Account type: API

Access Transparency adds an anthropic_access event to your Compliance API Activity Feed each time Anthropic personnel read your retained Messages API or Claude Code content. Each event shows when the access happened, which department accessed the content, and why.
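
As a minimal sketch, a security team might pull these events out of feed entries it has already fetched and list the when, department, and why of each one. The event name anthropic_access comes from this announcement, and the field names (type, accessed_at, accessor_department, reason_code) come from the Access Transparency documentation. The summarize_access helper and the sample values are hypothetical.

```python
from typing import Any


def summarize_access(events: list[dict[str, Any]]) -> list[str]:
    """Hypothetical helper: one summary line per access event, oldest first."""
    access = [e for e in events if e.get("type") == "anthropic_access"]
    # accessed_at is an RFC 3339 string. When the timestamps share one UTC
    # format, sorting them as strings also sorts them chronologically.
    access.sort(key=lambda e: e["accessed_at"])
    return [
        f"{e['accessed_at']} | {e['accessor_department']} | {e['reason_code']}"
        for e in access
    ]


# Placeholder entries for illustration only, not real feed data.
sample_feed = [
    {"type": "anthropic_access", "accessed_at": "2026-06-05T14:00:00Z",
     "accessor_department": "example_dept_b", "reason_code": "example_reason_b"},
    {"type": "other_event", "created_at": "2026-06-04T10:00:00Z"},
    {"type": "anthropic_access", "accessed_at": "2026-06-03T09:30:00Z",
     "accessor_department": "example_dept_a", "reason_code": "example_reason_a"},
]

for line in summarize_access(sample_feed):
    print(line)
```

Filtering on the event type first means entries of other types, which may not carry the same fields, are skipped before any of those fields are read.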

Events arrive within 2 business days and cover access by people, not automated processing. Access Transparency is available to eligible customers on the Claude API and Claude Platform on AWS, and your Anthropic account representative can set up a request.
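
Because of the 2-business-day window, a review of a given day may be incomplete until that window closes. The sketch below estimates the latest expected arrival date, assuming the window counts from the day of access, business days run Monday through Friday, and holidays are ignored. The latest_arrival helper is hypothetical.

```python
from datetime import date, timedelta


def latest_arrival(access_day: date, business_days: int = 2) -> date:
    """Hypothetical helper: last expected arrival date for an access event."""
    # Assumptions: counting starts from the day of access, business days
    # are Monday to Friday, and holidays are not excluded.
    day = access_day
    remaining = business_days
    while remaining > 0:
        day += timedelta(days=1)
        if day.weekday() < 5:  # 0 = Monday through 4 = Friday
            remaining -= 1
    return day


# Access on Friday, June 5, 2026 spans a weekend.
print(latest_arrival(date(2026, 6, 5)))  # prints 2026-06-09
```

Under these assumptions, an access on a Friday may not show up until the following Tuesday, so a job that polls the feed would want to re-check recent days rather than treat them as final.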
