Dec 3, 2026

Add connectors from your terminal

On paid plans, you can now add a remote MCP server to your claude.ai account as a connector, right from your terminal in Claude Code.

Feature: Plugins
Surface: CLI
Department: Engineering

To add a remote MCP server to your claude.ai account as a connector, run claude mcp add --web with a name and the server's https:// address. Claude Code then usually opens claude.ai in your browser, or prints a link, so you can finish adding the connector there.
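
Here is a minimal sketch of how you might wrap that command in a shell function that checks for an https:// address first. The add_connector helper, the name my-server, and the example.com address are hypothetical.

```shell
# Hypothetical helper, not part of Claude Code.
# Usage: add_connector <name> <https-address>
add_connector() {
  # Reject anything that is not an https:// address.
  case "$2" in
    https://*) ;;
    *)
      echo "add_connector: the address must start with https://" >&2
      return 1
      ;;
  esac

  # The name comes first, followed by the server address.
  claude mcp add --web "$1" "$2"
}

# Example call with a hypothetical name and address:
# add_connector my-server https://mcp.example.com/mcp
```

After the function runs the command, you usually finish in claude.ai, in the browser window that opens or through the printed link.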

Because the connector lives on your account, it works in both claude.ai and Claude Code, and your Claude Code configuration stays the same.

The --web option is available in eligible setups to people signed in with claude.ai on Pro, Max, Ultra, Team, and Enterprise plans. On Team and Enterprise plans, you connect servers your organization has already added, and Owners can add others.
