Beta · Jul 14, 2026

Manage Claude Enterprise members with the Admin API

List and look up members, change roles, send invites, and manage groups through the API. In beta for all Enterprise orgs.

Product: Claude
Department: IT and admins
Account type: Enterprise

IT can now use its own systems to onboard and offboard people through the Admin API, which is in beta for every Claude Enterprise organization. The API covers:

  • Members: list them, find one by email address, change a role, or remove someone
  • Invites: send and withdraw them
  • Groups: manage groups and who belongs to them
  • Custom roles: read them
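As a rough picture of how the member and invite operations above could map onto HTTP calls, here is a minimal sketch that builds the requests without sending them. The base URL, paths, HTTP methods, the email query parameter, the JSON field names, and the x-api-key header are assumptions not stated in this announcement, and every function name is hypothetical. Check them against the Admin API reference before use.

```python
import json
from urllib.parse import quote, urlencode
from urllib.request import Request

# Assumption: base URL and every path below are illustrative, not confirmed here.
BASE_URL = "https://api.anthropic.com/v1/organizations"


def build_request(method, path, api_key, query=None, body=None):
    """Hypothetical helper: build (but do not send) an Admin API request."""
    url = BASE_URL + path
    if query:
        url += "?" + urlencode(query)
    # Assumption: authentication header.
    headers = {"x-api-key": api_key, "anthropic-version": "2026-10-21"}
    data = None
    if body is not None:
        data = json.dumps(body).encode("utf-8")
        headers["content-type"] = "application/json"
    return Request(url, data=data, headers=headers, method=method)


def find_member(api_key, email):
    # Assumption: lookup by email is a filter on the member list.
    return build_request("GET", "/users", api_key, query={"email": email})


def change_role(api_key, user_id, role):
    # Assumption: a role change is a POST with a "role" field.
    path = "/users/" + quote(user_id, safe="")
    return build_request("POST", path, api_key, body={"role": role})


def remove_member(api_key, user_id):
    # Assumption: removal is a DELETE on the member's ID.
    return build_request("DELETE", "/users/" + quote(user_id, safe=""), api_key)


def send_invite(api_key, email, role):
    # Assumption: an invite carries "email" and "role" fields.
    return build_request("POST", "/invites", api_key, body={"email": email, "role": role})


def withdraw_invite(api_key, invite_id):
    # Assumption: withdrawal is a DELETE on the invite's ID.
    return build_request("DELETE", "/invites/" + quote(invite_id, safe=""), api_key)
```

Under these assumptions, an offboarding job would send the find_member request with urllib.request.urlopen, read the member's ID from the response, and then send remove_member for that ID.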

Requests for groups and custom roles need the "anthropic-beta: ce-user-management-2026-07-13" header. Requests for members and invites need no beta header.
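One way a client might apply this rule is to choose the beta header per resource, as in the minimal sketch below. Only the header name, its value, and which resources need it come from this announcement; the resource labels and the function name are hypothetical, and authentication headers are left out.

```python
# From the announcement: the beta header name and value.
BETA_HEADER = ("anthropic-beta", "ce-user-management-2026-07-13")

# Hypothetical labels for the four resources, mapped to whether they need the header.
NEEDS_BETA = {
    "members": False,
    "invites": False,
    "groups": True,
    "custom_roles": True,
}


def beta_headers(resource):
    """Hypothetical helper: return the extra headers a request to `resource` needs."""
    if resource not in NEEDS_BETA:
        raise ValueError(f"unknown resource: {resource}")
    name, value = BETA_HEADER
    return {name: value} if NEEDS_BETA[resource] else {}


print(beta_headers("groups"))   # {'anthropic-beta': 'ce-user-management-2026-07-13'}
print(beta_headers("members"))  # {}
```

Keeping the value in a single constant leaves one place to edit if the beta identifier ever changes.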
