Beta · Aug 26, 2026

Manage your organization from the ant CLI or any SDK

The Admin API is now available in the ant CLI and the Python, TypeScript, C#, Go, Java, PHP, and Ruby SDKs.

Surface: CLI
Account type: API

You can now manage your organization from the ant CLI or from the Python, TypeScript, C#, Go, Java, PHP, and Ruby SDKs instead of writing raw requests or working by hand in the Claude Console. In the SDKs, these operations live under client.beta.organization.

In the CLI and SDKs, the Admin API covers organization info, members, invites, workspaces, API keys, rate limits, service accounts, workload identity federation, and customer-managed encryption keys.
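
This note names the namespace but not the individual methods, so one way to see what your installed SDK version exposes is to inspect client.beta.organization directly. Here is a minimal Python sketch. The helper list_admin_resources, the stand-in fake_client, and its example_a and example_b attributes are hypothetical and exist only so the snippet runs without the SDK or credentials.

```python
from types import SimpleNamespace


def list_admin_resources(client):
    """Hypothetical helper: return the sorted public attribute names
    found on client.beta.organization."""
    namespace = client.beta.organization
    # Skip private and dunder names, keeping only the public surface.
    return sorted(name for name in dir(namespace) if not name.startswith("_"))


# Hypothetical stand-in for a real SDK client. The attribute names are
# placeholders, not real Admin API resource names.
fake_client = SimpleNamespace(
    beta=SimpleNamespace(
        organization=SimpleNamespace(example_b=None, example_a=None)
    )
)

print(list_admin_resources(fake_client))  # prints ['example_a', 'example_b']
```

Passing a real client from a Python SDK version that includes this beta should list the actual names, possibly alongside general-purpose SDK helpers.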

Usage and cost reports, along with the Claude Enterprise user-management and analytics endpoints, remain curl-only for now.
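
For those endpoints you still assemble the request yourself. The sketch below builds a curl command for a usage report and prints it without sending anything. The base URL, path, query parameter names, headers, version value, and the ANTHROPIC_ADMIN_KEY environment variable match the examples in the Usage and Cost API docs. The helper name is hypothetical.

```python
import shlex
from urllib.parse import urlencode

BASE_URL = "https://api.anthropic.com"
USAGE_PATH = "/v1/organizations/usage_report/messages"
API_VERSION = "2026-10-21"


def usage_report_command(starting_at, ending_at):
    """Hypothetical helper: return a curl command string for a usage report."""
    # urlencode percent-encodes the timestamps.
    query = urlencode({"starting_at": starting_at, "ending_at": ending_at})
    url = f"{BASE_URL}{USAGE_PATH}?{query}"
    return " ".join([
        "curl", "--silent", "--show-error", "--fail",
        # Quote the URL so the shell does not interpret "?" or "&".
        shlex.quote(url),
        # Auth header. Double quotes let the shell expand the
        # variable when the command is run.
        "--header", '"x-api-key: $ANTHROPIC_ADMIN_KEY"',
        "--header", shlex.quote(f"anthropic-version: {API_VERSION}"),
    ])


command = usage_report_command("2026-08-01T00:00:00Z", "2026-08-08T00:00:00Z")
print(command)
```

Leaving the key as a shell variable keeps the secret out of the printed command, so you can log or share the output without exposing it.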
