Beta · Dec 9, 2026

Manage connector requests through the APIs

In beta, admins on Enterprise plans can now manage connector requests and list their organization's connectors with the Admin API.

Product: Claude
Account type: Enterprise

You can now use the Admin API to list your organization's connectors and connector requests, including who made each request. You can approve or deny a request and choose whether a denial also blocks the connector.

Reads accept any one of the read:connectors, read:org_audit, or read:compliance_org_data scopes. Writes need the write:connector_requests scope.
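
The scope rules can be checked on your side before you call the API. Here is a minimal sketch: the scope names come from this update, while can_read and can_write are hypothetical helpers, not part of the Admin API. It also assumes the write scope doesn't grant read access on its own, which this update doesn't state either way.

```python
# Scope names are taken from the update; the helpers below are hypothetical.
READ_SCOPES = frozenset({
    "read:connectors",
    "read:org_audit",
    "read:compliance_org_data",
})
WRITE_SCOPE = "write:connector_requests"


def can_read(granted: set[str]) -> bool:
    """Return True if at least one accepted read scope is granted."""
    # Assumption: the write scope alone does not count as read access.
    return not READ_SCOPES.isdisjoint(granted)


def can_write(granted: set[str]) -> bool:
    """Return True if the write scope is granted."""
    return WRITE_SCOPE in granted


# A hypothetical audit-only credential can read but not write.
audit_only = {"read:org_audit"}
print(can_read(audit_only), can_write(audit_only))  # True False
```

Under that assumption, a script that lists requests and then approves or denies them would need one read scope plus write:connector_requests.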

You can also set and remove connector blocks. Every change you make through the API is recorded on the compliance activity feed.
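
To show how decisions, blocks, and recorded changes fit together, here is a rough in-memory sketch that makes no API calls. The status values `pending`, `approved`, and `denied` are the Admin API's; every class, other field, and entry format is hypothetical rather than the Admin API's schema.

```python
from dataclasses import dataclass, field


@dataclass
class ConnectorRequest:
    """Hypothetical request record: which connector, and who asked for it."""
    connector: str
    requested_by: str
    status: str = "pending"  # Pending until decided, then approved or denied.


@dataclass
class Organization:
    """Hypothetical model of blocked connectors and the activity feed."""
    blocked: set[str] = field(default_factory=set)
    activity: list[str] = field(default_factory=list)

    def approve(self, request: ConnectorRequest) -> None:
        request.status = "approved"
        self.activity.append(f"approve {request.connector}")

    def deny(self, request: ConnectorRequest, block: bool = False) -> None:
        request.status = "denied"
        self.activity.append(f"deny {request.connector}")
        if block:
            self.blocked.add(request.connector)

    def set_block(self, connector: str) -> None:
        self.blocked.add(connector)
        self.activity.append(f"block {connector}")

    def remove_block(self, connector: str) -> None:
        self.blocked.discard(connector)
        self.activity.append(f"unblock {connector}")


# Deny a hypothetical request with a block, then lift the block.
org = Organization()
request = ConnectorRequest("example-connector", "user@example.com")
org.deny(request, block=True)
org.remove_block("example-connector")
print(request.status, "example-connector" in org.blocked)  # denied False
```

The sketch keeps blocks separate from request status, so a denial doesn't block a connector unless you ask it to.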

The connector endpoints are in beta on Enterprise plans. HIPAA organizations aren't included.
