Oct 22, 2026

Agent Skills moves to the Agentic AI Foundation

We donated the open standard to the foundation, which operates under the Linux Foundation.

Feature: Plugins
Department: Engineering

We've donated Agent Skills, the open standard that gives agents specialized knowledge and workflows, to the Agentic AI Foundation. The foundation operates under the Linux Foundation and is also home to the Model Context Protocol. Because the standard is open, a skill you write for one agent isn't tied to one vendor.

A skill is a folder with a SKILL.md file that teaches an agent a task, along with any scripts or reference material it needs.
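
To show what that can look like on disk, here's a minimal sketch that builds a skill folder and lists its files. Only the folder and the SKILL.md file come from the description above. The skill name (release-notes), the helper functions, and the two supporting files are hypothetical. The scripts/ and references/ subfolders and the name and description frontmatter fields are our assumptions, so check the standard for the exact requirements.

```python
import tempfile
from pathlib import Path

# Assumption: SKILL.md opens with YAML frontmatter (name, description),
# followed by instructions. The "release-notes" skill is hypothetical.
SKILL_MD = """\
---
name: release-notes
description: Drafts release notes from a list of merged changes.
---

1. Read references/style.md for the house style.
2. Pipe the changes, one per line, into scripts/format_changes.py.
3. Edit the bulleted output to match the house style.
"""

# Hypothetical script: prefixes each line of standard input with a bullet.
SCRIPT = """\
import sys

for line in sys.stdin:
    print("- " + line.strip())
"""


def create_skill(parent: Path) -> Path:
    """Hypothetical helper: write the example skill under parent and return its folder."""
    skill = parent / "release-notes"
    # Assumed subfolder names for scripts and reference material.
    (skill / "scripts").mkdir(parents=True)
    (skill / "references").mkdir()
    (skill / "SKILL.md").write_text(SKILL_MD, encoding="utf-8")
    (skill / "scripts" / "format_changes.py").write_text(SCRIPT, encoding="utf-8")
    (skill / "references" / "style.md").write_text("Use short sentences.\n", encoding="utf-8")
    return skill


def list_files(skill: Path) -> list:
    """Hypothetical helper: return the sorted relative paths of the skill's files."""
    return sorted(p.relative_to(skill).as_posix() for p in skill.rglob("*") if p.is_file())


# Build the skill in a temporary directory that is removed afterward.
with tempfile.TemporaryDirectory() as tmp:
    files = list_files(create_skill(Path(tmp)))

print("\n".join(files))
# SKILL.md
# references/style.md
# scripts/format_changes.py
```

In this sketch, SKILL.md points to its supporting files by relative path, so the folder can be copied elsewhere as one unit.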
