Dec 19, 2026

Also shipped this week: December 14–18

Developers can now select text and open links with the keyboard in Claude Code's fullscreen mode and bring back older messages in VS Code. Admins can set up company sign-in for Claude Code through their LLM gateway.

For developers

  • Select text and open links in fullscreen mode. In Claude Code's fullscreen mode, press Shift+Left at an empty prompt to get a cursor for selecting text, and press Ctrl+] to open the link under the cursor.
  • Add a note to a permission prompt. In Claude Code's screen reader mode, you can now add a note when you answer a permission prompt: select an option, then press Tab.
  • Copy your session to Claude Desktop. If you sign in to Claude Code with an API key or a Console account, you can now type /desktop to copy your session to Claude Desktop. The command asks before it copies anything.
  • Bring back older messages in VS Code. In Claude Code for VS Code, when you reopen a compacted session or work in a very long one, you can now use "Show older messages" to bring back earlier messages.
  • Find missing sessions in Claude Desktop. On the Claude Desktop page that lists all your Code sessions, you can now use "Find missing sessions" to bring back sessions on your computer that disappeared from the list.
  • Move an SSH or WSL session to another folder. In Claude Desktop, you can now use "Change folder…" or /cd to move an SSH or WSL (Windows Subsystem for Linux) session to another folder, as long as the session has no worktree.
  • Review a branch and its stack in one run. In Claude Code, you can now run /code-review --stack to review a branch together with the branches it's stacked on, with findings grouped by branch. Add --comment to send each finding to its own branch's pull request.
  • See each repository in its own tab. In Claude Code, /diff now has a tab for each of your session's repositories, such as one added with /add-dir. It also works in sessions started in a folder that holds several repositories.
  • Set effort in a Slack thread. With Claude Tag in Slack, you can now mention Claude with !effort and a level, such as !effort xhigh, to set how hard Claude works in that thread.
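
To picture what /code-review --stack --comment does with its results, here is a minimal sketch of grouping findings by branch and routing each one to that branch's pull request. It is not Claude Code's implementation: the Finding type, both helper functions, the branch names, the messages, and the pull request numbers are all hypothetical.

```python
from dataclasses import dataclass


@dataclass(frozen=True)
class Finding:
    """Hypothetical shape of one review finding."""
    branch: str
    message: str


def group_by_branch(stack, findings):
    """Hypothetical helper: collect messages per branch, in stack order."""
    groups = {branch: [] for branch in stack}
    for finding in findings:
        groups[finding.branch].append(finding.message)
    return groups


def plan_comments(groups, pr_for_branch):
    """Hypothetical helper: pair each message with its branch's pull request."""
    return [
        (pr_for_branch[branch], message)
        for branch, messages in groups.items()
        for message in messages
    ]


# Hypothetical stack: add-api is stacked on add-schema.
stack = ["add-schema", "add-api"]
findings = [
    Finding("add-api", "unchecked input"),
    Finding("add-schema", "missing index"),
]
# Hypothetical pull request numbers.
pr_for_branch = {"add-schema": 101, "add-api": 102}

groups = group_by_branch(stack, findings)
comments = plan_comments(groups, pr_for_branch)
print(comments)  # [(101, 'missing index'), (102, 'unchecked input')]
```

Seeding the groups from the stack keeps the output in stack order and leaves an empty entry for any branch with no findings.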

For admins

  • Let people sign in through your identity provider. If your organization runs Claude Code through its own LLM gateway, you can now set up company sign-in through device management, so people sign in through your identity provider without an apiKeyHelper script.
  • Keep new sessions in shared cloud environments. On Team and Enterprise plans, Owners can now turn off personal cloud environments in Claude Code on the web, so members can start new sessions only in environments shared with the organization.
  • Move people to a vetted copy of a plugin. With the pluginRedirects managed setting in Claude Code, you can now move people from a plugin to a vetted copy in a marketplace your organization manages. The move keeps the plugin's enabled state and non-secret options.
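
The effect of a plugin redirect can be sketched as below: people move from the plugin to its vetted copy, its enabled state and non-secret options carry over, and secret options do not. This models the behavior only and does not show the real pluginRedirects format. The dictionaries, the apply_redirects helper, the plugin names, and the explicit set of secret option names are all hypothetical.

```python
def apply_redirects(installed, redirects, secret_options):
    """Hypothetical helper: return a new plugin table with redirects applied."""
    result = {}
    for name, plugin in installed.items():
        if name not in redirects:
            # Plugins without a redirect are left untouched.
            result[name] = plugin
            continue
        result[redirects[name]] = {
            # The enabled state carries over to the vetted copy.
            "enabled": plugin["enabled"],
            # Only non-secret options carry over.
            "options": {
                key: value
                for key, value in plugin["options"].items()
                if key not in secret_options
            },
        }
    return result


# Hypothetical data shapes and names, not the real setting's schema.
installed = {
    "linter": {"enabled": True, "options": {"level": "strict", "token": "abc"}},
}
redirects = {"linter": "vetted-linter"}

moved = apply_redirects(installed, redirects, secret_options={"token"})
print(moved)  # {'vetted-linter': {'enabled': True, 'options': {'level': 'strict'}}}
```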

If your organization uses Claude Desktop on third-party (3P), where Claude runs through a provider you choose, like Amazon Bedrock, you can also:

  • Let sign-in continue in the browser. When people sign in to your LLM gateway or your proxy for Amazon Bedrock with Microsoft Entra ID through their operating system's account broker, you can now have sign-in continue in the browser if that broker is missing or fails.
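
As a rough sketch of that fallback order, assuming the admin's choice can be modeled as a single flag: try the broker first, and use the browser only when the broker is missing or fails. The sign_in function, BrokerError, the allow_browser flag, and the stub sign-in functions are hypothetical, not Claude Desktop's actual code or setting names.

```python
class BrokerError(Exception):
    """Hypothetical error: the account broker is missing or failed."""


def sign_in(broker, browser, allow_browser):
    """Hypothetical flow: broker and browser are callables returning a token."""
    try:
        if broker is None:
            # Treat a missing broker the same as a failing one.
            raise BrokerError("no account broker on this system")
        return broker()
    except BrokerError:
        if not allow_browser:
            # Without the fallback, the broker error ends sign-in.
            raise
        return browser()


def failing_broker():
    """Hypothetical stub for a broker that fails."""
    raise BrokerError("broker failed")


def browser_sign_in():
    """Hypothetical stub for a browser sign-in that succeeds."""
    return "browser-token"


token = sign_in(failing_broker, browser_sign_in, allow_browser=True)
print(token)  # browser-token
```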
