Dec 12, 2026

Also shipped this week: December 7–11

Developers can now pick up where they left off in Claude Code, and admins get new controls for Claude Code and Claude Desktop on third-party (3P).

For developers

  • Get back a conversation you cleared. If you clear a coding conversation in the Claude desktop app by mistake, you can now undo it, even after restarting the app.
  • Resume a stopped workflow. Workflows let Claude Code split a big job across many agents. If a workflow fails or you stop it, you can now press p in /workflows to pick it back up instead of starting over.
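
To picture the difference between resuming a workflow and starting over, here is a minimal sketch of one common approach: record each finished task and skip it on the next run. It assumes tasks run one at a time and results stay in memory. The function and task names are hypothetical, and Claude Code may handle resuming differently.

```python
from typing import Callable


def run_workflow(tasks: dict[str, Callable[[], str]], done: dict[str, str]) -> None:
    """Hypothetical helper: run each unfinished task and record its result in `done`."""
    for name, task in tasks.items():
        if name in done:
            continue  # Finished on an earlier run, so skip it.
        done[name] = task()  # Recorded only if the task returns without raising.


calls: list[str] = []  # Every task attempt, in order.


def make_task(name: str, fail_first: bool = False) -> Callable[[], str]:
    """Build a stand-in task that can fail on its first attempt."""
    def run() -> str:
        calls.append(name)
        if fail_first and calls.count(name) == 1:
            raise RuntimeError(f"{name} failed")
        return f"{name} ok"
    return run


# Assumption: made-up task names, run in sequence for simplicity.
tasks = {
    "plan": make_task("plan"),
    "edit": make_task("edit", fail_first=True),
    "test": make_task("test"),
}
done: dict[str, str] = {}

try:
    run_workflow(tasks, done)  # Stops when "edit" fails.
except RuntimeError:
    pass

run_workflow(tasks, done)  # Resume: "plan" is not repeated.
print(calls)  # ['plan', 'edit', 'edit', 'test']
```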

For admins

  • Decide what runs outside the sandbox. Claude Code's sandbox limits which files and websites Claude's commands can reach. You can now keep people from adding to the list of commands that run outside the sandbox.

If your organization uses Claude Desktop on third-party (3P), where Claude runs through a provider you choose, like Amazon Bedrock, you can also:

  • Turn off "Always allow" for changes in other apps. Connectors let Claude work in other apps, and "Always allow" lets it act there without asking. In chats and Cowork, you can stop people from choosing "Always allow" for actions that could make changes in those apps.
  • Let Microsoft 365 files through your firewall. The firewall allowlist in the Setup window now includes the hosts that serve file content to the Microsoft 365 connector. Export the allowlist again and add the new entries to your firewall or proxy rules.
  • Keep connector sign-in working. Since December 4, the headers you set for managed connectors go only to each connector's own address. If a connector's sign-in page sits at another address and needs those headers, move the page to the connector's address or exempt the page at your gateway.
  • Turn off live artifacts. These are interactive pages Claude saves on people's computers. If your organization doesn't want them there, you can stop Claude from making them.
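
For the Microsoft 365 firewall change, one way to find the new entries is to compare the hosts in your previous allowlist export with the hosts in the fresh one. This is a minimal sketch, and the function name and hosts are placeholders.

```python
def new_hosts(old_export: list[str], new_export: list[str]) -> list[str]:
    """Hypothetical helper: list hosts in the new export that the old one lacks."""
    def normalize(hosts: list[str]) -> set[str]:
        # Blank entries are skipped, case is ignored.
        return {host.strip().lower() for host in hosts if host.strip()}

    return sorted(normalize(new_export) - normalize(old_export))


# Placeholder hosts, not the real Microsoft 365 entries.
old = ["api.example.com", "login.example.com"]
new = ["api.example.com", "login.example.com", "files.example.com"]

print(new_hosts(old, new))  # ['files.example.com']
```

In practice, you would fill both lists with the hosts from your two exports and add the hosts it prints to your firewall or proxy rules.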
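
For the connector header change, this sketch shows why a sign-in page at another address stops receiving your headers. Here "address" means scheme, host, and port together: Claude Desktop sends an entry's `headers` and `headersHelper` output only to the scheme, host, and port of the entry's `url`. The functions, URLs, and header name are hypothetical.

```python
from urllib.parse import urlsplit

DEFAULT_PORTS = {"http": 80, "https": 443}


def origin(url: str) -> tuple:
    """An address is the (scheme, host, port) of a URL."""
    parts = urlsplit(url)
    return parts.scheme, parts.hostname, parts.port or DEFAULT_PORTS.get(parts.scheme)


def headers_for(request_url: str, connector_url: str, headers: dict[str, str]) -> dict[str, str]:
    """Hypothetical helper: attach the headers only at the connector's own address."""
    if origin(request_url) == origin(connector_url):
        return dict(headers)
    return {}


# Placeholder URLs and header.
connector = "https://connector.example.com/api"
managed = {"X-Gateway-Key": "placeholder"}

# Same scheme, host, and port as the connector: the headers are sent.
print(headers_for("https://connector.example.com/login", connector, managed))
# Different host: no headers are sent.
print(headers_for("https://login.example.com/authorize", connector, managed))  # {}
```

The second request reaches your gateway without the headers, so the sign-in page needs either the connector's address or an exemption.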
