Beta | May 7, 2026

Claude Enterprise Analytics API now reports cost

Admins of Claude Enterprise organizations on consumption plans can now pull token usage and USD cost through four new Analytics API endpoints, in public beta.

Product: Claude
Account type: Enterprise

The Claude Enterprise Analytics API now returns token usage and USD cost, so you can track spend programmatically instead of relying only on dashboards, CSV exports, and the monthly bill. Feed the data into chargeback, your own BI tools, or invoice reconciliation.
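
As a rough sketch of chargeback and invoice reconciliation, the code below rolls per-user cost up into team totals and compares the sum with an invoice amount. The rows, the team mapping, both helper functions, and all amounts are the example's own and do not show the API's response format.

```python
from collections import defaultdict
from decimal import Decimal


def chargeback(rows, team_of):
    """Hypothetical helper: sum per-user USD cost into per-team totals."""
    totals = defaultdict(Decimal)
    for row in rows:
        # Users missing from the mapping are grouped under "unassigned".
        team = team_of.get(row["user"], "unassigned")
        totals[team] += Decimal(row["cost_usd"])
    return dict(totals)


def reconcile(totals, invoice_usd):
    """Hypothetical helper: return the invoice amount minus reported cost."""
    return Decimal(invoice_usd) - sum(totals.values(), Decimal(0))


# Made-up rows in the example's own layout.
rows = [
    {"user": "ana", "cost_usd": "120.50"},
    {"user": "ben", "cost_usd": "79.25"},
    {"user": "cy", "cost_usd": "10.00"},
]
team_of = {"ana": "eng", "ben": "eng"}  # made-up mapping from your own directory

totals = chargeback(rows, team_of)
gap = reconcile(totals, "209.75")  # made-up invoice amount
print(totals, gap)
```

Using Decimal rather than float avoids binary rounding drift, so a nonzero gap reflects the inputs rather than the arithmetic.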

user_usage_report and user_cost_report break down tokens and cost by user, while usage_report and cost_report show totals over time. The endpoints are in beta for Claude Enterprise organizations on consumption plans. On seat-based plans, cost data covers only extra usage.
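
The four endpoints can be read as a two-by-two grid of breakdown and metric. This minimal sketch assumes, going by the names, that the usage reports return tokens and the cost reports return USD; the labels and the pick_report helper are hypothetical.

```python
# Assumed pairing: usage reports return tokens, cost reports return USD.
# The breakdown and metric labels are hypothetical, not API parameters.
REPORTS = {
    ("by_user", "tokens"): "user_usage_report",
    ("by_user", "cost"): "user_cost_report",
    ("over_time", "tokens"): "usage_report",
    ("over_time", "cost"): "cost_report",
}


def pick_report(breakdown, metric):
    """Hypothetical helper: return the endpoint name for a breakdown and metric."""
    try:
        return REPORTS[(breakdown, metric)]
    except KeyError:
        raise ValueError(f"no report for {breakdown!r}, {metric!r}") from None


print(pick_report("by_user", "cost"))  # user_cost_report
```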

To start, the Primary Owner turns on access at claude.ai/admin-settings/api-access and creates a key with the read:analytics scope.
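
Once the key exists, a call might be assembled along these lines. This sketch only builds the request and does not send it. The CLAUDE_ANALYTICS_KEY variable and the build_request helper are this example's own names.

```python
import os
from urllib.request import Request

BASE_URL = "https://api.anthropic.com/v1/organizations/analytics"


def build_request(report, api_key):
    """Hypothetical helper: build (but do not send) a GET request for a report."""
    return Request(
        f"{BASE_URL}/{report}",
        headers={"x-api-key": api_key, "anthropic-version": "2026-10-21"},
        method="GET",
    )


# Hypothetical variable holding a key with the read:analytics scope.
api_key = os.environ.get("CLAUDE_ANALYTICS_KEY", "placeholder-key")
request = build_request("cost_report", api_key)
print(request.get_method(), request.full_url)
```

Reading the key from an environment variable keeps it out of source control. With the date range parameters from the API reference in place, the request can be sent with urllib.request.urlopen.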
