Nov 20, 2026

Claude Enterprise Analytics API changes session counting

The Claude Enterprise Analytics API now counts a chat in Chat and Cowork unified as a session on each UTC day that Claude successfully runs a Bash command, creates a file, or edits a file in that chat. The change is rolling out gradually.

Product: Claude
Department: IT and admins
Account type: Enterprise

In Chat and Cowork unified, the Claude Enterprise Analytics API now counts a chat as a session from the first time in a UTC day that Claude successfully runs a Bash command, creates a file, or edits a file in that chat. The chat keeps counting as a session until that UTC day ends.
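
A minimal sketch of this rule, showing how each UTC day gets its own session window. The Event record, its fields, the action labels, the session_windows helper, and the sample events are all hypothetical and aren't part of the API. The sketch also assumes that "successfully" applies to file actions as well as Bash commands.

```python
from dataclasses import dataclass
from datetime import datetime, time, timedelta, timezone

# Hypothetical action labels, not names used by the API.
QUALIFYING_ACTIONS = {"bash_command", "file_create", "file_edit"}


@dataclass(frozen=True)
class Event:
    """Hypothetical record of one action in a chat."""
    chat_id: str
    at: datetime  # must be timezone-aware
    action: str
    succeeded: bool


def session_windows(events):
    """Map (chat_id, UTC date) to the (start, end) of that day's session."""
    windows = {}
    for event in sorted(events, key=lambda e: e.at):
        # Assumption: failed Bash commands and failed file actions don't count.
        if not (event.succeeded and event.action in QUALIFYING_ACTIONS):
            continue
        start = event.at.astimezone(timezone.utc)
        key = (event.chat_id, start.date())
        if key not in windows:  # only the first qualifying action opens a window
            next_day = start.date() + timedelta(days=1)
            end = datetime.combine(next_day, time.min, tzinfo=timezone.utc)
            windows[key] = (start, end)
    return windows


utc = timezone.utc
utc_minus_8 = timezone(timedelta(hours=-8))

# Made-up sample events.
events = [
    Event("chat-a", datetime(2026, 11, 20, 9, 0, tzinfo=utc), "bash_command", False),
    Event("chat-a", datetime(2026, 11, 20, 10, 15, tzinfo=utc), "file_edit", True),
    Event("chat-a", datetime(2026, 11, 20, 16, 30, tzinfo=utc_minus_8), "bash_command", True),
    Event("chat-b", datetime(2026, 11, 20, 12, 0, tzinfo=utc), "message", True),
]

windows = session_windows(events)
for (chat_id, day), (start, _end) in windows.items():
    print(chat_id, day, start.strftime("%H:%M"))
# chat-a 2026-11-20 10:15
# chat-a 2026-11-21 00:30
```

In this sample, the command at 16:30 in UTC-8 falls on the next UTC day, so it opens a second window even though the user's local date hasn't changed.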

Under the old rule, a chat counted as a session once it moved into a Cowork cloud sandbox, where Claude runs code, and it kept counting as one on later days.
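
A rough sketch of how the two rules can treat the same chat differently. The function names, parameters, and sample dates are hypothetical.

```python
from datetime import date


def old_rule_days(days, sandbox_day):
    """Hypothetical helper: days on or after the move into a sandbox."""
    if sandbox_day is None:  # the chat never moved into a sandbox
        return set()
    return {day for day in days if day >= sandbox_day}


def new_rule_days(days, qualifying_days):
    """Hypothetical helper: UTC days with a qualifying Bash or file action."""
    return days & qualifying_days


# Made-up chat: three days, with a qualifying action on day one only.
days = {date(2026, 11, 20), date(2026, 11, 21), date(2026, 11, 22)}
sandbox_day = date(2026, 11, 20)
qualifying = {date(2026, 11, 20)}

print(len(old_rule_days(days, sandbox_day)))  # 3
print(len(new_rule_days(days, qualifying)))   # 1
```

The old rule carries forward from a single event, while the new rule has to be met again on each UTC day.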

The change reaches chats gradually, and existing chats can switch later than new ones. Each chat keeps the old rule until it switches. Earlier activity isn't recounted, and the API doesn't say which rule counted a chat.

Session and message counts can rise or fall, the chat count in user activity can rise, and other counts can change. The API can also leave out some spend for skills that Anthropic didn't make, so some of the skill spend figures it reports can be lower. Check the release note for details on each field that changes.
