Analytics Chat is now generally available

On the Enterprise plan, you can now ask Claude plain-language questions about your organization's usage and get back a chart, table, or stat card.

Product: Claude
Department: IT and admins
Account type: Enterprise

[Image: Analytics Chat, selected in the Analytics sidebar, answers which groups are most active]

With Analytics Chat, you can now ask Claude about your organization's usage instead of clicking through dashboard tabs or exporting data.

Ask about adoption, spend, seats, connectors, or skills, and Claude replies with a chart, table, or stat card plus a short written summary. Follow-up questions keep the context, so you can drill in without starting over.

Analytics Chat is generally available on the Enterprise plan and is on by default. You'll find it on the Analytics page in Claude. If you can see the All activity view under Analytics, you have access. To start, select Analytics in the left sidebar, then select the Analytics Chat tab.

Earlier updates

Apr 23, 2026