Sep 3, 2026

Manage agents as code with ant apply

Describe agents, environments, skills, memory stores, and deployments in files, run ant apply, and approve the plan.

Surface: CLI
Department: Engineering
Account type: API

Changes to your agents can now go through the same review as your code. Version 1.30.0 of the ant CLI adds ant apply: describe agents, environments, skills, memory stores, and deployments as files in your repository, run the command, and approve the plan it prints.
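Here is a minimal sketch of the plan-and-approve idea, assuming resources can be modeled as name-to-spec dictionaries. It is a toy model, not the ant CLI's code: the function names, resource names, spec fields, and plan format are all hypothetical.

```python
# Hypothetical model of plan-then-approve. Not the ant CLI's code or file format.
from typing import Callable

Resources = dict[str, dict]   # resource name -> spec (assumed shape)
Plan = list[tuple[str, str]]  # (action, resource name)


def make_plan(desired: Resources, current: Resources) -> Plan:
    """List what must change for `current` to include everything in `desired`."""
    plan: Plan = []
    for name, spec in sorted(desired.items()):
        if name not in current:
            plan.append(("create", name))
        elif current[name] != spec:
            plan.append(("update", name))
    return plan


def apply(desired: Resources, current: Resources,
          approve: Callable[[Plan], bool]) -> Resources:
    """Print the plan, then return the new state only if it is approved."""
    plan = make_plan(desired, current)
    for action, name in plan:
        print(action, name)
    if not plan or not approve(plan):
        return current  # nothing to do, or rejected: state is unchanged
    return {**current, **{name: desired[name] for _, name in plan}}


# Hypothetical data: `desired` stands in for the files in your repository.
desired = {"agent/reviewer": {"version": 2}, "skill/lint": {"version": 1}}
current = {"agent/reviewer": {"version": 1}}

result = apply(desired, current, approve=lambda plan: True)
# update agent/reviewer
# create skill/lint
```

Nothing changes in this model until the plan is approved. It leaves out deletions and makes no claim about how those are handled by ant apply.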

Commit the claude-lock.json lockfile that ant apply writes so that later runs, on your machine or in CI, update the same resources instead of creating new ones.
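To see why the lockfile matters, here is a small sketch. Its toy lockfile maps each file's path to an entry with the ID of the resource that file created; the file name, its layout and the helper function are the example's own.

```python
# Toy lockfile model: resources[file path]["id"].
import json
import tempfile
import uuid
from pathlib import Path


def sync(desired: dict, remote: dict, lock_path: Path) -> None:
    """Write each spec to `remote`, reusing IDs recorded in the lockfile."""
    lock = json.loads(lock_path.read_text()) if lock_path.exists() else {"resources": {}}
    for path, spec in desired.items():
        # A known path keeps its ID (update); an unknown path gets a new one (create).
        entry = lock["resources"].setdefault(path, {"id": uuid.uuid4().hex})
        remote[entry["id"]] = spec
    lock_path.write_text(json.dumps(lock, indent=2, sort_keys=True))


remote: dict = {}  # stands in for the deployed resources, keyed by ID

with tempfile.TemporaryDirectory() as tmp:
    lock_path = Path(tmp) / "toy-lock.json"

    sync({"./agents/reviewer.md": {"version": 1}}, remote, lock_path)
    sync({"./agents/reviewer.md": {"version": 2}}, remote, lock_path)
    count_with_lock = len(remote)  # 1: the second run updated in place

    lock_path.unlink()  # simulates a checkout where the lockfile was never committed
    sync({"./agents/reviewer.md": {"version": 2}}, remote, lock_path)
    count_without_lock = len(remote)  # 2: the run created a duplicate
```

The lockfile is how the next run finds the resource a file created instead of creating it again, so a fresh CI checkout needs it too.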
