Set an expiration date on API keys

When you create an API key or Admin API key in the Claude Console, pick a preset expiration, a custom duration, or Never.

Account type: API
[Image: Claude Console API keys table with an Expires column: two keys dated, one with no expiry]

You can now give an API key or an Admin API key an expiration date, which limits how long the key can be misused if it leaks.

When you create an API key in the Claude Console, choose an expiration: a preset (3 hours, 1 day, 7 days, or 30 days), a custom duration, or Never.

If your organization has a maximum expiration policy, the Console limits presets and custom durations to the policy maximum, and Never is unavailable. Anthropic emails the key's creator as the expiration approaches, except for keys with a lifetime shorter than 7 days, which expire without a warning email.
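
These rules can be modeled in a few lines, which helps when deciding what policy maximum to set. This is a minimal sketch, not the Console's actual logic. The function names are hypothetical, and it assumes that presets longer than the maximum are dropped and that a preset exactly equal to the maximum is still allowed.

```python
from datetime import timedelta
from typing import List, Optional

# The four presets offered in the Console.
PRESETS = {
    "3 hours": timedelta(hours=3),
    "1 day": timedelta(days=1),
    "7 days": timedelta(days=7),
    "30 days": timedelta(days=30),
}


def available_choices(policy_max: Optional[timedelta]) -> List[str]:
    """Hypothetical helper: list the expiration options under a policy."""
    if policy_max is None:
        # No policy: every preset, a custom duration, and Never.
        return [*PRESETS, "Custom", "Never"]
    # Assumption: a preset equal to the maximum is still allowed.
    allowed = [name for name, span in PRESETS.items() if span <= policy_max]
    # Custom remains (limited to the maximum); Never is unavailable.
    return allowed + ["Custom"]


def gets_warning_email(lifetime: Optional[timedelta]) -> bool:
    """Hypothetical helper: None stands for a key set to Never."""
    if lifetime is None:
        return False  # The key has no expiration to warn about.
    return lifetime >= timedelta(days=7)


print(available_choices(timedelta(days=7)))   # ['3 hours', '1 day', '7 days', 'Custom']
print(gets_warning_email(timedelta(days=1)))  # False
```

One consequence: if the policy maximum is under 7 days, no new key triggers a warning email.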

Existing keys don't change. To check a key's expiration programmatically, read the expires_at field returned by the Admin API.
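
For example, you could use expires_at to find keys that need rotating soon. This is a minimal sketch: only the field name expires_at comes from this update. The endpoint URL, the data and name fields, and the value format (an RFC 3339 timestamp, or null for no expiry) are assumptions to check against the Admin API reference. The helper names and sample keys are hypothetical.

```python
import json
import os
import urllib.request
from datetime import datetime, timedelta, timezone

# Assumption: list endpoint for an organization's API keys.
URL = "https://api.anthropic.com/v1/organizations/api_keys"


def fetch_keys():
    """Hypothetical helper: fetch the first page of keys (no pagination)."""
    request = urllib.request.Request(URL, headers={
        "x-api-key": os.environ["ANTHROPIC_ADMIN_KEY"],
        "anthropic-version": "2026-10-21",
    })
    with urllib.request.urlopen(request) as response:
        return json.load(response)["data"]  # Assumption: list is under "data".


def expiring_within(keys, window, now):
    """Hypothetical helper: names of keys expiring between now and now + window."""
    names = []
    for key in keys:
        raw = key.get("expires_at")
        if raw is None:
            continue  # Assumption: null means the key never expires.
        # Assumption: RFC 3339 string. Python before 3.11 cannot parse "Z".
        expires = datetime.fromisoformat(raw.replace("Z", "+00:00"))
        if now <= expires <= now + window:
            names.append(key["name"])
    return names


# Made-up records standing in for the result of fetch_keys().
sample = [
    {"name": "ci-temp", "expires_at": "2026-07-10T00:00:00Z"},
    {"name": "staging", "expires_at": "2026-08-07T00:00:00Z"},
    {"name": "legacy", "expires_at": None},
]
now = datetime(2026, 7, 8, tzinfo=timezone.utc)
print(expiring_within(sample, timedelta(days=7), now))  # ['ci-temp']
```

To run it against live data, pass fetch_keys() in place of sample and datetime.now(timezone.utc) in place of now. A scheduled check like this also covers short-lived keys that get no warning email.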
