Dec 16, 2026

Console API keys can now only view and test telemetry destinations

To add, change, or delete a telemetry destination, you must now use the Console, an admin sign-in to the ant CLI, or a service account's admin token. A Console API key no longer works for these actions.

Department: IT and admins
Account type: API

[Table: who can view, test, or change telemetry destinations, by API key or admin role]

API keys, including Admin API keys, can view and test telemetry destinations but can’t change them. To add, change, or delete a destination, use the OpenTelemetry settings in the Console, run “ant auth login --admin --profile otel-setup” as an admin, or use a service account’s org:admin token.
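
If you automate telemetry setup, a local check can catch a script that still tries to make changes with an API key. Here is a minimal sketch of these rules. The names Credential and is_allowed, and the action strings, are hypothetical labels for illustration and are not part of the ant CLI or the API.

```python
from enum import Enum


class Credential(Enum):
    """Hypothetical labels for the ways to reach telemetry destinations."""

    API_KEY = "API key"
    ADMIN_API_KEY = "Admin API key"
    CONSOLE_SETTINGS = "OpenTelemetry settings in the Console"
    ADMIN_CLI_LOGIN = "admin sign-in to the ant CLI"
    ORG_ADMIN_TOKEN = "service account org:admin token"


# Hypothetical action names, taken from the verbs in this update.
WRITE_ACTIONS = frozenset({"add", "change", "delete"})

# Only these routes can add, change, or delete a destination.
WRITE_CAPABLE = frozenset({
    Credential.CONSOLE_SETTINGS,
    Credential.ADMIN_CLI_LOGIN,
    Credential.ORG_ADMIN_TOKEN,
})


def is_allowed(credential: Credential, action: str) -> bool:
    """Hypothetical local check; it does not call any service."""
    if action in WRITE_ACTIONS:
        return credential in WRITE_CAPABLE
    raise ValueError(f"not an add, change, or delete action: {action}")


if __name__ == "__main__":
    # Print whether each credential can delete a destination.
    for cred in Credential:
        can_delete = is_allowed(cred, "delete")
        print(f"{cred.value}: delete={can_delete}")
```

An Admin API key falls on the view-and-test side despite its name, so scripts that use one to add, change, or delete destinations need to move to one of the three admin routes.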
