Jun 26, 2026

Higher API rate limits and three simpler usage tiers

Claude Sonnet and Haiku rate limits now match Claude Opus limits at every tier, and the usage tiers are now Start, Build, and Scale.

Department: Engineering
Account type: API

Claude API rate limits are now higher, and at every usage tier Claude Sonnet and Claude Haiku get the same limits as Claude Opus. There are also fewer tiers to keep track of, just three: Start, Build, and Scale.

Most organizations move to a higher tier, and no organization ends up with lower limits than before. You don't need to do anything. You can check your tier and current limits in the Claude Console.
