API version 2026-10-21 and new major SDK versions

The new major versions of the SDKs and CLI send the new API version by default, carry breaking changes, and move to the Apache 2.0 license.

Surface: CLI
Department: Engineering
Account type: API

API version 2026-10-21 is out, and a migration guide walks you through the upgrade.

The new major versions of the client SDKs and the ant CLI send this API version by default:

  • Python SDK 2.0.0
  • TypeScript SDK 1.0.0
  • C# SDK 13.0.0
  • Go SDK 2.0.0
  • Java SDK 3.0.0
  • PHP SDK 1.0.0
  • Ruby SDK 2.0.0
  • ant CLI 2.0.0

Two more things change with these releases, regardless of which API version you send: they carry breaking changes of their own, and their license moves from MIT to Apache 2.0.
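
As a rough way to see which of these changes an upgrade brings, here is a minimal sketch. The major version numbers come from the list of releases. Everything else is an assumption: the `upgrade_impact` helper, its dictionary keys, and the `sets_api_version` flag are hypothetical and not part of any SDK, the "current" version in the example is made up, and version strings are assumed to look like MAJOR.MINOR.PATCH.

```python
NEW_API_VERSION = "2026-10-21"

# First major version that sends NEW_API_VERSION by default.
# The keys are hypothetical labels, not package names.
NEW_MAJORS = {
    "python": 2,
    "typescript": 1,
    "csharp": 13,
    "go": 2,
    "java": 3,
    "php": 1,
    "ruby": 2,
    "ant": 2,
}


def major(version: str) -> int:
    """Return the major number, assuming MAJOR.MINOR.PATCH with an optional leading 'v'."""
    return int(version.lstrip("v").split(".")[0])


def upgrade_impact(tool: str, current: str, target: str,
                   sets_api_version: bool = False) -> list:
    """Hypothetical helper: list the announced changes an upgrade picks up."""
    # Only upgrades that cross into the new major are affected.
    if not major(current) < NEW_MAJORS[tool] <= major(target):
        return []

    # These two apply no matter which API version is sent.
    changes = ["breaking changes in the new major", "license: MIT to Apache 2.0"]

    # Assumption: code that sets its API version explicitly overrides the default.
    if not sets_api_version:
        changes.append(f"API version sent: {NEW_API_VERSION}")
    return changes


# "1.4.0" is a made-up current version.
print(upgrade_impact("python", "1.4.0", "2.0.0", sets_api_version=True))
# ['breaking changes in the new major', 'license: MIT to Apache 2.0']
```

In this sketch, setting the API version explicitly removes only the last item; the breaking changes and the new license still come with the upgrade.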
