Artifacts for organizations with Claude Code Zero Data Retention

If your organization has Zero Data Retention (ZDR) for Claude Code, an Owner can now turn on artifacts in chat and Claude Cowork on desktop.

Product: Claude
Surface: Desktop
Department: IT and admins
Account type: Enterprise

Claude Enterprise organizations with ZDR for Claude Code can now use artifacts, which were previously unavailable to them. Most artifact types are supported, but Claude Docs isn't, and artifacts aren't available in Claude Code itself.

Artifacts stay off until an Owner turns them on in Organization settings > Artifacts. ZDR doesn't cover artifacts, so confirm that they fit your data policies before turning them on.
