Claude for Legal gets a gallery of artifacts

Interactive tools for specific legal tasks, each opening with an example you can adapt with your own data and connectors.

Product: Claude
Feature: Artifacts
Department: Legal

Claude for Legal now has a gallery of artifacts (interactive tools such as trackers and dashboards) for specific legal tasks: Cite check, Jurisdiction survey matrix, Matter board, Playbook deviation board, Regulatory horizon scan, and Tabular review.

Each artifact opens with an example, so you can see how the work comes together before adding your own data and connectors. Every answer or output links to its source.

Legal tech companies and law firms have built artifacts for the gallery too, including Harvey Intake. The gallery also holds nine access-to-justice artifacts, five of them built by nonprofit and public interest organizations.
