Beta | Nov 30, 2026

Ask Claude from inside an artifact, now in beta

You can now ask Claude for changes without leaving an artifact, in a beta rolling out to some Pro, Max, and Ultra accounts.

Product: Claude
Feature: Artifacts
Account type: Individual

You can now ask Claude to change an artifact from inside it, so small tweaks no longer mean switching back to the chat. In an eligible artifact you can edit, select the Claude icon in the corner and type what you'd like changed. Each edit is saved as a new version, and you can reverse it with Undo.

The beta is rolling out to some Pro, Max, and Ultra accounts on Claude on the web, Claude Desktop, and mobile browsers. Requests count toward your plan's usage limits as soon as you start typing.
