Async tools now keep Claude working

Your app can now tell Claude a tool is still running and send the result later, so Claude can keep working while it waits.

Department: Engineering
Account type: API

[Image: code cards showing a tool_result marked status running, then Claude's next tool call in the response]

Claude can now keep working while tools run, instead of stopping for each one. On the Messages API, when Claude calls a tool you define, your app can reply with a tool result marked "status": "running" while the tool is still executing, then send the final result in a later message.
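
Here is a minimal sketch of what that exchange could look like as a message history. It only builds the data and makes no API call. The tool names, IDs, result strings, and helper functions are hypothetical. Two details are assumptions to check against the API reference: that "status" sits at the top level of the tool_result block, and that the final result reuses the original tool_use_id and omits "status".

```python
import json


def running_result(tool_use_id: str) -> dict:
    """Hypothetical helper: tell Claude the tool has not finished yet."""
    # Assumption: "status" is a top-level field of the tool_result block.
    return {"type": "tool_result", "tool_use_id": tool_use_id, "status": "running"}


def final_result(tool_use_id: str, content: str) -> dict:
    """Hypothetical helper: deliver a tool's finished output."""
    # Assumption: the final result reuses the same ID and omits "status".
    return {"type": "tool_result", "tool_use_id": tool_use_id, "content": content}


# Hypothetical conversation: tool names, IDs, and text are illustrative only.
messages = [
    {"role": "user", "content": "Run the tests and check the lint rules."},
    # Claude calls a slow tool.
    {
        "role": "assistant",
        "content": [
            {"type": "tool_use", "id": "toolu_tests", "name": "run_tests", "input": {}}
        ],
    },
    # Your app replies before the slow tool has finished.
    {"role": "user", "content": [running_result("toolu_tests")]},
    # Claude keeps working and calls another tool.
    {
        "role": "assistant",
        "content": [
            {"type": "tool_use", "id": "toolu_lint", "name": "run_lint", "input": {}}
        ],
    },
    # A later message answers the new call and delivers the delayed result.
    {
        "role": "user",
        "content": [
            final_result("toolu_lint", "No lint errors."),
            final_result("toolu_tests", "All tests passed."),
        ],
    },
]

print(json.dumps(messages, indent=2))
```

Under these assumptions, your app needs to keep the ID of each pending call so it can attach the final output to the right call once the tool finishes.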

On the Messages API, add the wait_20261101 tool to your request's tools array so Claude can wait for a pending result when it has nothing else to do.
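
As a rough sketch, the tools list might then hold your own tool definitions alongside the wait tool. The run_tests tool is hypothetical. The shape of the wait entry is an assumption: it puts wait_20261101 in "type" and uses "wait" as the name, following the pattern of other versioned Anthropic-defined tools, so confirm the exact fields in the API reference.

```python
import json

# Hypothetical tool you define, which may take a while to finish.
run_tests_tool = {
    "name": "run_tests",
    "description": "Run the project's test suite and report the outcome.",
    "input_schema": {"type": "object", "properties": {}},
}

# Assumption: the versioned identifier goes in "type" and the name is "wait".
wait_tool = {"type": "wait_20261101", "name": "wait"}

# This list is what you would pass as "tools" in the request body.
tools = [run_tests_tool, wait_tool]

print(json.dumps({"tools": tools}, indent=2))
```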

With Claude Opus 4.8 and newer models, async tools are generally available on the Messages API and in public beta on Claude Managed Agents. They aren't available in batch requests, and some organizations and platforms don't have access to them.
