Deprecated · Dec 18, 2026

Auto mode changes on February 16, 2027

Update your Claude products and check any gateway you use before February 16, 2027, to keep using auto mode.

Starting February 16, 2027, auto mode will require server-side safety checks, and client-side checks will stop working. To keep using auto mode:

  • Claude products: Update to Claude Code 2.1.345 or later and Claude Desktop 19.9903.1 or later.
  • Gateways: If you use an LLM gateway or proxy, make sure it passes requests and responses through unchanged and routes them to a Claude model. See the gateway guide.
  • Scripts and CI: Update Claude Code anywhere you run claude -p. Use Agent SDK 0.3.345 or later for TypeScript, or 0.2.192 or later for Python. For GitHub Actions, use either @v1 or a specific version of v1.0.298 or later.
  • Self-hosted runners: Update to Claude Code 2.1.345 or later, and remove CLAUDE_CODE_AUTO_MODE_SERVER=0 so that actions aren't blocked. See the runner guide.

If you don't make these changes, you may lose access to auto mode. Scripts, CI jobs, and runners may also fail, in some cases without a clear error.
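
Because failures may be hard to diagnose, it can help to check versions ahead of time. Here is a minimal sketch that compares installed versions against the minimums listed above. It assumes three-part numeric versions. The component labels, function names, and sample inventory are hypothetical, and collecting the installed version strings is left to you.

```python
import re

# Minimum versions from this notice. The keys are hypothetical labels.
MINIMUMS = {
    "claude-code": "2.1.345",
    "claude-desktop": "19.9903.1",
    "agent-sdk-typescript": "0.3.345",
    "agent-sdk-python": "0.2.192",
    "github-action": "1.0.298",
}


def parse_version(text):
    """Return the first X.Y.Z in text as integers (assumed version format)."""
    match = re.search(r"(\d+)\.(\d+)\.(\d+)", text)
    if match is None:
        raise ValueError(f"no X.Y.Z version found in {text!r}")
    return tuple(int(part) for part in match.groups())


def meets_minimum(component, installed):
    """Hypothetical helper: True if installed satisfies the listed minimum."""
    # The notice accepts the @v1 tag for GitHub Actions as-is.
    if component == "github-action" and installed.lstrip("@") == "v1":
        return True
    return parse_version(installed) >= parse_version(MINIMUMS[component])


def outdated(inventory):
    """Hypothetical helper: list the components that still need an update."""
    return [name for name, version in inventory.items()
            if not meets_minimum(name, version)]


# Hypothetical inventory, for illustration only.
inventory = {
    "claude-code": "2.1.45",
    "agent-sdk-python": "0.2.192",
    "github-action": "@v1",
}
print(outdated(inventory))  # prints ['claude-code']
```

The comparison uses integers rather than strings because, as text, "2.1.45" sorts after "2.1.345" and would wrongly pass.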

Starting February 16, 2027, settings that turn off server-side checks, such as CLAUDE_CODE_AUTO_MODE_SERVER=0, will no longer apply in Claude Code 2.1.345 or later. On self-hosted runners, you still need to remove these settings.
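
One way to find leftovers on a runner is to look for the variable in both the environment and your config files. This is a minimal sketch, assuming the setting is written as NAME=0 or NAME: 0, with optional quotes. The function names and sample text are hypothetical, and it only looks for CLAUDE_CODE_AUTO_MODE_SERVER, not other settings that turn off server-side checks.

```python
import os
import re
from pathlib import Path

SETTING = "CLAUDE_CODE_AUTO_MODE_SERVER"

# Assumed forms: NAME=0, NAME: "0", or "NAME": "0".
PATTERN = re.compile(SETTING + r"""["']?\s*[=:]\s*["']?0\b""")


def find_in_text(text):
    """Hypothetical helper: 1-based line numbers where the setting is 0."""
    return [number for number, line in enumerate(text.splitlines(), start=1)
            if PATTERN.search(line)]


def audit(paths, env):
    """Hypothetical helper: list every place the setting should be removed."""
    findings = []
    if env.get(SETTING) == "0":
        findings.append("environment")
    for path in paths:
        text = Path(path).read_text(encoding="utf-8")
        findings.extend(f"{path}:{number}" for number in find_in_text(text))
    return findings


# Hypothetical shell profile, for illustration only.
sample = "export LANG=C\nexport CLAUDE_CODE_AUTO_MODE_SERVER=0\n"
print(find_in_text(sample))  # prints [2]

# Checks only the current environment; pass your own file paths to scan them too.
print(audit([], os.environ))
```

The sketch reports matches instead of editing files, so you can review each one (including commented-out lines, which also match) before removing it.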
