Beta · Dec 9, 2026

Auto mode for custom tools

Custom tools in Claude Managed Agents can now use any permission policy, including auto, in beta.

Account type: API
[Image: code card of a custom tool definition with its permission policy set to auto]

Custom tools in Claude Managed Agents now support the auto permission policy. In auto mode, the server checks each tool call: it allows calls it judges safe, denies ones it judges high-risk, and asks you when it can't tell. To turn it on, set permission_policy to {"type": "auto"} in the tool's definition.
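
Here's a minimal sketch of where the setting goes. Only permission_policy and its {"type": "auto"} value come from this update. The lookup_order tool is hypothetical, and the other fields (type, name, description, input_schema) are assumptions about the shape of a definition, so check them against the API reference.

```python
import json

# Hypothetical tool. Every field except permission_policy is an assumption.
lookup_order_tool = {
    "type": "custom",
    "name": "lookup_order",
    "description": "Look up an order by its ID.",
    "input_schema": {
        "type": "object",
        "properties": {"order_id": {"type": "string"}},
        "required": ["order_id"],
    },
    # Turns on auto mode: the server evaluates each call to this tool.
    "permission_policy": {"type": "auto"},
}

# Print the definition as JSON.
print(json.dumps(lookup_order_tool, indent=2))
```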

Your app still runs the tool, so check evaluated_permission on each agent.custom_tool_use event before executing anything. Run the call on allow, ask for approval on ask, and skip it on deny. The tool runners and environment workers in the latest SDKs do this check for you. Older versions can run denied calls, so update before you turn on auto mode.
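
If you handle events yourself, the check might look like this sketch. It assumes each event is a dict with its name under a type key and evaluated_permission as a plain string. handle_tool_event, run_tool, ask_user, and the returned status strings are hypothetical names, not part of any SDK.

```python
from typing import Any, Callable

Event = dict[str, Any]


def handle_tool_event(
    event: Event,
    run_tool: Callable[[Event], None],  # hypothetical: executes the call
    ask_user: Callable[[Event], bool],  # hypothetical: True if approved
) -> str:
    """Run, ask about, or skip a custom tool call; return what happened."""
    # Assumption: the event name is stored under "type".
    if event.get("type") != "agent.custom_tool_use":
        return "ignored"

    # Assumption: evaluated_permission is a plain string.
    permission = event.get("evaluated_permission")
    if permission == "allow":
        run_tool(event)
        return "ran"
    if permission == "ask":
        if ask_user(event):
            run_tool(event)
            return "ran"
        return "rejected"
    # "deny", plus any missing or unrecognized value, is never executed.
    return "skipped"


# Usage: a denied call never reaches run_tool.
calls: list[Event] = []
denied = {"type": "agent.custom_tool_use", "evaluated_permission": "deny"}
print(handle_tool_event(denied, calls.append, lambda e: True))  # prints "skipped"
```

Skipping on a missing or unrecognized value is this sketch's own choice: it fails closed, so an unexpected value can't trigger a call. Reporting the outcome back to the agent is left out.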

Auto mode for custom tools is in beta for Claude Managed Agents on the Claude API, Claude Platform on AWS, and Claude Models on Google Cloud (Anthropic managed). Custom tools default to always_allow.
