/auto-mode-setup is now supported on Amazon Bedrock, Google Cloud, and Microsoft Foundry

The guided setup that teaches auto mode about your environment now works on Amazon Bedrock, Google Cloud, and Microsoft Foundry.

Department: Engineering
Account type: API

[Image: Terminals on Vertex, Foundry, and Bedrock running /auto-mode-setup and showing its proposed setup]

/auto-mode-setup now works in sessions on Amazon Bedrock, Google Cloud, and Microsoft Foundry. It also works behind the Claude apps gateway and with telemetry turned off.

It's a guided setup that teaches auto mode about your environment: it reads your project and your recent sessions in that project, then drafts the autoMode.environment entries that tell the classifier which repos, buckets, and domains you trust.

Accept the draft and Claude Code writes it to ~/.claude/settings.json, so you don't have to write those entries by hand.
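
To give a rough sense of what accepting a draft saves you, here is a minimal sketch of adding environment entries to a settings file yourself. It is not Claude Code's implementation. The autoMode.environment key and the settings path come from this update, and the entries are a list of plain-text strings. The accept_draft helper and the repo, bucket, and domain names are hypothetical.

```python
import json
import tempfile
from pathlib import Path

# Hypothetical draft. Entries are plain-text strings in a list.
DRAFT = [
    "Trusted repos: github.com/example-org/example-app",
    "Trusted buckets: s3://example-build-artifacts",
    "Trusted domains: internal.example.com",
]


def accept_draft(path: Path, draft: list) -> dict:
    """Hypothetical helper: add draft entries under autoMode.environment."""
    # Start from the existing settings so unrelated keys are preserved.
    settings = json.loads(path.read_text(encoding="utf-8")) if path.exists() else {}
    entries = settings.setdefault("autoMode", {}).setdefault("environment", [])
    # This helper appends new entries and skips exact duplicates.
    for entry in draft:
        if entry not in entries:
            entries.append(entry)
    path.parent.mkdir(parents=True, exist_ok=True)
    path.write_text(json.dumps(settings, indent=2) + "\n", encoding="utf-8")
    return settings


# Use a temporary directory so the real ~/.claude/settings.json is untouched.
with tempfile.TemporaryDirectory() as tmp:
    demo_path = Path(tmp) / ".claude" / "settings.json"
    accept_draft(demo_path, DRAFT)
    print(demo_path.read_text(encoding="utf-8"))
```

The sketch reads the file before writing it, so other settings survive and applying the same draft twice adds nothing new.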
