Beta · Dec 14, 2026

Model router now available in beta

Admins at eligible Claude Enterprise organizations can now turn on Auto, a model router in beta that picks the model and effort level for each new chat in the unified Claude experience.

Product: Claude
Department: IT and admins
[Image: Auto routing data analysis to Opus, documents to Sonnet, and short summaries to Haiku]

Claude Enterprise admins can now turn on Auto, a model router for the unified Claude experience, in Organization settings > Models. With Auto selected in the model picker, the router reads the first message of each new chat and chooses an effort level and one of three models: Claude Haiku 5.5, Claude Sonnet 5.5, or Claude Opus 5.5. Members can still switch models at any time.
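Here is a minimal sketch of that behavior: the route is chosen once, from the first message, and a manual switch replaces it. This is not how Auto is implemented. The names `toy_route` and `Chat`, the keyword rules, and the effort labels "low", "medium", and "high" are all hypothetical stand-ins.

```python
from dataclasses import dataclass
from typing import Optional, Tuple

HAIKU = "Claude Haiku 5.5"
SONNET = "Claude Sonnet 5.5"
OPUS = "Claude Opus 5.5"


def toy_route(first_message: str) -> Tuple[str, str]:
    """Hypothetical keyword router; returns (model, effort)."""
    text = first_message.lower()
    # Assumption: these keywords and effort labels are illustrative only.
    if "analy" in text:
        return OPUS, "high"
    if "summar" in text:
        return HAIKU, "low"
    return SONNET, "medium"


@dataclass
class Chat:
    """Hypothetical chat state with Auto selected in the model picker."""
    model: Optional[str] = None
    effort: Optional[str] = None

    def send(self, message: str) -> str:
        # Route only while no model is set, i.e. on the first message.
        if self.model is None:
            self.model, self.effort = toy_route(message)
        return self.model

    def switch_model(self, model: str) -> None:
        # A member's manual choice replaces the routed model.
        self.model = model


chat = Chat()
print(chat.send("Summarize this memo"))      # Claude Haiku 5.5
print(chat.send("Now analyze the numbers"))  # Claude Haiku 5.5
chat.switch_model(OPUS)
print(chat.send("Try again"))                # Claude Opus 5.5
```

In this sketch, the second message does not trigger a new route, so a member whose task grows mid-chat would switch models manually or start a new chat.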

Turning on Auto makes it the default for the whole organization or for selected custom roles. It also overrides any model and effort limits on Haiku 5.5, Sonnet 5.5, and Opus 5.5 in the unified Claude experience. Each chat is billed at the standard rate for the model Auto picks, so the effect on cost varies by organization.
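A rough sketch shows why the cost effect depends on the mix of chats. The rates here are the base input prices per million tokens (MTok) from the pricing page, with Haiku 5.5 at its price for prompts up to 100,000 tokens, and output tokens are left out. The usage figures are made up, not actual data, and the names `RATE`, `routed_cost`, and `fixed_cost` are hypothetical. The sketch also assumes usage stays the same whichever model handles a chat.

```python
from typing import Dict

# Base input price in USD per MTok (Haiku 5.5: prompts up to 100,000 tokens).
RATE = {"Haiku 5.5": 0.10, "Sonnet 5.5": 2.00, "Opus 5.5": 4.00}


def routed_cost(usage: Dict[str, int]) -> float:
    """Bill each model's usage at that model's rate."""
    return sum(RATE[model] * units for model, units in usage.items())


def fixed_cost(usage: Dict[str, int], model: str) -> float:
    """Baseline: the same total usage, all billed at one model's rate."""
    return RATE[model] * sum(usage.values())


# Two hypothetical organizations, each with 100 MTok of input.
summary_heavy = {"Haiku 5.5": 80, "Sonnet 5.5": 15, "Opus 5.5": 5}
analysis_heavy = {"Haiku 5.5": 10, "Sonnet 5.5": 30, "Opus 5.5": 60}

for usage in (summary_heavy, analysis_heavy):
    print(routed_cost(usage), fixed_cost(usage, "Sonnet 5.5"))
# 58.0 200.0
# 301.0 200.0
```

Against the same all-Sonnet baseline, the first mix costs less with routing and the second costs more.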

Not every organization is eligible. Learn more in the Help Center.
