MCP tools start background tasks

In new chats in the unified Claude experience and in Claude Code on the web, an MCP tool call to a connector that supports tasks can now start a background task. Claude picks up the result when it's ready.

Feature: Plugins
Department: Engineering

Claude hands a long-running job to an MCP server, keeps working, and gets the result back

If a connector supports tasks, an MCP tool call can now start a long-running task in the background, and Claude picks up the result when the task finishes. This works in new chats in the unified Claude experience and in Claude Code on the web.
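
Here is a minimal sketch of that flow. It uses Python's asyncio in a single process in place of a real connector. The names TaskServer, call_tool, result, slow_job, and run_client, along with the task ID, are hypothetical; they are not the MCP protocol messages, an SDK API, or a description of how Claude tracks tasks internally.

```python
import asyncio
import uuid


class TaskServer:
    """Hypothetical stand-in for a connector that supports tasks (not a real MCP class)."""

    def __init__(self):
        self._tasks = {}

    def call_tool(self, job):
        # Schedule the job in the background and return an ID without waiting for it.
        task_id = uuid.uuid4().hex
        self._tasks[task_id] = asyncio.create_task(job())
        return task_id

    async def result(self, task_id):
        # Returns the result once the task is ready.
        return await self._tasks[task_id]


async def slow_job():
    # Hypothetical long-running job, simulated with a short sleep.
    await asyncio.sleep(0.05)
    return "report ready"


async def run_client(server):
    log = []
    task_id = server.call_tool(slow_job)  # hand off the job
    log.append("task started")
    log.append("other work done")  # keep working without waiting for the job
    log.append(await server.result(task_id))  # pick up the result
    return log


print(asyncio.run(run_client(TaskServer())))
# ['task started', 'other work done', 'report ready']
```

In this sketch, the tool call returns a handle instead of the final output, so the caller is not blocked while the job runs.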

Background tasks are generally available on Pro, Max, and Ultra plans and are rolling out to Team and Enterprise organizations. They don't yet work everywhere; current exceptions include project threads, incognito chats, and Claude Code's cloud scheduled tasks.
