Dec 21, 2026

Better time estimates in Claude Opus 5.6 and Claude Sonnet 5.6

Claude Opus 5.6 and Claude Sonnet 5.6 now give more realistic estimates of how long their own work will take.

Department: Engineering
Account type: API

The API now adds a short note to the system prompt telling Claude Opus 5.6 and Claude Sonnet 5.6 how fast they write. As a result, their estimates of how long their own work will take are closer to the actual time.

The change is enabled on the Claude API and cloud platforms.
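
To see why knowing its writing speed can improve a model's estimate, here is a minimal sketch, assuming that writing time is roughly output length divided by writing speed. The function `estimate_seconds`, the token count, and both speeds are hypothetical. They are not the wording of the note or measured speeds for either model.

```python
def estimate_seconds(output_tokens: int, tokens_per_second: float) -> float:
    """Hypothetical helper: writing time as output length divided by speed.

    Assumption: speed is constant, and waiting time (tool calls, network
    latency) is ignored.
    """
    if tokens_per_second <= 0:
        raise ValueError("tokens_per_second must be positive")
    return output_tokens / tokens_per_second


# Hypothetical numbers chosen for illustration, not real model speeds.
draft_tokens = 3000
assumed_speeds = {"guessed speed": 5.0, "stated speed": 50.0}

# The same piece of work, estimated under each assumed speed.
for label, speed in assumed_speeds.items():
    print(f"{label}: {estimate_seconds(draft_tokens, speed):.0f} s")
# guessed speed: 600 s
# stated speed: 60 s
```

In this sketch the estimate scales inversely with the assumed speed, so a speed guess that is ten times too low produces an estimate that is ten times too long.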

Earlier updates

Dec 19, 2026

Also shipped this week: December 14–18

Developers can now use the keyboard to select text and open links in Claude Code's fullscreen mode, and they can bring back older messages in VS Code. Admins can now set up company sign-in for Claude Code through their LLM gateway.
