Beta · Nov 18, 2026

Block files and email from Claude by sensitivity label

In a public beta rolling out on Enterprise plans, your organization can now pick Microsoft Purview sensitivity labels to block. On a best-effort basis, Claude won't read the content of Microsoft 365 files and email that carry those labels.

Product: Claude
Account type: Enterprise
[Screenshot: Org settings with Data and privacy selected, showing the Purview sensitivity labels page with 4 blocked labels]

Your organization chooses which Microsoft Purview sensitivity labels to block, and Claude makes a best effort not to read the content of any Microsoft 365 file or email that carries one of them. Each sublabel must be picked individually, because blocking a parent label doesn't block its sublabels.
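
The sublabel rule is easy to miss, so here is a minimal sketch of it. The label IDs, the parent map, and both function names are hypothetical and are not part of any Claude or Microsoft API.

```python
# Hypothetical label IDs and parent map, made up for illustration.
PARENT_OF = {
    "confidential-finance": "confidential",
    "confidential-legal": "confidential",
}


def is_blocked(label_id: str, blocked: set[str]) -> bool:
    # Blocking a parent label doesn't block its sublabels; each must be picked.
    return label_id in blocked


def uncovered_sublabels(blocked: set[str], parent_of: dict[str, str]) -> list[str]:
    # Sublabels whose parent is blocked but which were not picked themselves.
    return sorted(
        child
        for child, parent in parent_of.items()
        if parent in blocked and child not in blocked
    )


blocked_labels = {"confidential", "confidential-legal"}
print(is_blocked("confidential-finance", blocked_labels))  # False
print(uncovered_sublabels(blocked_labels, PARENT_OF))  # ['confidential-finance']
```

A check like the second function is one way to review your list for sublabels you still need to add.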

The public beta is rolling out gradually on Enterprise plans, so some organizations will get it later than others. Some organizations, including those with HIPAA-ready configurations, can't use it.

Label blocking relies on the labels that Microsoft and the document report, so content that is unlabeled or mislabeled may not be blocked. It supplements, and does not replace, your organization's own data protection controls.
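
One way to picture this gap is a small audit, assuming you keep your own record of which items are sensitive. The Item type, its fields, the sample data, and find_gaps are all hypothetical; the sketch only shows why a missing or wrong label lets an item through.

```python
from dataclasses import dataclass
from typing import Optional


@dataclass(frozen=True)
class Item:
    # Hypothetical inventory record, not a Claude or Microsoft type.
    name: str
    reported_label: Optional[str]  # None means the item is unlabeled
    sensitive: bool  # your own assessment, independent of the label


def find_gaps(items: list[Item], blocked: set[str]) -> list[str]:
    # Sensitive items whose reported label is missing or not on the blocked list.
    return [
        item.name
        for item in items
        if item.sensitive and item.reported_label not in blocked
    ]


inventory = [
    Item("budget.xlsx", "confidential", sensitive=True),  # labeled correctly
    Item("merger.docx", None, sensitive=True),  # unlabeled
    Item("payroll.pdf", "general", sensitive=True),  # mislabeled
    Item("menu.docx", None, sensitive=False),  # not sensitive
]
print(find_gaps(inventory, {"confidential"}))  # ['merger.docx', 'payroll.pdf']
```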

The block works in the Microsoft 365 connector. It also works in Claude for Word, Excel, PowerPoint, and Outlook when members sign in with an account in your Claude organization. Third-party platform setups have their own settings. If an add-in can't load your organization's list of blocked labels, Claude may read blocked content until the list loads.
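
The loading caveat resembles a fail-open check. The sketch here models the worst case under that assumption; the class, its methods, and the use of ConnectionError as the failure are hypothetical and don't describe how the add-ins are built.

```python
from typing import Callable, Iterable, Optional


class AddInBlockList:
    """Hypothetical fail-open model of an add-in's blocked-label list."""

    def __init__(self) -> None:
        self._labels: Optional[frozenset[str]] = None  # None until a load succeeds

    def load(self, fetch: Callable[[], Iterable[str]]) -> bool:
        # Assumption: a failed fetch leaves the current state unchanged.
        try:
            self._labels = frozenset(fetch())
        except ConnectionError:
            return False
        return True

    def blocks(self, label: str) -> bool:
        # With no list loaded, nothing matches, so nothing is blocked.
        return self._labels is not None and label in self._labels


def failing_fetch() -> list[str]:
    raise ConnectionError("list unavailable")


block_list = AddInBlockList()
block_list.load(failing_fetch)
print(block_list.blocks("confidential"))  # False
block_list.load(lambda: ["confidential"])
print(block_list.blocks("confidential"))  # True
```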

The block doesn't cover Teams messages, calendar events, transcripts, or SharePoint pages. File listings and search results can still show a blocked file's name, or a blocked email's subject, sender, and date.
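
As a rough illustration of what may stay visible, this sketch assumes items are plain dictionaries and that every metadata field named above is shown. The dictionary keys, the sample values, and visible_view are hypothetical.

```python
# Metadata that can still appear for a blocked item (hypothetical key names).
VISIBLE_FIELDS = {
    "file": ("name",),
    "email": ("subject", "sender", "date"),
}


def visible_view(item: dict[str, str], blocked: set[str]) -> dict[str, str]:
    fields = VISIBLE_FIELDS.get(item["kind"])
    # Kinds outside the block (such as Teams messages) and items without a
    # blocked label are returned whole.
    if fields is None or item.get("label") not in blocked:
        return dict(item)
    # Blocked files and email keep only their listing metadata.
    return {field: item[field] for field in fields}


report = {
    "kind": "file",
    "label": "confidential",
    "name": "layoff-plan.docx",
    "content": "body text",
}
print(visible_view(report, {"confidential"}))  # {'name': 'layoff-plan.docx'}
```

The content is withheld in this example, but the file name alone can still reveal something sensitive.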

Among files, the connector checks labels only on Word, Excel, PowerPoint, PDF, and MP4 files. Blocked labels apply to everyone who uses the connector with an account from your Microsoft tenant, including people outside your Claude organization.
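
These two connector rules can be sketched together: the file type decides whether a label is checked, and the Microsoft tenant decides which list applies. The sketch assumes one common extension per file type and detection by extension; those choices, the tenant names, and connector_blocks are hypothetical.

```python
from pathlib import PurePosixPath

# Assumption: one representative extension per supported file type.
CHECKED_EXTENSIONS = {".docx", ".xlsx", ".pptx", ".pdf", ".mp4"}

# Hypothetical lookup keyed by Microsoft tenant, not by Claude organization.
BLOCKED_BY_TENANT = {"tenant-a": {"confidential"}}


def connector_blocks(path: str, label: str, tenant: str) -> bool:
    # File types outside the supported set are never checked.
    if PurePosixPath(path).suffix.lower() not in CHECKED_EXTENSIONS:
        return False
    # Only the account's tenant matters; Claude membership is not an input.
    return label in BLOCKED_BY_TENANT.get(tenant, set())


print(connector_blocks("plans/q4.docx", "confidential", "tenant-a"))  # True
print(connector_blocks("plans/q4.txt", "confidential", "tenant-a"))  # False
```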

Claude for Outlook can't check labels on messages in shared and delegated mailboxes. Files uploaded to Claude and files read locally in Claude Cowork aren't checked for labels.
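
Outside the connector, the coverage described so far can be summarized as a short lookup. This is a sketch that assumes the add-in's list has loaded; the surface names, mailbox values, and label_is_checked are hypothetical.

```python
# Hypothetical surface names for the four add-ins and the two unchecked paths.
ADD_INS = {"word", "excel", "powerpoint", "outlook"}
NEVER_CHECKED = {"upload", "cowork_local"}


def label_is_checked(surface: str, org_account: bool, mailbox: str = "own") -> bool:
    # Uploaded files and files read locally in Claude Cowork are not checked.
    if surface in NEVER_CHECKED:
        return False
    if surface not in ADD_INS:
        raise ValueError(f"unknown surface: {surface}")
    # Outlook can't check messages in shared or delegated mailboxes.
    if surface == "outlook" and mailbox in {"shared", "delegated"}:
        return False
    # Add-ins check labels when signed in with a Claude organization account.
    return org_account


print(label_is_checked("outlook", org_account=True))  # True
print(label_is_checked("outlook", org_account=True, mailbox="shared"))  # False
```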

An Owner turns on label blocking in claude.ai under Organization settings > Data and privacy > Blocked sensitivity labels by connecting a Microsoft tenant and adding labels. The person who connects the tenant needs one of the Microsoft admin roles listed in the Help Center article. Blocking in the add-ins starts after people close and reopen them. Microsoft's label guide covers how labels work.
