Dec 7, 2026

Bringing QuickBooks Financial Platform into Claude

Switch to the new Intuit QuickBooks plugin to catch up on your books in Claude, since the older QuickBooks connector stops working in January 2027.

Product: Claude
Feature: Plugins

You can keep using QuickBooks in Claude by switching to the new Intuit QuickBooks plugin, which replaces the older connector as it retires. The plugin lets you catch up on your books by categorizing transactions, matching them with invoices and bills, and reconciling your accounts with your bank statements.

To switch, add the Intuit QuickBooks plugin from Plugins and connect your Intuit account. You can also use the plugin to manage bills, see which customers owe you money, check whether you can cover payroll, and pull your profit and loss or cash flow reports.

The new Intuit QuickBooks plugin is available in the US on every Claude plan, on web and desktop. Accountants can also go to Plugins to add Intuit Accountant Suite, a separate plugin that is in beta in the US.

The older Intuit QuickBooks connector leaves Claude Marketplace on December 22, 2026, and stops working in January 2027.

Until the older connector stops working, you can still use it to send invoices, estimates, and payment links, and to get reports, bills, customers, payroll, and loan details. Once you've switched, move your automations and skills to the new plugin and disconnect the older connector.
