Your agent can now read and act in a browser your app hosts

A client toolset lets your agent read and act in a browser your application hosts.

Department: Engineering
Account type: API

If your agent needs only the web, browser_toolset_20260801 now lets it read a page directly instead of working from screenshots of an entire desktop.

This client toolset works inside the viewport of a browser your application hosts, where it reads the accessibility tree, elements, forms, and tabs. On top of screenshot-and-click control, it adds element references, form input, tab management, download reporting, and opt-in file upload.
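
To show how element references differ from clicking at pixel coordinates, here is a minimal sketch that walks a simplified accessibility tree, labels the interactive nodes, and fills a form field by label. It is an illustration only: Node, INTERACTIVE_ROLES, assign_refs, describe, and fill are all hypothetical and are not the toolset's actual schema or API.

```python
from dataclasses import dataclass, field


@dataclass
class Node:
    """Hypothetical, simplified accessibility-tree node."""
    role: str
    name: str = ""
    value: str = ""
    children: list["Node"] = field(default_factory=list)


# Only these roles receive a reference in this sketch.
INTERACTIVE_ROLES = {"button", "link", "textbox"}


def assign_refs(root: Node) -> dict[str, Node]:
    """Label interactive nodes ref_1, ref_2, ... in document order."""
    refs: dict[str, Node] = {}
    stack = [root]
    while stack:
        node = stack.pop()
        if node.role in INTERACTIVE_ROLES:
            refs[f"ref_{len(refs) + 1}"] = node
        # Push children in reverse so the first child is visited first.
        stack.extend(reversed(node.children))
    return refs


def describe(refs: dict[str, Node]) -> str:
    """Render the references as text an agent could read."""
    return "\n".join(f'{n.role} "{n.name}" [{ref}]' for ref, n in refs.items())


def fill(refs: dict[str, Node], ref: str, text: str) -> None:
    """Set a text field's value by reference rather than by coordinates."""
    node = refs[ref]
    if node.role != "textbox":
        raise ValueError(f"{ref} is not a text field")
    node.value = text


page = Node("form", "Login", children=[
    Node("heading", "Welcome"),
    Node("textbox", "Email"),
    Node("button", "Sign in"),
])
refs = assign_refs(page)
print(describe(refs))
# textbox "Email" [ref_1]
# button "Sign in" [ref_2]
fill(refs, "ref_1", "user@example.com")
```

In this sketch, a reference names an element by its role and label, so the action does not depend on where the element appears on screen.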

Your application, not Anthropic, runs the browser actions, so the browser stays in your environment.
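
One way to picture this split is a small dispatcher on your side that receives a requested action, runs it locally, and returns a result. The sketch below uses an in-memory stand-in for a real browser and keeps file upload off unless the host opts in. HostedBrowser and allow_upload are the sketch's own names, and it builds only the `content` and `is_error` parts of a tool result.

```python
class HostedBrowser:
    """Hypothetical in-memory stand-in for a browser your app hosts."""

    def __init__(self, allow_upload: bool = False) -> None:
        self.allow_upload = allow_upload  # upload stays off unless opted in
        self.tabs = [
            {"tab_id": "tab-1", "title": "", "url": "about:blank", "active": True}
        ]
        self.uploads: list[str] = []

    def execute(self, name: str, tool_input: dict) -> dict:
        """Run one requested action locally and return its result."""
        if name == "list_tabs":
            state = {"type": "browser_state", "tabs": [dict(t) for t in self.tabs]}
            return {"content": [state]}
        if name == "new_tab":  # its input is empty
            tab_id = f"tab-{len(self.tabs) + 1}"
            for tab in self.tabs:
                tab.pop("active", None)
            self.tabs.append(
                {"tab_id": tab_id, "title": "", "url": "about:blank", "active": True}
            )
            state = {
                "type": "browser_state",
                "tabs": [dict(t) for t in self.tabs],
                "state_changes": [{"type": "tab_opened", "tab_id": tab_id}],
            }
            return {"content": [state]}
        if name == "file_upload":
            if not self.allow_upload:
                return {"content": "file upload is not enabled", "is_error": True}
            self.uploads.extend(tool_input.get("paths", []))
            return {"content": "file uploaded"}
        # Report unrecognized requests instead of guessing at them.
        return {"content": f"unknown action: {name}", "is_error": True}


browser = HostedBrowser()
opened = browser.execute("new_tab", {})
denied = browser.execute("file_upload", {"paths": ["report.pdf"]})
print(opened["content"][0]["state_changes"])  # [{'type': 'tab_opened', 'tab_id': 'tab-2'}]
print(denied)  # {'content': 'file upload is not enabled', 'is_error': True}
```

Because every request passes through code you control in this design, your application decides what actually runs and what gets reported back.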
