
To start, type /buddy in Claude Code.
Now hatching on Pro, Max, and Ultra accounts through Jan 3.

Salesforce in Claude is now generally available on Team and Enterprise plans, with new skills for Marketing, Revenue Cloud, and B2B Commerce.

SSH sessions in Claude Desktop's Code tab are now generally available, so you can run Claude Code on a remote machine you manage.
We're testing a way for Claude Code to react to events from MCP servers, and we'd like your feedback.
You can now go from an idea to a design in the same Claude conversation, so we closed the separate site at claude.ai/design on December 14, 2026.
Home puts next steps for your organization on one page.
With the generally available Plugins API, Claude Enterprise admins can now manage their organization's plugins from their own tools and release pipelines.
You can now move your own chats into your private projects, in beta on Pro, Max, and Ultra plans.
In the Claude app for iPhone, iPad, and Android, you can now ask Claude for a personal Home Screen widget, in beta on Pro, Max, and Ultra plans.
