Beta · May 13, 2026

Cache diagnostics tells you why a prompt cache missed

A new public beta reports where your prompt diverged from the previous turn, so a cache miss is no longer a guess.

Department: Engineering
Account type: API

When a request misses the prompt cache, you can now ask why.

Pass diagnostics.previous_message_id on a Messages request and the API reports a cache_miss_reason that shows whether the model, system prompt, tools, or messages changed from the previous turn. It also reports how many tokens missed the cache, so finding the cause in a long prompt isn't guesswork.
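
Here is a minimal sketch of both sides of that exchange: adding the field to a request body, then reading the reason from the parsed response. The dotted name maps to a nested JSON object, and the ID to pass is the id of the previous turn's response, or null on the first turn to opt in. The helpers build_turn and find_field are hypothetical, max_tokens is an arbitrary value, and cache settings are left out.

```python
from typing import Any, Optional


def build_turn(
    model: str,
    system: str,
    messages: list,
    tools: Optional[list] = None,
    previous_message_id: Optional[str] = None,
) -> dict:
    """Hypothetical helper: build a Messages request body for one turn."""
    body = {
        "model": model,
        "max_tokens": 1024,  # Assumption: arbitrary illustrative limit.
        "system": system,
        "messages": messages,
    }
    if tools:
        body["tools"] = tools
    # diagnostics is a nested object. previous_message_id holds the id of the
    # previous turn's response, or None (null) on the first turn to opt in.
    body["diagnostics"] = {"previous_message_id": previous_message_id}
    return body


def find_field(node: Any, name: str) -> Any:
    """Hypothetical helper: return the first non-null value stored under
    `name` anywhere in parsed JSON, or None if there is none."""
    if isinstance(node, dict):
        if node.get(name) is not None:
            return node[name]
        children = node.values()
    elif isinstance(node, list):
        children = node
    else:
        return None  # Scalars have no children to search.
    for child in children:
        found = find_field(child, name)
        if found is not None:
            return found
    return None
```

With a parsed response in hand, find_field(response, "cache_miss_reason") returns the reason, or None if the response has none. The helper searches the whole response; the exact path is diagnostics.cache_miss_reason, so you can also read it directly.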

Cache diagnostics is in public beta. To enable it, send the cache-diagnosis-2026-04-07 header with your request.
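
One way to opt in over plain HTTP is sketched here with the standard library. The beta name is sent as the value of an anthropic-beta header, along with the x-api-key and anthropic-version headers, and make_request and send are hypothetical helpers.

```python
import json
import urllib.request

API_URL = "https://api.anthropic.com/v1/messages"  # Messages endpoint URL.
BETA = "cache-diagnosis-2026-04-07"


def make_request(body: dict, api_key: str) -> urllib.request.Request:
    """Hypothetical helper: wrap a request body in a POST that opts in to the beta."""
    return urllib.request.Request(
        API_URL,
        data=json.dumps(body).encode("utf-8"),
        headers={
            "content-type": "application/json",
            "x-api-key": api_key,  # Auth header.
            "anthropic-version": "2026-10-21",  # API version header.
            "anthropic-beta": BETA,  # The beta name is this header's value.
        },
        method="POST",
    )


def send(body: dict, api_key: str) -> dict:
    """Hypothetical helper: send the request and return the parsed JSON response."""
    with urllib.request.urlopen(make_request(body, api_key), timeout=60) as resp:
        return json.load(resp)
```

Building the request separately from sending it lets you check the headers without a network call.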
