Cache diagnostics is now out of beta

See why a prompt cache missed with cache diagnostics, now out of beta on the Claude API.

Department: Engineering
Account type: API

Cache diagnostics is now out of beta on the Claude API. It compares consecutive requests and finds where the prompt prefix diverged, so you can see why a cache missed instead of guessing what changed in a long prompt.
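
To make the idea of a diverging prefix concrete, here is a toy sketch that treats a prompt as an ordered list of text segments. The helper first_divergence and the sample prompts are hypothetical and are not part of the API.

```python
from typing import Optional


def first_divergence(previous: list[str], current: list[str]) -> Optional[int]:
    """Hypothetical helper: index of the first segment that breaks the prefix."""
    for index, (old, new) in enumerate(zip(previous, current)):
        if old != new:
            return index
    # The current prompt dropped segments from the end of the previous one.
    if len(current) < len(previous):
        return len(current)
    # The previous prompt is an intact prefix of the current one.
    return None


# Made-up prompts: the system text changes between the two turns.
turn_1 = ["system: Today is Monday.", "user: Hi"]
turn_2 = ["system: Today is Tuesday.", "user: Hi", "assistant: Hello", "user: Thanks"]

print(first_divergence(turn_1, turn_2))  # prints 0
```

One changed word in the first segment breaks the shared prefix at index 0, even though the user message after it is identical.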

To opt in, include the diagnostics object on a Messages request. Send it on every turn, with previous_message_id set to null on the first, because a fingerprint is stored only for requests that include the object.
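
A minimal sketch of sending the object on every turn, assuming diagnostics is a top-level request field and that previous_message_id takes the id of the prior response. The helpers build_request and run_conversation, the model placeholder, and the offline fake_send stub are hypothetical; a real client would send the body to the Messages endpoint instead.

```python
import json
from typing import Callable, Optional


def build_request(messages: list[dict], previous_id: Optional[str]) -> dict:
    """Hypothetical helper: build a Messages request body that opts in."""
    return {
        "model": "YOUR_MODEL_ID",  # placeholder, not a real model name
        "max_tokens": 1024,
        "messages": list(messages),  # snapshot of the history so far
        # Assumption: top-level field. Python None serializes to JSON null.
        "diagnostics": {"previous_message_id": previous_id},
    }


def run_conversation(turns: list[str], send: Callable[[dict], dict]) -> list[dict]:
    """Hypothetical helper: send each turn and return the request bodies used."""
    messages: list[dict] = []
    sent: list[dict] = []
    previous_id: Optional[str] = None  # null on the first turn
    for text in turns:
        messages.append({"role": "user", "content": text})
        body = build_request(messages, previous_id)
        response = send(body)
        sent.append(body)
        messages.append({"role": "assistant", "content": response["content"]})
        # Assumption: the next turn points at this response's id.
        previous_id = response["id"]
    return sent


def fake_send(body: dict) -> dict:
    """Offline stub with made-up ids, so the sketch runs without a network."""
    return {"id": f"fake_id_{len(body['messages'])}", "content": "ok"}


requests_sent = run_conversation(["Hi", "Tell me more"], fake_send)
for request in requests_sent:
    print(json.dumps(request["diagnostics"]))
# prints {"previous_message_id": null}
# then   {"previous_message_id": "fake_id_1"}
```

Setting the object inside the request builder means no turn can skip it and leave the next request without a stored fingerprint to compare against.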

Responses to Messages requests always include the diagnostics field; it is null when the request didn't include the object.
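
Since the field is always present, a client can check for null rather than for a missing key. A small sketch, assuming the response field is named diagnostics; describe_diagnostics and the sample payloads are hypothetical, and the field's contents are treated as opaque because their shape isn't described here.

```python
import json


def describe_diagnostics(response: dict) -> str:
    """Hypothetical helper: turn the diagnostics field into one log line."""
    # Assumption: the key is named "diagnostics" and is always present.
    diagnostics = response["diagnostics"]
    if diagnostics is None:  # JSON null parses to None
        return "no diagnostics"
    # The inner shape is not assumed, so log it verbatim.
    return "diagnostics: " + json.dumps(diagnostics, sort_keys=True)


# Made-up payload for a request that did not include the object.
without_object = json.loads('{"id": "fake_id", "diagnostics": null}')
print(describe_diagnostics(without_object))  # prints no diagnostics
```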
