Quiz, translation, and link cards on mobile

The Claude apps for iPhone and Android can now answer with quiz, translation, and link cards, like those on claude.ai.

Product: Claude
Surface: Mobile

Image: Claude iPhone app with a quiz card, showing the wrong pick in red and the right answer, Oxygen, in green

The Claude apps for iPhone and Android can now show quiz, translation, and link cards, as on the web. The cards are rolling out.

The cards are generally available on Free, Pro, Max, and Team plans in the latest app version. On Team plans, admins can turn them off with the same setting that controls them on the web.
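
The availability rules above can be read as a single check. This is a rough sketch, not Claude's actual logic: the `Account` fields and the `cards_available` function are hypothetical. It covers only the plans listed above and ignores the ongoing rollout.

```python
from dataclasses import dataclass

# Plans named in this update.
SUPPORTED_PLANS = {"free", "pro", "max", "team"}


@dataclass(frozen=True)
class Account:
    """Hypothetical account record, for illustration only."""
    plan: str
    on_latest_app: bool
    admin_cards_enabled: bool


def cards_available(account: Account) -> bool:
    """Hypothetical check for whether an account meets the stated conditions."""
    if account.plan not in SUPPORTED_PLANS:
        raise ValueError("plan not named in this update")
    if not account.on_latest_app:
        return False
    # The admin setting is only consulted for Team plans.
    if account.plan == "team":
        return account.admin_cards_enabled
    return True
```

In this sketch, a Team account on the latest app with the setting turned off gets `False`, while a Pro account on the latest app gets `True`.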

As on the web, a link card loads only the site's icon, not the page or its image, and Claude writes the card's title and text. When you tap a link card, the app asks for confirmation before opening the link outside the app. On Android, links to a site you chose to remember open without asking.
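
One way to picture the link card behavior above is the minimal sketch below. It is not the apps' implementation: `LinkCard` and `needs_confirmation` are hypothetical names.

```python
from dataclasses import dataclass


@dataclass(frozen=True)
class LinkCard:
    """Hypothetical card: title and text come from Claude, not from the page."""
    url: str
    site: str
    title: str
    text: str


def needs_confirmation(card: LinkCard, platform: str, remembered: set) -> bool:
    """Return True if a tap should prompt before leaving the app."""
    # Only Android skips the prompt, and only for remembered sites.
    return not (platform == "android" and card.site in remembered)
```

In this sketch, a card for `https://example.com/article` prompts on iPhone every time, and prompts on Android unless its site is in the remembered set.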
