Beta · Nov 5, 2026

Centralized management is now available in beta

Centralized management, now in beta at admin.claude.com, lets you run single sign-on, SCIM, domains, and groups from the parent organization.

Product: Claude
Department: IT and admins
Account type: Enterprise, API

[Image: Parent organization Identity providers page with SSO and directory sync connected]

Centralized management is now available in beta and gives your parent organization its own admin console. The parent organization represents your company across its Claude Enterprise and Claude Platform organizations.

In that console, you manage single sign-on, directory sync (SCIM), domain verification, and groups once instead of in each organization. If your parent organization includes at least one Claude Enterprise organization, you can also create Compliance API keys with read access to data across organizations.

The console adds two roles: parent organization owner and parent organization admin. A company can also connect more than one identity provider. Each organization keeps its own members, roles, settings, and organization-level security controls.
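
One way to picture this split is a small data model: identity settings sit on the parent organization, while members and settings stay on each organization. This is an illustrative sketch, not a Claude API or schema; every class, field, method, and sample name in it is hypothetical.

```python
from dataclasses import dataclass, field


# Hypothetical model for illustration only; not a real Claude API or schema.
@dataclass
class Organization:
    name: str
    product: str  # assumed labels: "enterprise" or "platform"
    # Kept per organization: member roles, settings, and security controls.
    member_roles: dict[str, str] = field(default_factory=dict)
    settings: dict[str, str] = field(default_factory=dict)
    security_controls: dict[str, str] = field(default_factory=dict)


@dataclass
class ParentOrganization:
    organizations: list[Organization]
    # Managed once at the parent level; more than one provider is allowed.
    identity_providers: list[str] = field(default_factory=list)
    verified_domains: set[str] = field(default_factory=set)
    groups: dict[str, set[str]] = field(default_factory=dict)
    # Maps a person to a parent-level role (assumed labels: "owner" or "admin").
    parent_roles: dict[str, str] = field(default_factory=dict)

    def can_create_cross_org_compliance_keys(self) -> bool:
        """True when at least one organization is Claude Enterprise."""
        return any(org.product == "enterprise" for org in self.organizations)


# Sample data (hypothetical names).
mixed = ParentOrganization(
    organizations=[
        Organization("sales", "enterprise"),
        Organization("engineering", "platform"),
    ],
    identity_providers=["idp-a", "idp-b"],
)
platform_only = ParentOrganization([Organization("engineering", "platform")])

print(mixed.can_create_cross_org_compliance_keys())          # True
print(platform_only.can_create_cross_org_compliance_keys())  # False
```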

To start, an eligible admin of any organization under your parent goes to admin.claude.com and proposes the parent organization admins. Eligible admins of any remaining organizations approve.

Not every parent organization or organization is eligible yet, so check the setup guide before you start.

Earlier updates

Nov 5, 2026
Nov 4, 2026
Nov 3, 2026

Plugins auto-connect at Claude login

In beta and on eligible plans, plugins that an admin sets up now connect automatically when members with a matching email log in to Claude, with no sign-in page or re-authorization. This requires the plugin's MCP server to accept Claude as a trusted issuer.

Nov 2, 2026