Centralized management is now generally available

Centralized management is out of beta and now generally available, with support for more than one identity provider per company.

Department: IT and admins
Account type: Enterprise, API

Centralized management is now generally available on Enterprise plans on the web. To get started, go to admin.claude.com and begin setup.

Once your company enrolls, a parent organization sits above your Claude Enterprise and eligible Claude Platform organizations and manages their domains, single sign-on, directory sync (SCIM), and related security settings. Enrollment can't be undone.

Compliance API keys created at the parent can read data in every organization under it, and keys with the delete scope can also delete that data. Admins of individual organizations can no longer create keys that work across every organization, even if your company hasn't enrolled. Once your company enrolls with a Claude Enterprise organization, a parent organization owner can create these keys, and admins of individual organizations can't turn a disabled key back on.
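
These key rules can be written as a few simple checks, which may help when planning who holds which keys. This is a minimal sketch, not a Claude API: every name in it (Role, Company, the functions, and the "read" and "delete" strings) is hypothetical.

```python
from dataclasses import dataclass
from enum import Enum, auto


class Role(Enum):
    """Hypothetical labels for the two roles named in the update."""
    PARENT_OWNER = auto()
    ORG_ADMIN = auto()


@dataclass(frozen=True)
class Company:
    """Hypothetical model of the enrollment state the rules depend on."""
    enrolled: bool
    has_enterprise_org: bool


def can_create_cross_org_key(role: Role, company: Company) -> bool:
    # Admins of individual organizations never qualify, enrolled or not.
    # For a parent organization owner, False means "not stated",
    # which is not the same as "not allowed".
    return (
        role is Role.PARENT_OWNER
        and company.enrolled
        and company.has_enterprise_org
    )


def org_admin_blocked_from_reenabling(company: Company) -> bool:
    # True only for the case the update states. False means "not stated",
    # which is not the same as "allowed".
    return company.enrolled and company.has_enterprise_org


def parent_key_actions(scopes: set[str]) -> set[str]:
    # A key created at the parent can read data in every organization under it.
    actions = {"read"}
    # The delete scope adds deletion. The "delete" string is hypothetical.
    if "delete" in scopes:
        actions.add("delete")
    return actions
```

For example, can_create_cross_org_key returns False for Role.ORG_ADMIN whatever the company's enrollment state, and returns True for Role.PARENT_OWNER only when both Company fields are True.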

HIPAA-ready organizations can now enroll, with approval from their Primary Owner.

Support for more than one identity provider per company is also now generally available. It applies to parent organizations that include a Claude Enterprise organization or that contain only Claude Console organizations.
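
One way to read this eligibility rule is as a check on the types of organizations under the parent. This is a minimal sketch, not a Claude API: the function name and the "enterprise" and "console" labels are hypothetical.

```python
from collections.abc import Iterable


def multi_idp_available(org_types: Iterable[str]) -> bool:
    """Hypothetical check; org_types has one label per organization under the parent."""
    types = set(org_types)
    # Case 1: at least one Claude Enterprise organization.
    if "enterprise" in types:
        return True
    # Case 2: only Claude Console organizations.
    # False means the update doesn't list the combination.
    return types == {"console"}
```

Under this reading, a parent with both Claude Enterprise and Claude Console organizations qualifies through the first case.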
