Nov 20, 2026

Claude Code can now draw charts in the terminal

Easel, a new built-in mod, lets you ask Claude Code for a chart and adds charts under metrics results from MCP servers.

Surface: CLI
Department: Engineering
[Image: Claude Code terminal. A prompt asks for a chart and blue bars rank five regions, on sage green.]

Claude Code can now draw a chart in the terminal when you ask for one. You'll also see charts under metrics results from Model Context Protocol (MCP) servers.

To start, ask Claude Code for a chart. If you'd rather not see charts under MCP metrics results, turn them off in /config. The charts come from easel, a mod built into Claude Code.

Easel and the charts it draws are available in Claude Code 2.1.330 on Pro and Max plans and on eligible Team and Enterprise plans, on macOS and Linux.
