Dec 21, 2026

You can now choose a model and effort level in Claude Duet

Pick a model and effort level for Claude Duet on Pro, Max, and Ultra plans and, where your organization allows it, on Team plans.

Account type: Individual, Team
[Image: Claude Duet settings with Model set to Opus 5.6 and Effort set to Default, on a green background]

You can now choose a model and an effort level for Claude Duet in Settings. Your choice applies to chat and to tasks you start.

Model and effort selection is available on Pro, Max, and Ultra plans and, when your organization's settings allow it, on Team plans. The models you see depend on your plan and your organization's settings.