The Claude in Chrome side panel is now a Cowork session

Browser conversations are saved to your history, can use your skills and connectors, and can be continued in the Claude apps.

Product: Claude
[Image: Claude's Chrome side panel and desktop app showing the same invoice summary]

Open the Claude in Chrome side panel and you're now in a Claude Cowork session. Your work there is saved to your history, and your skills and connectors are available in the browser. You can start a task in a tab and finish it later in the Claude desktop, web, or mobile app.

The new side panel is available on Ultra, Max, and Team plans and is rolling out to Pro. On Enterprise plans, Claude in Chrome is off by default; an admin can turn it on and restrict it to approved domains.