Claude Academy is now available

Claude Academy is now generally available, bringing courses, tutorials, and completion badges for Claude and AI together in one place on the web.

Product
Claude

Claude Academy is now generally available at academy.claude.com, so you can learn about Claude and AI in one place. Previously, courses ran on a separate site, and other learning material was spread across claude.com and our docs. anthropic.com/learn now redirects to Claude Academy.

Anyone can browse courses and tutorials on the web without signing in. To track your progress and earn completion badges, select Sign in and use your Claude account.
