Claude API adds ramp limits

Ramp limits cap how fast your organization's token usage on a model can grow, and they're rolling out to Claude API organizations.

Department: Engineering
Account type: API

The Claude API now enforces ramp limits, which cap how fast your token usage on a model can grow. They're separate from your rate limits and are rolling out to organizations. Cache reads don't count toward ramp limits, and the Message Batches API isn't subject to them.
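To watch your own growth, you could keep a per-model tally that leaves out the two exempt kinds of traffic. Here's a minimal sketch. The function name and record shape are hypothetical, and the usage keys mirror the Messages API usage object.

```python
from collections import defaultdict


def tally_ramp_tokens(records):
    """Hypothetical helper: sum tokens per model, skipping exempt traffic.

    Each record is a (model, via_batch, usage) tuple.
    """
    totals = defaultdict(int)
    for model, via_batch, usage in records:
        if via_batch:
            continue  # Message Batches API traffic isn't subject to ramp limits
        # cache_read_input_tokens is left out because cache reads don't count.
        for key in ("input_tokens", "cache_creation_input_tokens", "output_tokens"):
            totals[model] += usage.get(key) or 0  # treat missing or null as 0
    return dict(totals)


# Made-up records; "model-a" is a placeholder model name.
records = [
    ("model-a", False, {"input_tokens": 100, "cache_read_input_tokens": 5000,
                        "output_tokens": 50}),
    ("model-a", True, {"input_tokens": 9000, "output_tokens": 900}),
]
print(tally_ramp_tokens(records))  # {'model-a': 150}
```

Comparing this tally from one time window to the next gives a rough view of how sharply your traffic on each model is climbing.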

After a sharp jump in traffic, a request can return a 429 rate_limit_error even when you're under your rate limits. On the Messages API, the response carries ramp_limit_exceeded in error.details.error_code. If you see it, wait the number of seconds given in the retry-after header, hold traffic steady at the level where requests succeed, then raise it gradually.
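One way a client could follow that wait, hold, and ramp sequence is sketched here. RampPacer, send_paced, and the send callable are hypothetical, and the growth, hold, and backoff values are illustrative guesses rather than documented thresholds. The sketch also assumes lowercase header names, a one-second fallback wait, and similarly sized requests, so that requests per second can stand in for token usage.

```python
import time


def is_ramp_limit(status, body):
    """True for a 429 rate_limit_error tagged ramp_limit_exceeded."""
    error = body.get("error") or {}
    details = error.get("details") or {}
    return (status == 429
            and error.get("type") == "rate_limit_error"
            and details.get("error_code") == "ramp_limit_exceeded")


class RampPacer:
    """Hypothetical pacer; the default values are assumptions to tune."""

    def __init__(self, rate, growth=1.05, hold=20, backoff=0.5):
        self.rate = rate         # target requests per second
        self.stable_rate = None  # last rate that survived a full hold period
        self.growth, self.hold, self.backoff = growth, hold, backoff
        self.streak = 0

    def on_success(self):
        self.streak += 1
        if self.streak >= self.hold:
            # The rate held steady, so record it and step up a little.
            self.stable_rate = self.rate
            self.rate *= self.growth
            self.streak = 0

    def on_ramp_limit(self):
        self.streak = 0
        if self.stable_rate is not None and self.stable_rate < self.rate:
            self.rate = self.stable_rate  # return to a level that worked
        else:
            self.rate *= self.backoff     # no lower known-good level: cut back


def send_paced(send, pacer, max_attempts=5, sleep=time.sleep):
    """send() is assumed to return (status, headers, parsed JSON body)."""
    for _ in range(max_attempts):
        sleep(1.0 / pacer.rate)  # space requests to match the target rate
        status, headers, body = send()
        if not is_ramp_limit(status, body):
            if status == 200:
                pacer.on_success()
            return status, body  # other errors go back to the caller
        pacer.on_ramp_limit()
        # Assumption: wait one second if the header is missing.
        sleep(float(headers.get("retry-after", 1)))
    raise RuntimeError("still ramp limited after retries")


# Simulated responses: one ramp-limit error, then a success.
limited = {"error": {"type": "rate_limit_error",
                     "details": {"error_code": "ramp_limit_exceeded"}}}
responses = iter([(429, {"retry-after": "3"}, limited), (200, {}, {})])
waits = []  # record the sleeps instead of actually waiting
pacer = RampPacer(rate=4.0)
status, _ = send_paced(lambda: next(responses), pacer, sleep=waits.append)
print(status, pacer.rate, waits)  # 200 2.0 [0.25, 3.0, 0.5]
```

Checking error_code keeps ramp-limit handling apart from ordinary rate-limit 429s, which this sketch returns to the caller unchanged.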

Earlier updates

Nov 10, 2026