Manage Claude Code deployments on your cloud provider with the Claude apps gateway

The self-hosted Claude apps gateway adds SSO login, central policy, role-based access, and per-user cost tracking.

Department: IT and admins
Account type: API
[Image: Claude apps gateway config with SSO sign-in and Google Cloud and Amazon Bedrock upstreams]

The Claude apps gateway is now available as a self-hosted control plane for running Claude Code on Amazon Bedrock, Google Cloud, or Microsoft Foundry, with corporate SSO login, centrally enforced policy, role-based access, and per-user cost attribution.

The gateway replaces per-developer cloud credentials, settings pushed to every laptop, and separate tooling for tracking who spent what. It runs as a single stateless container on Linux, backed by a PostgreSQL database. Onboarding a developer means adding them to your identity provider, and offboarding means removing them from it.
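A rough sketch of this stateless design. The gateway keeps no user directory of its own: it authorizes each request from the user's token, and when the identity provider disables a user and refuses the next refresh, the session ends within `session.ttl_hours`. The `Gateway` class, the token dict, and the email address are hypothetical. A Python set stands in for the identity provider, and time is a plain number of hours so the example runs on its own.

```python
TTL_HOURS = 1  # stand-in for session.ttl_hours


class Gateway:
    """Hypothetical stateless gateway: it keeps no user list itself."""

    def __init__(self, idp_members: set):
        self.idp_members = idp_members  # stand-in for the identity provider

    def sign_in_or_refresh(self, user: str, now: float):
        # The IdP refuses sign-in and refresh for a user it has removed.
        if user not in self.idp_members:
            return None
        return {"user": user, "expires": now + TTL_HOURS}

    def handle(self, token, now: float) -> bool:
        # Each request is authorized from the user's token.
        return token is not None and now < token["expires"]


idp_members = set()

gateway = Gateway(idp_members)
idp_members.add("ana@example.com")  # onboarding
token = gateway.sign_in_or_refresh("ana@example.com", now=0)
after_onboarding = gateway.handle(token, now=0)

# Simulate a container restart: a new instance reuses the same IdP.
gateway = Gateway(idp_members)
after_restart = gateway.handle(token, now=0.25)

idp_members.discard("ana@example.com")  # offboarding
before_expiry = gateway.handle(token, now=0.5)

token = gateway.sign_in_or_refresh("ana@example.com", now=TTL_HOURS)
after_offboarding = gateway.handle(token, now=TTL_HOURS)
```

Replacing the instance loses nothing here, because identity lives in the provider. Offboarding is not instant: the session ends within `session.ttl_hours` once the provider refuses the next refresh, so the timing of offboarding depends on session settings.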
