Claude auto-connect is now generally available

Once an admin turns on auto-connect, members with a matching account connect to supported apps on first use, with no sign-in screen.

Product: Claude
Department: IT and admins
Account type: Team, Enterprise
[Image: Helpdesk auto-connect setup with Claude-issued chosen as the identity source]

Claude auto-connect is now generally available on eligible Team and Enterprise plans. Members whose email matches an account in a connected app are connected the first time they use that app, with no sign-in screen or consent step.

An admin can turn it on for each supported connector by choosing Claude as the identity source. No identity provider or single sign-on (SSO) is needed in Claude, though each app's own requirements still apply. Claude checks organization membership only, not SSO, multi-factor authentication (MFA), or the connector's own sign-in rules. Setup needs one admin in Claude and one in the connected app. On some connectors, express admin setup takes one approval on the connected app's screen.
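
As a rough mental model, these conditions can be sketched as a single first-use check. This is a minimal sketch, not Claude's implementation or API: the `Connector` type, its fields, the `auto_connects` function, and the "claude" value are all hypothetical, and plan eligibility and app-specific requirements are left out.

```python
from dataclasses import dataclass


@dataclass
class Connector:
    """Hypothetical view of one supported connector's settings."""
    identity_source: str      # hypothetical value "claude" means Claude was chosen
    claude_admin_done: bool   # an admin completed setup in Claude
    app_admin_done: bool      # an admin completed setup in the connected app
    account_emails: set[str]  # emails of existing accounts in the connected app


def auto_connects(email: str, org_members: set[str], connector: Connector) -> bool:
    """Hypothetical check: does this member connect on first use without sign-in?"""
    # Auto-connect is set per connector and needs an admin on both sides.
    if connector.identity_source != "claude":
        return False
    if not (connector.claude_admin_done and connector.app_admin_done):
        return False

    # Members are matched by email.
    is_member = email in org_members
    has_account = email in connector.account_emails

    # No SSO, MFA, or connector sign-in rule is consulted here.
    return is_member and has_account


# Hypothetical data for illustration.
helpdesk = Connector("claude", True, True, {"ana@example.com"})
members = {"ana@example.com", "ben@example.com"}
print(auto_connects("ana@example.com", members, helpdesk))  # True
print(auto_connects("ben@example.com", members, helpdesk))  # False: no app account
```

In this sketch, organization membership is the only identity check on Claude's side, so someone who has an account in the app but is not on the member list would not auto-connect.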
