Three new role-based Claude certifications

Three new role-based Claude certifications are now available to Claude Partner Network members, joining Claude Certified Architect: Foundations.

Claude Partner Network members can now earn four role-based Claude certifications. The three new certifications are Claude Certified Associate: Foundations, Claude Certified Developer: Foundations, and Claude Certified Architect: Professional. They join the existing Claude Certified Architect: Foundations.

Exams are proctored, identity-verified, and delivered through Pearson Professional Assessments. People who pass receive a digital badge, so a services firm can show that its practitioners can design and deliver Claude solutions for clients.

Certification preparation courses are available in the Anthropic Partner Academy. Firms can apply to join the Claude Partner Network.
