Deprecated · Dec 21, 2026

The experimental advisor in Claude Code turns off in January

Starting January 5, 2027, the experimental advisor feature turns off when you use Claude Code through Anthropic's own API and apps. For now, you can turn it back on with an environment variable.

Starting January 5, 2027, the experimental advisor feature turns off in the Claude Code CLI, Claude Desktop, and VS Code when you use Claude Code through Anthropic's own API and apps. The exception is Claude Enterprise in AWS Marketplace, where this change does not apply.

Models have become much more capable since we introduced the advisor, so most tasks no longer need a second model's input. If you still want a second opinion from a stronger model, you can ask Claude to use a subagent with that model.

For now, you can turn the advisor back on with an environment variable. When it's on, advisor calls count toward your plan's usage limits or are billed, depending on your plan and the advisor model.

Earlier updates

Dec 19, 2026

Also shipped this week: December 14–18

Developers can now use the keyboard to select text and open links in Claude Code's fullscreen mode, and can bring back older messages in VS Code. Admins can set up company sign-in for Claude Code through their LLM gateway.

Dec 18, 2026