Beta · May 11, 2026

Agent view is now available in Claude Code

Run several Claude Code sessions in parallel, send them to the background, and see which ones need you, from one screen in the Claude Code CLI.

Surface: CLI
Department: Engineering

[Image: Claude Code agent view listing sessions that need input or are working, with a question open]

Agent view is now available in the Claude Code CLI, making it easier to run multiple Claude Code sessions in parallel without losing track of them. It gives you one list of every session you have: running, waiting on you, or done.

Each row shows the session, its last response, and when you last touched it. Select a row to peek at the last turn and answer inline, or press Enter to attach to that session.

To open agent view, press the left arrow key from any session or run `claude agents` in the CLI. Send an existing session to the background with `/bg`, or start a new one in the background with `claude --bg`. Agent view is a research preview on Pro, Max, Team, Enterprise, and Claude API plans.
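
Here is a minimal sketch of how these commands could fit together when you want several sessions running at once. The helper name `start_bg_sessions` is hypothetical and not part of Claude Code. `claude --bg` accepts a prompt as a positional argument and starts a session that goes straight to the background.

```shell
# Hypothetical helper (not part of Claude Code): starts one background
# session for each argument it receives.
start_bg_sessions() {
  for task in "$@"; do
    # `claude --bg` takes the prompt as a positional argument.
    # Stop at the first session that fails to start.
    claude --bg "$task" || return 1
  done
}
```

With the helper defined, you might run `start_bg_sessions "fix the failing test" "update the README"` (both prompts are made-up examples), then `claude agents` to see which sessions are running, waiting on you, or done.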
