Beta · Jun 18, 2026

Claude Code can turn its work into shareable artifacts

Capture a session as a live web page, like a PR walkthrough or a dashboard, that updates as the work moves on.

Feature: Artifacts
Department: Engineering
Account type: Team, Enterprise
[Image: Claude Code terminal publishing a returns dashboard as an artifact with a claude.ai link]

Claude Code can now capture its work as an artifact: a live, interactive web page built from your full session context. Think pull request walkthroughs, system explainers, dashboards, and release checklists that update as the session works.

Every artifact is private to its author by default. Admins can manage access with an organization-level toggle and role-based scoping, set retention policies, and get visibility into artifacts through the Compliance API.

Artifacts are in beta for Team and Enterprise organizations and are available from the Claude Code CLI and desktop app. The pages open in any browser.
