Auto mode is becoming the default mode in Claude Code

From August 14, new sessions on Pro, Max, and Team run in auto mode. As of August 7, those plans are no longer charged for the auto mode classifier's overhead.

Department: Engineering
Account type: Individual, Team
[Image: a new Claude Code session launched with "claude", its mode line already reading "auto mode on"]

Starting August 14, new Claude Code sessions on Pro, Max, and Team plans run in auto mode. If you have pinned a default, nothing changes. If you chose a different default yourself, a one-time prompt may ask whether you'd like to switch.
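
These rules can be read as a short decision procedure. This is a minimal sketch of one reading, not Claude Code's actual logic. The function, its parameters, the plan strings, and the "previous" mode name are hypothetical. It also assumes the year is 2026 and that a default you chose yourself stays in effect until you accept the prompt.

```python
from datetime import date
from typing import Optional, Tuple

# Assumption: the year. The announcement gives only "August 14".
ROLLOUT_DATE = date(2026, 8, 14)
# Hypothetical identifiers for the three plans that get the new default.
AUTO_DEFAULT_PLANS = {"pro", "max", "team"}
# Hypothetical placeholder for whichever mode new sessions used before.
PREVIOUS_DEFAULT = "previous"


def starting_mode(
    plan: str,
    today: date,
    pinned: Optional[str] = None,
    chosen: Optional[str] = None,
    already_prompted: bool = False,
) -> Tuple[str, bool]:
    """Hypothetical helper: return (mode, whether a switch prompt may appear)."""
    # A pinned default always wins and never triggers a prompt.
    if pinned is not None:
        return pinned, False

    # Other plans, and any date before the rollout, keep their existing behavior.
    if plan not in AUTO_DEFAULT_PLANS or today < ROLLOUT_DATE:
        return chosen or PREVIOUS_DEFAULT, False

    # Assumption: a self-chosen mode is kept until the user agrees to switch.
    # The prompt is offered at most once.
    if chosen is not None and chosen != "auto":
        return chosen, not already_prompted

    # No other preference is set, so the session starts in auto mode.
    return "auto", False


print(starting_mode("pro", date(2026, 8, 14)))  # ('auto', False)
```

The second value means only that a prompt may appear, since the prompt is not guaranteed.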

The auto mode classifier uses a small number of extra tokens per tool call. As of August 7, we no longer charge Claude Code users on Pro, Max, and Team plans for that overhead.

Auto mode stays opt-in on Claude Enterprise, the Claude API, Claude Platform on AWS, Amazon Bedrock, Google Cloud, and Microsoft Foundry. Enterprise admins can make it the default through managed settings.
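
For admins, here is a minimal sketch of generating such a managed setting. It assumes managed settings are JSON, that the key is "permissions.defaultMode", and that it accepts the value "auto". The helper function is hypothetical. Check the key and value against the current settings reference before deploying.

```python
import json


def render_managed_settings(default_mode: str) -> str:
    """Hypothetical helper: serialize a settings fragment that sets the default mode."""
    # Assumption: the key path and JSON format; verify against the settings reference.
    settings = {"permissions": {"defaultMode": default_mode}}
    return json.dumps(settings, indent=2)


# Assumption: "auto" is the value that selects auto mode.
rendered = render_managed_settings("auto")
print(rendered)
```

The sketch prints the fragment rather than writing a file, so you can merge it into any managed settings you already deploy.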
