Claude Code's file tools can refuse edits outside your working directories

A new setting makes Write, Edit, and NotebookEdit refuse paths outside your working directories, in every permission mode.

Claude Code's Write, Edit, and NotebookEdit tools can now refuse paths outside your working directories, in every permission mode. Set permissions.blockWritesOutsideWorkingDirectories and those three tools write only inside your working directories. The setting doesn't cover shell commands, MCP tools, or hooks. To limit where shell commands write, use sandboxing.
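
Here's a minimal sketch of turning the setting on without losing what's already in a settings file. It assumes the dotted name maps to a key nested under "permissions", that the value is the boolean true, and that the file is JSON at a path like .claude/settings.json. The helper enable_write_block is hypothetical, not part of Claude Code.

```python
import json
import tempfile
from pathlib import Path


def enable_write_block(settings_path: Path) -> dict:
    """Hypothetical helper: turn the setting on and keep every other key."""
    settings = {}
    if settings_path.exists():
        settings = json.loads(settings_path.read_text(encoding="utf-8"))

    # Assumption: the dotted name is a nested key that takes a boolean.
    permissions = settings.setdefault("permissions", {})
    permissions["blockWritesOutsideWorkingDirectories"] = True

    # Create the parent folder if needed, then write the merged settings back.
    settings_path.parent.mkdir(parents=True, exist_ok=True)
    settings_path.write_text(json.dumps(settings, indent=2) + "\n", encoding="utf-8")
    return settings


# Demo in a throwaway folder, starting from an example file with one existing rule.
with tempfile.TemporaryDirectory() as tmp:
    path = Path(tmp) / ".claude" / "settings.json"  # assumed location
    path.parent.mkdir()
    path.write_text('{"permissions": {"allow": ["Read"]}}', encoding="utf-8")
    result = enable_write_block(path)
    on_disk = json.loads(path.read_text(encoding="utf-8"))

print(json.dumps(result))
# {"permissions": {"allow": ["Read"], "blockWritesOutsideWorkingDirectories": true}}
```

Merging into the existing "permissions" object, rather than overwriting the file, keeps any rules you've already set.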

Reads already have a matching setting. The new write setting requires Claude Code 2.1.314 or later, and an organization can deploy it through managed settings.
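
If you're rolling this out across machines, a small check can confirm that each install meets the 2.1.314 minimum. This sketch assumes you already have the installed version as text containing a major.minor.patch number. The helper supports_write_block and the sample versions other than 2.1.314 are hypothetical.

```python
import re

MINIMUM = (2, 1, 314)  # minimum version for the write setting


def supports_write_block(version_text: str) -> bool:
    """Hypothetical helper: True if the version is 2.1.314 or later."""
    # Assumption: the text contains a major.minor.patch number.
    match = re.search(r"(\d+)\.(\d+)\.(\d+)", version_text)
    if match is None:
        raise ValueError(f"no version number in {version_text!r}")
    # Compare integer tuples so each part is ordered numerically.
    return tuple(int(part) for part in match.groups()) >= MINIMUM


print(supports_write_block("2.1.314"))  # True
print(supports_write_block("2.1.40"))   # False (made-up older version)
print(supports_write_block("2.2.0"))    # True (made-up newer version)
```

Comparing numbers matters here: as plain strings, "2.1.40" sorts after "2.1.314" and would wrongly pass.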
