Enterprise custom roles now cover cloud sessions and Remote Control

Owners can control access to Claude Code cloud sessions and Remote Control by role.

Department: IT and admins
Account type: Enterprise
[Image: a custom role's Capabilities tab with Claude Code cloud sessions and Remote Control turned on]

Claude Code cloud sessions and Remote Control are now permissions in Enterprise custom roles, so you can roll them out to the teams that are ready instead of the whole organization at once. To set them, edit a custom role in your admin settings and open its Capabilities tab.

When you turn on either feature in admin settings, you're asked to confirm and shown the custom roles that have that permission, so you can see who gets access before the change takes effect.
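One way to picture how the admin setting and the role permission fit together is the minimal sketch below. It assumes a role gets access only when the feature is turned on in admin settings and the role has the matching permission. The permission identifiers, role names, and functions are all hypothetical and are not a real API.

```python
from dataclasses import dataclass

# Hypothetical identifiers for the two permissions.
CLOUD_SESSIONS = "cloud_sessions"
REMOTE_CONTROL = "remote_control"


@dataclass(frozen=True)
class CustomRole:
    """Hypothetical model of a custom role and the permissions set on it."""
    name: str
    permissions: frozenset


def roles_with_permission(roles, permission):
    """Names of the roles a confirmation step would list for this permission."""
    return [role.name for role in roles if permission in role.permissions]


def has_access(role, permission, enabled_features):
    """Assumption: access needs both the admin setting and the role permission."""
    return permission in enabled_features and permission in role.permissions


# Hypothetical roles at different stages of a rollout.
roles = [
    CustomRole("Platform", frozenset({CLOUD_SESSIONS, REMOTE_CONTROL})),
    CustomRole("Data", frozenset({CLOUD_SESSIONS})),
    CustomRole("Support", frozenset()),
]

# Preview who is affected before turning on Remote Control.
preview = roles_with_permission(roles, REMOTE_CONTROL)
print(preview)  # ['Platform']
```

Under that assumption, the list shown at confirmation is exactly the set of custom roles that gain access once the feature is on.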
