Claude Code cloud sessions are now generally available

Claude Code cloud sessions, formerly Claude Code on the web, are now generally available after their research preview.

Surface: Web
Department: Engineering

Claude Code cloud sessions are now out of research preview. They run on Anthropic-managed cloud infrastructure and keep working when your laptop is closed, so you can hand off a task and step away instead of leaving your computer on until it finishes.

Cloud sessions are available on Pro, Max, and Team plans, and to Enterprise users with premium seats or Chat + Claude Code seats. Start one at claude.ai/code, from the Code tab in the Claude mobile app, from the desktop app, or by running claude --cloud in a terminal.
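
For the terminal route, here is a minimal sketch that checks for the CLI before starting a session. Only the claude --cloud command comes from this announcement. The function name start_cloud_session is hypothetical, and the sketch assumes the CLI is already signed in to an eligible plan.

```shell
# Hypothetical helper (not part of Claude Code): start a cloud session
# from the terminal. Assumes the CLI is signed in to an eligible plan.
start_cloud_session() {
  # Stop with a clear message if no "claude" command can be found.
  if ! command -v claude >/dev/null 2>&1; then
    echo "claude CLI not found on PATH" >&2
    return 1
  fi

  # Start the session in the cloud rather than on this machine.
  claude --cloud
}
```

Once the function is defined in your shell, run start_cloud_session. It either runs claude --cloud or returns a nonzero status if the CLI is missing.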

Existing Pro and Max subscribers get a one-time credit for cloud sessions ($100 on Pro, $250 on Max) that is separate from usage limits. Claim it by October 7, 2026 at claude.ai/code/claim-credit or with /claim-credit in the CLI; credits expire November 4, 2026. Terms apply.
