Beta · Nov 12, 2026

Code Mode trims tool output in Claude Code

With a new experimental opt-in in Claude Code, Claude can write JavaScript that calls your tools, including MCP tools, and read back only what it needs.

Department: Engineering

Claude Code now has Code Mode, an experimental opt-in in which Claude writes JavaScript that makes several tool calls in one step. Without Code Mode, Claude calls tools such as Bash, Read, or Edit directly and reads each result before deciding what to do next.
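
To give a feel for "several tool calls in one step", here is a minimal sketch of the kind of script Claude might write. The tools object, its listFiles and read methods, and the sample files are hypothetical stand-ins, not Code Mode's actual interface.

```javascript
// Hypothetical sample project, kept in memory so the sketch runs anywhere.
const files = {
  "src/a.js": "// TODO: handle errors\nrun();\n",
  "src/b.js": "run();\n",
  "src/c.js": "// TODO: add tests\n",
};

// Hypothetical tool wrappers; the real Code Mode interface may look different.
const tools = {
  listFiles: async () => Object.keys(files),
  read: async (path) => files[path],
};

// One step: list the files, read each one, and keep only the matching paths.
async function filesWithTodos() {
  const paths = await tools.listFiles();
  const contents = await Promise.all(paths.map((path) => tools.read(path)));
  return paths.filter((_, i) => contents[i].includes("TODO"));
}

filesWithTodos().then((paths) => console.log(paths.join(", ")));
// prints "src/a.js, src/c.js"
```

In this sketch, four tool calls (one listing and three reads) run inside a single script, and only the two matching paths come back.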

The code can call MCP tools, use one result in the next call, and return only the part Claude needs to read. Ask how many messages are in a Slack thread, and Claude gets back a number instead of the whole thread. You still see the tool calls, and Ctrl+O shows the code.
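
The Slack question could look roughly like the sketch below, where the first result feeds the second call and only a count is returned. The slack object, its findThread and getMessages methods, and the sample thread are assumptions made up for illustration, not a real MCP server's tools.

```javascript
// Hypothetical sample data standing in for a Slack workspace.
const threads = {
  t1: { title: "release planning", messages: ["Ship Friday?", "Yes", "Agreed"] },
};

// Hypothetical MCP tool wrappers; real tool names and shapes will differ.
const slack = {
  findThread: async (title) =>
    Object.keys(threads).find((id) => threads[id].title === title),
  getMessages: async (id) => threads[id].messages,
};

async function countThreadMessages(title) {
  // First call: look up the thread ID by its title.
  const id = await slack.findThread(title);
  if (id === undefined) {
    throw new Error(`No thread titled "${title}"`);
  }
  // Second call: use that ID to fetch the full thread.
  const messages = await slack.getMessages(id);
  // Return only the count; the message text stays inside the script.
  return messages.length;
}

countThreadMessages("release planning").then((n) => console.log(n)); // prints 3
```

The return value is one number whether the thread holds three messages or three hundred.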

Code Mode is off by default and may change or be removed in any release. It works in interactive terminal sessions with a Claude subscription or Claude Console account, on Claude Opus 5.5, Claude Sonnet 5.5, Claude Haiku 5.5, or Claude Fable 5.2.

It isn't available through gateways, or for organizations that use the HIPAA configuration or zero data retention. To try it, set

CLAUDE_CODE_EXPERIMENTAL_CODE_MODE=1

and run claude on version 2.1.323 or later. The Code Mode docs list other requirements.
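
If you start Claude Code from a script, one way to opt in for a single session is to set the variable only on the child process. This Node.js sketch assumes a POSIX system with claude on your PATH; the codeModeEnv and launchClaude helpers and the --launch argument are hypothetical.

```javascript
const { spawn } = require("node:child_process");

// Hypothetical helper: copy an environment and add the Code Mode opt-in.
function codeModeEnv(baseEnv) {
  return { ...baseEnv, CLAUDE_CODE_EXPERIMENTAL_CODE_MODE: "1" };
}

// Hypothetical helper: start claude, assumed to be on the PATH.
// Inheriting stdio attaches it to the current terminal so it stays interactive.
function launchClaude() {
  return spawn("claude", [], { env: codeModeEnv(process.env), stdio: "inherit" });
}

// --launch is an argument to this script only, not a claude flag.
if (process.argv.includes("--launch")) {
  launchClaude();
}
```

Because the variable is set on a copy of the environment, other sessions keep the default, with Code Mode off.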

Update, December 10: Code Mode now also works through cloud providers such as Amazon Bedrock, Google Cloud's Agent Platform, and Microsoft Foundry, on version 2.1.331 or later. See the requirements for more details.
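
With this update, the minimum version depends on how you connect. The sketch below compares a version against the two minimums, assuming plain major.minor.patch strings; the meetsMinimum helper and the "direct" and "cloud" labels are hypothetical, and it checks only the version, not the other requirements.

```javascript
// Minimum versions from this post. The keys are hypothetical labels:
// "direct" is a Claude subscription or Claude Console account,
// "cloud" is a cloud provider such as Amazon Bedrock.
const MINIMUM_VERSION = { direct: "2.1.323", cloud: "2.1.331" };

// Hypothetical helper; assumes plain major.minor.patch version strings.
function meetsMinimum(version, access) {
  const have = version.split(".").map(Number);
  const need = MINIMUM_VERSION[access].split(".").map(Number);
  for (let i = 0; i < need.length; i++) {
    // The first part that differs decides the comparison.
    if (have[i] !== need[i]) {
      return have[i] > need[i];
    }
  }
  // Every part matches, so the version is exactly the minimum.
  return true;
}

console.log(meetsMinimum("2.1.325", "direct")); // prints true
console.log(meetsMinimum("2.1.325", "cloud")); // prints false
```

Comparing the parts as numbers matters: as strings, "2.1.40" would sort after "2.1.323" even though it is the older version.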
