Admins can block specific models in Claude Code

A new managed setting blocks specific models, even when your list of available models allows them.

Department: IT and admins
Account type: Team, Enterprise, API
[Image: Claude Code managed-settings.json, with the deniedModels entry blocking claude-opus-5-5 highlighted]

Admins can now use the deniedModels managed setting to block specific models in Claude Code, even when availableModels allows them.
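
Here's a minimal sketch of that precedence, assuming both settings hold lists of model names. The is_allowed helper and the name hypothetical-other-model are made up for illustration, and the plain string comparison is a simplification, not Claude Code's own matching logic.

```python
import json

# Assumed shape of managed-settings.json: both keys hold lists of model names.
# "hypothetical-other-model" is a placeholder, not a real model.
managed_settings = {
    "availableModels": ["claude-opus-5-5", "hypothetical-other-model"],
    "deniedModels": ["claude-opus-5-5"],
}


def is_allowed(model, settings):
    """Hypothetical helper: a deny entry wins over an allow entry."""
    if model in settings.get("deniedModels", []):
        return False  # blocked even if availableModels lists it
    # Simplification: plain string comparison against the allow list.
    return model in settings.get("availableModels", [])


print(json.dumps(managed_settings, indent=2))  # the settings rendered as JSON
print(is_allowed("claude-opus-5-5", managed_settings))  # False
print(is_allowed("hypothetical-other-model", managed_settings))  # True
```

Because the deny check runs first in this sketch, you can block one model without editing your list of available models.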

If your team approves each model before it's used, set availableModelsMatch to exact. Each availableModels entry then allows only the version it names, so new releases stay blocked until you list them.
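
That approval flow can be sketched as follows: availableModels is a list of entries, and exact means a model ID entry permits only the version it names. The model names and the allowed_exact helper are hypothetical, and only the exact mode is modeled, leaving out dated IDs and family aliases.

```python
# Shape of managed-settings.json; the model names are placeholders.
managed_settings = {
    "availableModels": ["hypothetical-model-1"],
    "availableModelsMatch": "exact",
}


def allowed_exact(model, settings):
    """Hypothetical helper: allow a model only if an entry names its version."""
    if settings.get("availableModelsMatch") != "exact":
        raise ValueError("this sketch models only the exact match mode")
    return model in settings.get("availableModels", [])


new_release = "hypothetical-model-1-1"

# The new release shares a prefix with the listed entry but is not named by it.
before_approval = allowed_exact(new_release, managed_settings)

# Approving the release means adding its name to the list.
managed_settings["availableModels"].append(new_release)
after_approval = allowed_exact(new_release, managed_settings)

print(before_approval, after_approval)  # False True
```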
