Claude Code can now keep working instead of stopping at a permission prompt

With one setting, a call that would wait for your approval is denied and the turn goes on, so unattended sessions stop less often.

Department: Engineering

An unattended Claude Code session no longer has to stop and wait at a permission prompt. Set permissions.denyInsteadOfPrompting to true, and a tool call that would have waited for you is denied while the turn continues. Pair it with auto mode, and any call that would still need a prompt is denied.
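
To make the change in control flow concrete, here is a minimal sketch of a turn with the setting off and on. It is a simplified model of the behavior described, not Claude Code's implementation: the Verdict type, the run_turn function, and the sample calls are all hypothetical, and it assumes each call has already been classified as allow, deny, or ask.

```python
from enum import Enum


class Verdict(Enum):
    """Hypothetical result of the permission check for one tool call."""
    ALLOW = "allow"
    DENY = "deny"
    ASK = "ask"  # would normally show a permission prompt


def run_turn(calls, deny_instead_of_prompting):
    """Hypothetical model of a turn; returns (call name, outcome) pairs.

    Assumption: `calls` is a list of (name, Verdict) pairs classified up front.
    """
    outcomes = []
    for name, verdict in calls:
        if verdict is Verdict.ASK and not deny_instead_of_prompting:
            # Setting off: the turn stops here until someone answers.
            outcomes.append((name, "waiting"))
            break
        # Setting on: ASK is treated like DENY, and the loop moves on.
        outcome = "ran" if verdict is Verdict.ALLOW else "denied"
        outcomes.append((name, outcome))
    return outcomes


# Hypothetical sample calls, for illustration only.
sample = [
    ("read file", Verdict.ALLOW),
    ("install package", Verdict.ASK),
    ("run tests", Verdict.ALLOW),
]

print(run_turn(sample, deny_instead_of_prompting=False))
# [('read file', 'ran'), ('install package', 'waiting')]
print(run_turn(sample, deny_instead_of_prompting=True))
# [('read file', 'ran'), ('install package', 'denied'), ('run tests', 'ran')]
```

In this model the setting never lets an extra call through the permission check. It only replaces the wait with a denial, so later calls in the turn are still reached.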

Starting with Claude Code 2.1.319, the setting works in terminal sessions, -p runs, the VS Code extension, local desktop sessions, subagents, and agent teams.

You can set it in your user settings, or your organization can set it in managed settings; a repository can't set it for you. Turning it on also takes away Claude's question and plan tools, so leave it off when you want Claude to ask.
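
Since you may want to switch it per task, here is a small sketch that toggles the value in a settings file without touching other keys. It assumes the settings file is plain JSON and that the dotted name maps to a denyInsteadOfPrompting key nested under permissions; the helper name is hypothetical. The demo writes to a temporary directory so it doesn't change your real settings.

```python
import json
import tempfile
from pathlib import Path


def set_deny_instead_of_prompting(path: Path, enabled: bool) -> dict:
    """Hypothetical helper: update one key in a JSON settings file."""
    # Start from the existing settings so other keys are preserved.
    settings = json.loads(path.read_text(encoding="utf-8")) if path.exists() else {}
    # Assumption: the dotted name maps to this nested JSON key.
    settings.setdefault("permissions", {})["denyInsteadOfPrompting"] = enabled
    path.parent.mkdir(parents=True, exist_ok=True)
    path.write_text(json.dumps(settings, indent=2) + "\n", encoding="utf-8")
    return settings


# Demo against a throwaway file rather than a real settings file.
with tempfile.TemporaryDirectory() as tmp:
    demo_path = Path(tmp) / "settings.json"
    print(set_deny_instead_of_prompting(demo_path, True))
    # {'permissions': {'denyInsteadOfPrompting': True}}
```

To apply it for real, pass the path of your user settings file (assumed here to be ~/.claude/settings.json), with True before an unattended run and False when you want Claude to ask again.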
