Theme Claude Code on desktop

You can now theme Claude Code in the Claude desktop app with mods that set the Code tab's colors and put a backdrop behind your conversation.

Feature: Plugins
Surface: Desktop
Department: Engineering

Mods could already change what Claude Code does, and now they can change how the Code tab looks too. You can set the Code tab's colors, pick light or dark mode, and put a backdrop behind the conversation, including an animated one.

To start, ask Claude in a local Code tab session to make a mod, for example one that uses cream in light mode and dark brown in dark mode.

Theming is available now in the Code tab of the Claude desktop app, and changing colors needs Claude Code 2.1.324 or later.
