See your changes in a diff panel in Claude Code

In fullscreen mode, toggle /diff to open a panel beside the conversation that shows your uncommitted changes as Claude edits.

Surface: CLI
Department: Engineering
[Image: Claude Code's /diff panel listing refunds.js with one added line, beside a /diff prompt card]

In fullscreen mode, toggle /diff in Claude Code to open a panel beside the conversation that shows your uncommitted changes as Claude edits. You can review what Claude is doing while it does it and catch a wrong turn early, without switching windows or running git diff.
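
For a rough sense of what an uncommitted change like the one-line addition to refunds.js contains, here is a minimal sketch that compares a committed copy of a file with an edited copy using Python's standard difflib module. The file contents and the summary line are hypothetical, and difflib is only a stand-in: this does not show how Claude Code builds or lays out the panel.

```python
import difflib

# Hypothetical contents: only the file name refunds.js comes from the update.
committed = [
    "function refund(order) {",
    "  return order.total;",
    "}",
]
working = [
    "function refund(order) {",
    "  if (order.refunded) return 0;",
    "  return order.total;",
    "}",
]

# difflib is an assumed stand-in for illustration, not Claude Code's diff engine.
diff = list(difflib.unified_diff(
    committed,
    working,
    fromfile="a/refunds.js",
    tofile="b/refunds.js",
    lineterm="",
))

# Skip the two file header lines ("---" and "+++") before counting changes.
body = diff[2:]
added = sum(1 for line in body if line.startswith("+"))
removed = sum(1 for line in body if line.startswith("-"))

print("\n".join(diff))
# Hypothetical per-file summary format.
print(f"refunds.js +{added} -{removed}")  # prints "refunds.js +1 -0"
```

Lines starting with + are additions, lines starting with - are removals, and the unchanged lines around them give you the context to judge whether an edit is heading the right way.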
