Beta · May 28, 2026

Dynamic workflows let Claude Code run hundreds of subagents

Claude writes its own orchestration script, fans a big job out to parallel subagents, and checks their work before handing it back to you.

Department: Engineering

Some jobs are too big for one agent in one pass: a bug hunt across a whole service, or a migration that touches hundreds of files. Claude Code can now write an orchestration script and run tens to hundreds of subagents in parallel in a single session, checking the results before anything reaches you.
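To make that pattern concrete, here is a minimal sketch of the general shape: split the job per file, run the pieces concurrently, and verify each result before reporting. It is not the script Claude Code generates and uses no Claude Code API. The names run_subagent, verify, orchestrate, old_api, and new_api, along with the max_parallel cap, are all hypothetical, and a plain string replacement stands in for the subagent.

```python
import ast
import asyncio
from dataclasses import dataclass


@dataclass(frozen=True)
class Result:
    path: str
    new_source: str


async def run_subagent(path: str, source: str) -> Result:
    """Hypothetical stand-in for one subagent migrating one file."""
    await asyncio.sleep(0)  # yield control where real work would be awaited
    # Hypothetical migration: rename direct calls of old_api to new_api.
    return Result(path, source.replace("old_api(", "new_api("))


def verify(result: Result) -> bool:
    """Hypothetical check: the old name is gone and the file still parses."""
    if "old_api" in result.new_source:
        return False
    try:
        ast.parse(result.new_source)
    except SyntaxError:
        return False
    return True


async def orchestrate(
    files: dict[str, str], max_parallel: int = 50
) -> tuple[list[Result], list[Result]]:
    """Fan out one task per file, then split results into passed and failed."""
    # Assumed cap: at most max_parallel tasks hold the semaphore at once.
    limit = asyncio.Semaphore(max_parallel)

    async def bounded(path: str, source: str) -> Result:
        async with limit:
            return await run_subagent(path, source)

    # gather returns results in the same order as the input files.
    results = await asyncio.gather(*(bounded(p, s) for p, s in files.items()))

    passed: list[Result] = []
    failed: list[Result] = []
    for result in results:
        (passed if verify(result) else failed).append(result)
    return passed, failed


if __name__ == "__main__":
    demo = {
        "a.py": "old_api(1)\n",
        "b.py": "f = old_api\nf(2)\n",  # aliased use that the rename misses
    }
    ok, bad = asyncio.run(orchestrate(demo))
    print([r.path for r in ok])   # ['a.py']
    print([r.path for r in bad])  # ['b.py']
```

In this sketch the check is separate from the work: the stand-in subagent misses the aliased use in b.py, and the verification step flags that file instead of reporting it as done.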

To start one, ask Claude to create a workflow or turn on the ultracode setting. Dynamic workflows are available as a research preview on Max, Team, and Enterprise plans.
