Nov 10, 2026

Fast mode in Claude Code is now supported on Google Cloud

Available in the Global, US, and EU regions, with a fallback to standard speed if Google Cloud refuses fast mode.

Feature: Fast mode
Department: Engineering
Account type: API

[Image: Claude Code terminal on Fable 5.2 via Google Vertex AI shows /fast turning fast mode on]

You can now use fast mode in Claude Code on Google Cloud with Claude Fable 5.2 in the Global, US, and EU regions. If Google Cloud refuses fast mode, Claude Code falls back to standard speed. To use fast mode on Google Cloud, update to Claude Code 2.1.322 or later.
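
The version requirement, region list, and fallback can be pictured with a minimal sketch. It is not Claude Code's actual implementation: `FastModeRefused`, `send`, the function names, and the speed labels are hypothetical.

```python
from typing import Callable

MIN_VERSION = (2, 1, 322)              # minimum Claude Code version
FAST_REGIONS = {"global", "us", "eu"}  # regions where fast mode is supported


class FastModeRefused(Exception):
    """Hypothetical error standing in for Google Cloud refusing fast mode."""


def fast_mode_eligible(version: str, region: str) -> bool:
    """Hypothetical check; assumes a purely numeric, dotted version string."""
    # Compare as integers: as strings, "2.1.99" would sort after "2.1.322".
    parts = tuple(int(p) for p in version.split("."))
    return parts >= MIN_VERSION and region.lower() in FAST_REGIONS


def run(send: Callable[[str, str], str], prompt: str) -> str:
    """Try fast mode and retry at standard speed on refusal."""
    try:
        return send(prompt, "fast")
    except FastModeRefused:
        pass  # refused: fall through to standard speed
    return send(prompt, "standard")


def refusing_backend(prompt: str, speed: str) -> str:
    """Hypothetical backend that always refuses fast mode."""
    if speed == "fast":
        raise FastModeRefused()
    return f"{speed}: {prompt}"


if fast_mode_eligible("2.1.322", "EU"):
    print(run(refusing_backend, "hello"))  # prints "standard: hello"
```

In this sketch a refusal changes only the speed, and the request still completes.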
