Set a goal and Claude Code keeps working until it is met

The new /goal command takes a completion condition and keeps Claude looping across turns until that condition is true.

Surface: CLI
Department: Engineering
[Image: Claude Code terminal showing "/goal the tests pass", then "not yet met", then "Goal achieved"]

Run /goal with a completion condition, such as all tests passing, and Claude keeps looping until the condition is met, so you can step away instead of prompting it turn after turn. An overlay shows elapsed time, turns, and tokens as it works.
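
To make the behavior concrete, here is a minimal sketch of a loop that runs until a condition holds while tracking the same three counters as the overlay. It is not how Claude Code implements /goal: every name (Progress, run_until_goal, run_turn, goal_met), the max_turns cap, the choice to check the condition after each turn, and the token counts are hypothetical.

```python
import time
from dataclasses import dataclass
from typing import Callable, Tuple


@dataclass
class Progress:
    """Hypothetical counters mirroring the overlay: elapsed time, turns, tokens."""
    elapsed_s: float = 0.0
    turns: int = 0
    tokens: int = 0


def run_until_goal(
    run_turn: Callable[[], int],   # hypothetical: does one turn, returns tokens used
    goal_met: Callable[[], bool],  # hypothetical: checks the completion condition
    max_turns: int = 50,           # assumption: a cap so this sketch always stops
) -> Tuple[bool, Progress]:
    """Run turns until goal_met() is true or max_turns is reached."""
    progress = Progress()
    start = time.monotonic()
    while progress.turns < max_turns:
        progress.tokens += run_turn()
        progress.turns += 1
        progress.elapsed_s = time.monotonic() - start
        # Assumption: the condition is checked after each turn.
        if goal_met():
            return True, progress
    return False, progress


# Stand-in for "the tests pass": three failing tests, one fixed per turn.
failing = ["test_a", "test_b", "test_c"]


def fix_one_test() -> int:
    failing.pop()
    return 1200  # made-up token count, for illustration only


met, progress = run_until_goal(fix_one_test, lambda: not failing)
print(met, progress.turns, progress.tokens)  # True 3 3600
```

The sketch only stops early when goal_met returns true, which is why a condition with a clear yes-or-no answer, like a passing test suite, suits this pattern.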

It works in interactive sessions, in non-interactive runs with the -p flag, and over Remote Control.
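
For scripted use, the -p route might look like the sketch below. It assumes the claude executable is on your PATH and that /goal plus the condition is passed as the prompt argument; that exact form is an assumption, and the helpers goal_command and run_goal are hypothetical.

```python
import shlex
import subprocess
from typing import List


def goal_command(condition: str) -> List[str]:
    """Hypothetical helper: build the argument list for a -p run."""
    # Assumption: "/goal <condition>" is passed as a single prompt argument.
    return ["claude", "-p", f"/goal {condition}"]


def run_goal(condition: str) -> str:
    """Hypothetical helper: run the command, wait for it to exit, return stdout."""
    result = subprocess.run(
        goal_command(condition),
        capture_output=True,
        text=True,
        check=True,  # raise CalledProcessError on a nonzero exit code
    )
    return result.stdout


# Print the equivalent shell command without running it.
shell_line = shlex.join(goal_command("the tests pass"))
print(shell_line)  # claude -p '/goal the tests pass'
```

Passing the arguments as a list keeps the condition intact as one argument, even when it contains spaces or quotes.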
