Claude Code now summarizes long conversations you leave idle

Leave a long terminal conversation idle and Claude Code compacts it before the prompt cache runs out.

Surface: CLI
Department: Engineering
[Image: Claude Code terminal with a highlighted line reading "Compacted while idle, before the prompt cache expired"]

Step away from a long conversation in the terminal and Claude Code acts before the cache runs out. After about 54 minutes of idle time, it compacts (summarizes) any conversation of 200K tokens or more, just ahead of the one-hour prompt cache expiry, so your next message doesn't have to reprocess the whole conversation.
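
The trigger can be pictured as two checks, one on idle time and one on size. This is a rough sketch, not Claude Code's actual code: the 54-minute and 200K figures come from this update, while the function and constant names are hypothetical.

```python
# Hypothetical model of the idle-compaction trigger; all names are illustrative.
IDLE_TRIGGER_MINUTES = 54     # "about 54 minutes" idle
DEFAULT_MIN_TOKENS = 200_000  # default minimum conversation size


def should_compact(idle_minutes: float, tokens: int,
                   min_tokens: int = DEFAULT_MIN_TOKENS) -> bool:
    """Return True if a conversation passes both the idle and size checks."""
    # "200K tokens or more", so the minimum itself qualifies.
    large_enough = tokens >= min_tokens
    idle_long_enough = idle_minutes >= IDLE_TRIGGER_MINUTES
    return large_enough and idle_long_enough


print(should_compact(55, 250_000))  # True: large enough and idle long enough
print(should_compact(55, 120_000))  # False: below the token minimum
print(should_compact(30, 250_000))  # False: not idle long enough
```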

When it happens, you'll see a line that starts with "Compacted while idle". Set CLAUDE_CODE_IDLE_COMPACT_MIN_TOKENS to change the 200K-token minimum, or add "idleCompaction": false to settings.json to switch the feature off. Both options require Claude Code 2.1.290 or later.
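
If you script your setup, here is a minimal sketch of both controls. It assumes CLAUDE_CODE_IDLE_COMPACT_MIN_TOKENS is an environment variable that takes a plain integer, and that "idleCompaction" is a top-level key in settings.json. The helper names, the "existingKey" entry, and the 300,000 value are hypothetical, and the demo writes to a temporary file rather than your real settings.

```python
import json
import os
import tempfile
from pathlib import Path


def disable_idle_compaction(settings_path: Path) -> None:
    """Hypothetical helper: set "idleCompaction": false, keeping other keys."""
    settings = {}
    if settings_path.exists():
        settings = json.loads(settings_path.read_text(encoding="utf-8"))
    # Assumption: the key lives at the top level of settings.json.
    settings["idleCompaction"] = False
    settings_path.write_text(json.dumps(settings, indent=2) + "\n", encoding="utf-8")


def env_with_min_tokens(min_tokens: int) -> dict:
    """Hypothetical helper: copy the environment with a new token minimum."""
    # Assumption: the variable is read as a plain integer string.
    return {**os.environ, "CLAUDE_CODE_IDLE_COMPACT_MIN_TOKENS": str(min_tokens)}


# Demo on a throwaway file; "existingKey" stands in for settings you already have.
with tempfile.TemporaryDirectory() as tmp:
    demo_path = Path(tmp) / "settings.json"
    demo_path.write_text('{"existingKey": true}', encoding="utf-8")
    disable_idle_compaction(demo_path)
    updated = json.loads(demo_path.read_text(encoding="utf-8"))

print(updated)  # {'existingKey': True, 'idleCompaction': False}
print(env_with_min_tokens(300_000)["CLAUDE_CODE_IDLE_COMPACT_MIN_TOKENS"])  # 300000
```

Reading the file before writing it keeps your other settings intact. The dictionary returned by env_with_min_tokens can be passed as the env argument of subprocess.run when you launch Claude Code, which limits the change to that one session.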
