Organizations can give every Claude Code user the same MCP servers

A new managed setting lets an organization provide HTTP or SSE MCP servers to every user.

Department: IT and admins
Account type: Team, Enterprise, API

Organizations can now give every Claude Code user the same MCP servers from day one. The managedMcpServers managed setting provides HTTP or SSE servers, and its entries use the same shape as those in .mcp.json. Entries that name a command to run are skipped.
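A minimal sketch of what such a setting might contain and which entries would be skipped. It assumes managedMcpServers maps server names to entries with type and url fields. The server names, URLs, command, and the provided_servers helper are hypothetical and only model the rule described here; this is not Claude Code's own code.

```python
# Assumption: managedMcpServers maps server names to .mcp.json-style entries.
# All names, URLs, and the command below are hypothetical placeholders.
managed_settings = {
    "managedMcpServers": {
        "docs-search": {"type": "http", "url": "https://mcp.example.com/docs"},
        "ticket-feed": {"type": "sse", "url": "https://mcp.example.com/tickets/sse"},
        "local-tool": {"command": "example-mcp-server"},
    }
}


def provided_servers(settings):
    """Hypothetical helper: drop every entry that names a command to run."""
    entries = settings.get("managedMcpServers", {})
    return {name: entry for name, entry in entries.items() if "command" not in entry}


print(sorted(provided_servers(managed_settings)))  # ['docs-search', 'ticket-feed']
```

In this sketch the HTTP and SSE entries reach users, while local-tool is skipped because it names a command.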

allowedMcpServers governs only the servers users add themselves, so leaving a managed server out of it does not turn that server off. To keep a managed server off, use deniedMcpServers.
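A rough model of how the two lists might interact, with both reduced to plain sets of server names for illustration. It assumes that an unset allowlist places no limit on user-added servers and that the denylist also applies to them. The active_servers helper and all server names are hypothetical.

```python
def active_servers(managed, user_added, allowed=None, denied=()):
    """Hypothetical helper: return the sorted names of servers left on."""
    denied = set(denied)
    # Managed servers ignore the allowlist; only the denylist turns them off.
    active = set(managed) - denied
    for name in user_added:
        # Assumption: allowed=None means no allowlist is set.
        # Assumption: the denylist also blocks user-added servers.
        if (allowed is None or name in allowed) and name not in denied:
            active.add(name)
    return sorted(active)


# Hypothetical server names.
result = active_servers(
    managed=["docs-search", "ticket-feed"],
    user_added=["notes", "scratch"],
    allowed={"notes"},
    denied={"ticket-feed"},
)
print(result)  # ['docs-search', 'notes']
```

Here docs-search stays on even though it is missing from the allowlist, ticket-feed is off because it is denied, and scratch is off because it is user-added and not allowed.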
