Admins can now cap the effort level in Claude Code

A new setting caps the effort level on every provider, including Amazon Bedrock, Google Cloud, and Microsoft Foundry.

Department: IT and admins
Account type: Team, Enterprise, API

Admins can now keep spend predictable by capping the effort level in Claude Code. Set maxEffortLevel at the top level of your settings or per model under modelSettings, and the cap applies on every provider, including Amazon Bedrock, Google Cloud, and Microsoft Foundry. Users can still pick a level below the cap.
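Here is a minimal sketch of the two places the setting can go and how a cap resolves against a user's choice. maxEffortLevel takes low, medium, high, xhigh, or max, and a max value sets no cap. modelSettings is keyed by model name, a per-model cap replaces the top-level one within the settings source that sets both, and a request above the cap runs at the cap (Claude Code applies the cap on the client, so some requests can run above it). The model names are placeholders. The effective_effort helper is hypothetical and is not part of Claude Code.

```python
import json

# Level names, ordered from lowest to highest. A "max" cap sets no cap.
LEVELS = ["low", "medium", "high", "xhigh", "max"]

settings = {
    # Top-level cap.
    "maxEffortLevel": "medium",
    # modelSettings is keyed by model name.
    "modelSettings": {
        # "example-model" is a hypothetical model name.
        "example-model": {"maxEffortLevel": "low"},
    },
}


def effective_effort(config, model, requested):
    """Hypothetical helper: return the requested level, limited by the cap."""
    per_model = config.get("modelSettings", {}).get(model, {})
    # Within one settings source, a per-model cap replaces the top-level cap.
    cap = per_model.get("maxEffortLevel", config.get("maxEffortLevel"))
    if cap is None:
        # No cap is configured, so the user's choice stands.
        return requested
    # A request above the cap runs at the cap.
    return min(requested, cap, key=LEVELS.index)


# Show the settings as JSON.
print(json.dumps(settings, indent=2))

# "other-model" is a hypothetical model name with no per-model entry.
print(effective_effort(settings, "example-model", "high"))  # low
print(effective_effort(settings, "other-model", "high"))    # medium
print(effective_effort(settings, "other-model", "low"))     # low
```

The helper takes no provider argument because the cap applies on every provider, and the last call shows a user picking a level below the cap.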
