Beta · Nov 6, 2026

Claude Code keeps working while an MCP server runs a long job

When an MCP server runs a tool call as a task, the call moves to the background right away and Claude gets the result when it finishes.

Feature: Plugins
Department: Engineering
[Image: Claude Code terminal. Claude edits refunds.js while an MCP export task runs, then the task completes.]

A long job on an MCP server, like a report export or a build, no longer holds up your session. When the server runs a tool call as a task, Claude Code moves it to the background right away, Claude keeps working, and the result comes back when the job ends.
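
The difference is easiest to see in the order of events. Here is a minimal sketch that uses Python's asyncio as a stand-in for the real mechanism. It is not Claude Code's implementation, and export_report, edit_file, session, and the sleep times are all hypothetical.

```python
import asyncio


async def export_report() -> str:
    """Hypothetical stand-in for a long job on an MCP server."""
    await asyncio.sleep(0.2)  # assumed duration, for illustration only
    return "export finished"


async def edit_file() -> str:
    """Hypothetical stand-in for other work Claude does in the session."""
    await asyncio.sleep(0.01)  # assumed duration, for illustration only
    return "edited refunds.js"


async def session(as_task: bool) -> list[str]:
    """Return the session's events in the order they are recorded."""
    events = []
    if as_task:
        # Start the job without waiting, do other work, then collect the result.
        job = asyncio.create_task(export_report())
        events.append(await edit_file())
        events.append(await job)
    else:
        # Blocking call: the edit cannot start until the job returns.
        events.append(await export_report())
        events.append(await edit_file())
    return events


print(asyncio.run(session(as_task=True)))   # ['edited refunds.js', 'export finished']
print(asyncio.run(session(as_task=False)))  # ['export finished', 'edited refunds.js']
```

The export takes just as long either way. What changes is whether the edit has to wait for it.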

Use /tasks to see and stop tasks. A task on a remote server keeps running after you exit, and resuming the same session picks the task up again.

MCP tasks are in public beta in the Claude Code terminal. They need a server that supports tasks and is connected on protocol revision 2026-07-28. VS Code and the desktop app don't have them yet. To make Claude wait for the result instead, set the CLAUDE_CODE_DISABLE_MCP_TASK_BACKGROUND environment variable.
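
If you start Claude Code from a script, you can set the variable for a single run. This is a minimal sketch that sets the environment variable to 1, assuming that the claude command is on your PATH. The helpers build_env and launch are hypothetical.

```python
import os
import subprocess

FLAG = "CLAUDE_CODE_DISABLE_MCP_TASK_BACKGROUND"


def build_env(wait_for_tasks: bool) -> dict[str, str]:
    """Hypothetical helper: copy the environment and set or clear the flag."""
    env = dict(os.environ)  # a copy, so this process's environment is unchanged
    if wait_for_tasks:
        env[FLAG] = "1"  # "1" makes Claude wait for a task's result
    else:
        env.pop(FLAG, None)  # drop any inherited setting
    return env


def launch(wait_for_tasks: bool) -> int:
    """Hypothetical helper: run Claude Code and return its exit code."""
    # Assumption: the `claude` command is on PATH.
    return subprocess.run(["claude"], env=build_env(wait_for_tasks)).returncode
```

Call launch(wait_for_tasks=True) to start a session that waits. The POSIX shell equivalent is CLAUDE_CODE_DISABLE_MCP_TASK_BACKGROUND=1 claude.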
