Organizations can curate Claude Code's model list and show contracted prices

A new setting curates the model list with an ordered, labeled set of models, including Amazon Bedrock and Google Cloud model IDs.

Department: IT and admins
Account type: Team, Enterprise, API
[Image: Claude Code managed settings code adding a labeled modelPicker list of Bedrock models]

Organizations can now decide which models developers see under /model and show the prices the organization pays for them. The modelPicker setting curates the list with an ordered, labeled set of models, including Amazon Bedrock and Google Cloud model IDs, that either adds to or replaces the built-in lineup.
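The difference between adding to and replacing the lineup can be pictured with a minimal sketch. It is not Claude Code's own logic or the modelPicker schema: PickerEntry, resolve_picker, the replace flag, and the labels and model IDs are all hypothetical, and placing added models after the built-in ones is an assumption.

```python
from dataclasses import dataclass


@dataclass(frozen=True)
class PickerEntry:
    """Hypothetical entry shape: a display label plus a model ID."""

    label: str
    model_id: str


def resolve_picker(
    built_in: list[PickerEntry], curated: list[PickerEntry], replace: bool
) -> list[PickerEntry]:
    """Hypothetical helper: return the entries a developer would see, in order."""
    if replace:
        # Replace: only the organization's list is shown, in its configured order.
        return list(curated)
    # Add: assumption that curated entries follow the built-in lineup.
    return list(built_in) + list(curated)


# Placeholder labels and IDs, not real model identifiers.
built_in = [PickerEntry("Built-in model", "builtin-id")]
curated = [
    PickerEntry("Approved (Bedrock)", "example-bedrock-id"),
    PickerEntry("Approved (Google Cloud)", "example-google-cloud-id"),
]

added = resolve_picker(built_in, curated, replace=False)
replaced = resolve_picker(built_in, curated, replace=True)
print([entry.label for entry in added])
print([entry.label for entry in replaced])
```

In this sketch, adding keeps the built-in model available next to the curated ones, while replacing shows only the curated list.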

The modelPricing managed setting makes /cost, the status line, and telemetry use your contracted rates instead of list price.
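A rough sketch of the arithmetic shows how the same usage reports a different cost under contracted rates. This is an illustration rather than the modelPricing schema: Rate, usage_cost, the model names, and every price are hypothetical.

```python
from dataclasses import dataclass
from decimal import Decimal


@dataclass(frozen=True)
class Rate:
    """Hypothetical rate shape; price per million tokens."""

    input_price: Decimal
    output_price: Decimal


def usage_cost(
    model: str,
    input_tokens: int,
    output_tokens: int,
    rates: dict[str, Rate],
) -> Decimal:
    """Hypothetical helper: price token usage at the given rates."""
    rate = rates[model]
    total = rate.input_price * input_tokens + rate.output_price * output_tokens
    return total / 1_000_000


# Made-up model name and prices, for illustration only.
list_rates = {"model-a": Rate(Decimal("10"), Decimal("40"))}
contracted_rates = {"model-a": Rate(Decimal("8"), Decimal("32"))}

at_list = usage_cost("model-a", 500_000, 100_000, list_rates)
at_contract = usage_cost("model-a", 500_000, 100_000, contracted_rates)
print(f"list: {at_list:.2f}, contracted: {at_contract:.2f}")  # list: 9.00, contracted: 7.20
```

The token counts are identical in both calls; only the rate applied to them changes.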

If your organization doesn't allow API keys, developers can now sign in to Claude Code with their Console account by running /login, so no one has to create an API key first.
