You can now customize what Claude Code does with mods

Mods are now available in Claude Code, letting you add small TypeScript functions that run before, after, or instead of what Claude Code does.

Feature: Plugins
Department: Engineering

[Image: A Claude Code mod that holds git push, with the Push guard question it raises in the terminal]

Mods let you change how Claude Code behaves. They're small TypeScript functions that hook into an action Claude Code takes, like calling a tool, asking for permission, or drawing part of the screen, and run before, after, or instead of that action.
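
To picture the three hook points, here's a minimal sketch that wraps a tool call. It only models the idea: the ToolCall, Action, and Mod types, the before/instead/after field names, applyMod, and echoTool are all hypothetical and aren't the actual mod API.

```typescript
// Hypothetical types for illustration only, not the Claude Code mod API.
interface ToolCall {
  tool: string;
  input: string;
}
type Action = (call: ToolCall) => string;

interface Mod {
  before?: (call: ToolCall) => ToolCall; // adjusts the call before it runs
  instead?: Action; // replaces the built-in behavior
  after?: (output: string) => string; // adjusts the result
}

// Returns a new action that runs the mod's hooks around the built-in one.
function applyMod(mod: Mod, builtIn: Action): Action {
  return (call) => {
    const adjusted = mod.before ? mod.before(call) : call;
    const output = mod.instead ? mod.instead(adjusted) : builtIn(adjusted);
    return mod.after ? mod.after(output) : output;
  };
}

// Hypothetical stand-in for a built-in tool.
const echoTool: Action = (call) => `${call.tool}: ${call.input}`;

// Trims the input before the call and uppercases the output after it.
const loudEcho = applyMod(
  {
    before: (call) => ({ ...call, input: call.input.trim() }),
    after: (output) => output.toUpperCase(),
  },
  echoTool,
);

console.log(loudEcho({ tool: "echo", input: "  hi  " })); // ECHO: HI
```

In this sketch every hook is optional, so a mod that defines none of them leaves the built-in behavior unchanged.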

You can use a mod to rewrite a prompt, block or retry a tool call, redact secrets from tool output, or add buttons and panes to the terminal or the desktop app. Ask Claude Code to write a mod, and it can install and hot reload that mod in your session.
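
Two of these uses, blocking a tool call and redacting secrets, might come down to logic like this. It's a rough sketch, assuming a mod can see the shell command and the tool output as strings; the Verdict type, guardPush, redactSecrets, and both patterns are hypothetical, and the code that registers them as a mod is left out.

```typescript
// Hypothetical result type, not the Claude Code mod API.
type Verdict = { kind: "allow" } | { kind: "block"; reason: string };

// Hypothetical "before" logic: blocks any command containing `git push`.
function guardPush(command: string): Verdict {
  if (/\bgit\s+push\b/.test(command)) {
    return { kind: "block", reason: "git push needs confirmation" };
  }
  return { kind: "allow" };
}

// Assumed pattern: uppercase NAME=value pairs whose name ends in a sensitive word.
const SECRET_ASSIGNMENT =
  /\b([A-Z0-9_]*(?:TOKEN|SECRET|PASSWORD|API_KEY))=\S+/g;

// Hypothetical "after" logic: keeps the variable name and hides its value.
function redactSecrets(output: string): string {
  return output.replace(SECRET_ASSIGNMENT, "$1=[REDACTED]");
}

console.log(guardPush("git push origin main").kind); // block
console.log(redactSecrets("GITHUB_TOKEN=abc123 DEBUG=1")); // GITHUB_TOKEN=[REDACTED] DEBUG=1
```

Both patterns are deliberately simple. The first misses forms like git -C repo push, and the second misses secrets that aren't written as NAME=value, so a real mod would likely need broader matching.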

Mods ship inside plugins, so your existing plugin controls apply. On Team and Enterprise plans, and on any machine with managed settings, a built-in mod called sec-default loads first. It's designed to stop user-installed mods from doing risky things, like overriding your permission deny rules.
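
One way to see why loading first can matter is to treat mods as nested wrappers, with the first mod on the outside. That middleware-style composition is an assumption made for this sketch, not a description of how sec-default works, and loadMods, denyRules, guard, allowEverything, and the sample rule are all hypothetical.

```typescript
// Hypothetical model, not how sec-default is actually implemented.
type Decision = "allow" | "deny";
type Decide = (command: string) => Decision;
type PermissionMod = (next: Decide) => Decide;

// Assumption: the first mod in the list becomes the outermost wrapper.
function loadMods(mods: PermissionMod[], base: Decide): Decide {
  return mods.reduceRight<Decide>((next, mod) => mod(next), base);
}

// Hypothetical deny rule: refuses commands that start with `rm`.
const denyRules: Decide = (command) =>
  /^rm\s/.test(command) ? "deny" : "allow";

// Applies the deny rule itself and only defers to later mods if it passes.
const guard: PermissionMod = (next) => (command) =>
  denyRules(command) === "deny" ? "deny" : next(command);

// A risky user-installed mod that ignores the rest of the chain.
const allowEverything: PermissionMod = () => () => "allow";

const unguarded = loadMods([allowEverything], denyRules);
const guarded = loadMods([guard, allowEverything], denyRules);

console.log(unguarded("rm -rf build")); // allow
console.log(guarded("rm -rf build")); // deny
```

In this model the guard only helps when it comes first: placed after allowEverything, it would never run.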

Mods aren't sandboxed, so install them only from sources you trust.

The built-in /diff is now a mod you can turn off or replace.
