A mod can now let read-only tool calls through and ask a person about the rest

A mod can now see when a tool reports its call as read-only, so a hook can let those calls through and ask about the rest.

Feature: Plugins
Department: Engineering
[Image: mod hook code in which tool.check lets read-only GitHub calls through and asks a person about the rest]

A mod's tool.check event now has e.isReadOnly, which is set when the tool reports the call as read-only. A hook can let those calls through and ask about the rest.
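
Here is a minimal sketch of that branch, limited to GitHub MCP tool calls.

```typescript
on("tool.check", { tool: /^mcp__github__/ }, async ($, e, next) => {
  // Claude Code's own decision.
  const decided = await next(e);
  // Read-only calls and denied calls pass through unchanged.
  if (e.isReadOnly === true || decided.decision === "deny") {
    return decided;
  }
  // A missing flag falls through to an ask.
  return { decision: "ask", reason: "This GitHub call is not marked read-only" };
});
```

The flag is absent, not false, when a call isn't reported as read-only, so a tool that reports nothing still gets an ask unless the call was already denied. The value is the tool's own report, so the sketch doesn't approve a call on this field alone.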

The hook's answer can also carry decider: "person". Only the permission dialog or a host's callback can then approve the ask, and where nobody can be asked, the call is refused with the mod's reason.

When a plugin that runs first skips one of your mod's hooks, the transcript now says so, naming the event and the plugin.

settings.read hooks now receive each settings layer and can rewrite the merged settings, so a managed mod can make an organization's setting a ceiling that other layers cannot exceed.
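
The settings.read ceiling could look roughly like this sketch, which clamps a numeric setting to the organization's value. The hook receives each layer in e.layers as a { source, settings } object, with managed settings under the policy source, gets the merged settings from next(e), and returns the rewritten settings as value. yourNumericSetting is a placeholder for the key you want to cap.

```typescript
// yourNumericSetting is a placeholder for the numeric key to cap.
interface Settings {
  yourNumericSetting?: number;
}

// One entry of e.layers, which lists the sources lowest precedence first.
interface SettingsLayer {
  source: string;
  settings: Settings;
}

// Hook for settings.read that returns the rewritten merge.
on("settings.read", async ($, e, next) => {
  const read = await next(e);

  // Pass through a read of one source, and a { deny } from a later hook, which has no value.
  if (e.source || !read.value) {
    return read;
  }

  // "policy" holds managed settings.
  const layers: SettingsLayer[] = e.layers;
  const policy = layers.find((layer) => layer.source === "policy");
  const ceiling = policy?.settings.yourNumericSetting;

  // No organization value means there is nothing to enforce.
  if (ceiling === undefined) {
    return read;
  }

  // policy has the highest precedence, so look at the highest other layer that sets the key.
  const other = [...layers]
    .reverse()
    .find(
      (layer) =>
        layer.source !== "policy" &&
        layer.settings.yourNumericSetting !== undefined
    );

  // Keep a lower value, clamp a higher one, and fill in a missing one.
  const current = other?.settings.yourNumericSetting ?? ceiling;
  return {
    value: { ...read.value, yourNumericSetting: Math.min(current, ceiling) },
  };
});
```

Taking the minimum, rather than overwriting, is what makes the value a ceiling: another layer can still choose a lower number.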
