The Monitor tool is now supported on Amazon Bedrock, Google Cloud, and Microsoft Foundry

The tool that lets Claude watch logs and status as they change now works on all three clouds, and with telemetry off.

Department: Engineering
Account type: API

The Monitor tool and plugin monitors now work on Amazon Bedrock, Google Cloud, and Microsoft Foundry, and when telemetry or nonessential traffic is disabled.

Monitor runs a command in the background and feeds each output line back to Claude, so Claude can wait on a build or a deploy and respond when something happens instead of sleeping and checking back.
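
The general pattern can be sketched in a few lines of Python. This is a minimal illustration of streaming a background command's output line by line, not Monitor's actual implementation or API. The `monitor` and `wait_for` helpers, the stand-in build command, and the `BUILD OK` marker are all hypothetical.

```python
import queue
import subprocess
import sys
import threading


def monitor(cmd):
    """Hypothetical helper: start cmd in the background, return a queue of its lines."""
    events = queue.Queue()
    proc = subprocess.Popen(
        cmd, stdout=subprocess.PIPE, stderr=subprocess.STDOUT, text=True
    )

    def pump():
        # Forward each line as soon as the process emits it.
        for line in proc.stdout:
            events.put(line.rstrip("\n"))
        proc.stdout.close()
        proc.wait()
        events.put(None)  # Sentinel: the command has exited.

    threading.Thread(target=pump, daemon=True).start()
    return events


def wait_for(events, marker):
    """Hypothetical helper: block until a line contains marker or the command exits."""
    seen = []
    while (line := events.get()) is not None:
        seen.append(line)
        if marker in line:
            return True, seen
    return False, seen


# Assumption: a stand-in "build" that prints three status lines with short pauses.
FAKE_BUILD = (
    "import time\n"
    "for step in ('compiling', 'linking', 'BUILD OK'):\n"
    "    print(step)\n"
    "    time.sleep(0.1)\n"
)

# -u disables the child's output buffering so lines arrive one at a time.
found, seen = wait_for(monitor([sys.executable, "-u", "-c", FAKE_BUILD]), "BUILD OK")
print(found, seen)
```

The waiting side blocks on the queue rather than on a timer, so it wakes when a line arrives and there is no polling interval to guess.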

Long foreground sleeps are also blocked on these clouds and when telemetry or nonessential traffic is disabled. You'll need Claude Code 2.1.310 or later.
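
To check the version requirement from a script, one rough sketch is to compare the version parts as numbers. It assumes the CLI is on your PATH as `claude` and that `claude --version` prints a `major.minor.patch` number somewhere in its output; the `meets_minimum` helper is hypothetical.

```python
import re
import shutil
import subprocess

MINIMUM = (2, 1, 310)  # Minimum version stated in this update.


def meets_minimum(version_text):
    """Hypothetical helper: True if the first x.y.z in version_text is >= MINIMUM."""
    match = re.search(r"(\d+)\.(\d+)\.(\d+)", version_text)
    if match is None:
        raise ValueError(f"no version number found in {version_text!r}")
    # Compare integer tuples, not strings.
    return tuple(int(part) for part in match.groups()) >= MINIMUM


# Assumption: `claude --version` prints a major.minor.patch number to stdout.
if shutil.which("claude"):
    result = subprocess.run(
        ["claude", "--version"], capture_output=True, text=True, check=True
    )
    print("ok" if meets_minimum(result.stdout) else "update needed")
```

The numeric comparison matters here: as plain strings, "2.1.99" sorts after "2.1.310" even though it is the older version.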
