Beta · Sep 17, 2026

Claude Code's redesigned projects are now available in beta

Describe what needs to get done and Claude manages the work: it scopes, runs parallel threads, reviews, and assembles.

Feature: Projects
Department: Engineering
Account type: Individual
[Image: Claude Code Projects beta, with three threads working at once beside the Code sidebar and Projects selected]

In a Claude Code project, you describe what needs to get done and Claude manages the work: it scopes the request, runs parallel threads that open pull requests and run your tests, reviews what comes back, and assembles the result.

You can steer from your phone, and the work keeps going after you step away. Every thread adds to and draws from a shared project memory.
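
To picture the flow of scoping, parallel threads, review, and assembly around a shared memory, here is a minimal sketch of the general fan-out/fan-in pattern. It is not Claude Code's implementation or API. Every name (`ProjectMemory`, `scope`, `run_thread`, `review`, `assemble`, `run_project`), the semicolon-separated request, and the pass/fail rule are hypothetical, and ordinary Python worker threads stand in for project threads.

```python
from concurrent.futures import ThreadPoolExecutor
from threading import Lock

# All names and rules below are hypothetical; this is not Claude Code's API.


class ProjectMemory:
    """Shared notes that every worker can read from and write to."""

    def __init__(self):
        self._notes = {}
        self._lock = Lock()  # Guards the dict against concurrent access.

    def add(self, key, note):
        with self._lock:
            self._notes[key] = note

    def get(self, key):
        with self._lock:
            return self._notes.get(key)


def scope(request):
    # Assumption: tasks in the request are separated by semicolons.
    return [part.strip() for part in request.split(";") if part.strip()]


def run_thread(task, memory):
    # Draw from shared memory, then record that this task was attempted.
    test_command = memory.get("test command")
    memory.add(task, "attempted")
    # Stand-in for real work: a task "passes" if a test command is known.
    return {"task": task, "tests_passed": test_command is not None}


def review(results):
    # Keep only the results whose tests passed.
    return [result for result in results if result["tests_passed"]]


def assemble(accepted):
    # Combine the accepted tasks into a single summary line.
    return "Completed: " + ", ".join(result["task"] for result in accepted)


def run_project(request, memory):
    tasks = scope(request)
    with ThreadPoolExecutor(max_workers=3) as pool:
        # map() runs tasks concurrently but yields results in input order.
        results = list(pool.map(lambda task: run_thread(task, memory), tasks))
    return assemble(review(results))


memory = ProjectMemory()
memory.add("test command", "make test")  # Hypothetical project note.
summary = run_project("fix login; add docs; bump deps", memory)
print(summary)  # Completed: fix login, add docs, bump deps
```

In this sketch the memory object outlives any single run, so a note written by one thread stays available to threads started later.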

The redesigned projects are available in beta for select Pro and Max Claude Code users, with more joining over the following week. The rollout happens in stages: Claude Code comes first, followed by chat, Cowork, Team, and Enterprise.

Existing projects on Pro and Max stay as they are for now and will be upgraded later. There's a waitlist for earlier access.
