Claude Code now reads AGENTS.md when a project has no CLAUDE.md

In a project with no CLAUDE.md, Claude Code now reads AGENTS.md instead, so projects that already keep their instructions there work as they are.

Department: Engineering
[Image: Claude Code terminal showing "no CLAUDE.md found; AGENTS.md loaded", then a normal turn]

If your team keeps a single AGENTS.md for several coding tools, you don't need a second copy named CLAUDE.md, and there's nothing to set up when someone opens the project for the first time.
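
The fallback order can be sketched in a few lines of Python. This illustrates the rule and is not Claude Code's actual implementation: the helper `pick_instructions_file` is hypothetical.

```python
import tempfile
from pathlib import Path
from typing import Optional


def pick_instructions_file(project_root: Path) -> Optional[Path]:
    """Hypothetical helper: return the instructions file to load, if any."""
    # CLAUDE.md is checked first; AGENTS.md is used only when it is missing.
    for name in ("CLAUDE.md", "AGENTS.md"):
        candidate = project_root / name
        if candidate.is_file():
            return candidate
    return None  # neither file exists


with tempfile.TemporaryDirectory() as tmp:
    root = Path(tmp)

    # Only AGENTS.md exists, so the fallback applies.
    (root / "AGENTS.md").write_text("Shared instructions\n")
    print(pick_instructions_file(root).name)  # AGENTS.md

    # Once CLAUDE.md exists, the fallback no longer applies.
    (root / "CLAUDE.md").write_text("Claude Code instructions\n")
    print(pick_instructions_file(root).name)  # CLAUDE.md
```

In this sketch the order of the names is the whole rule, so a project that already has a CLAUDE.md never reaches the fallback.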

You can change this behavior under Project instructions in /config.

Requires Claude Code 2.1.277 or later. Some setups, such as Amazon Bedrock or running with telemetry off, require 2.1.281 or later.
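
A minimal sketch of checking a version against these two minimums, assuming a plain `major.minor.patch` string with no suffix. The function names and the `stricter_setup` flag are hypothetical; the flag stands in for setups such as Amazon Bedrock or telemetry off.

```python
DEFAULT_MINIMUM = (2, 1, 277)
STRICTER_MINIMUM = (2, 1, 281)  # e.g. Amazon Bedrock, telemetry off


def parse_version(version: str) -> tuple:
    """Hypothetical helper. Assumption: purely numeric, dot-separated parts."""
    return tuple(int(part) for part in version.split("."))


def supports_agents_md(version: str, stricter_setup: bool = False) -> bool:
    """Hypothetical check: does this version meet the minimum for the setup?"""
    minimum = STRICTER_MINIMUM if stricter_setup else DEFAULT_MINIMUM
    # Tuples compare element by element, so each part is compared numerically.
    return parse_version(version) >= minimum


print(supports_agents_md("2.1.279"))                       # True
print(supports_agents_md("2.1.279", stricter_setup=True))  # False
```

Comparing integer tuples avoids a pitfall of plain string comparison, where "2.1.1000" would sort before "2.1.277".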
