Chromium can now run inside Claude Code's sandbox on Linux

A new setting lets sandboxed commands on Linux create user namespaces, which Chromium needs.

Surface: CLI
Department: Engineering
[Image: Claude Code settings.json with sandbox.allowNestedUserNamespaces set to true]

Sandboxed commands on Linux can now create user namespaces when you set sandbox.allowNestedUserNamespaces to true. Tools like Chromium need user namespaces to run, so with this setting enabled, developers who test in a browser can keep the sandbox on.
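
Here's a minimal sketch of adding the setting to a settings.json without losing the keys already there. It assumes the dotted name maps to a nested JSON object and that the file is plain JSON. The set_nested_userns helper is hypothetical, and the existing "enabled" key is only a stand-in for whatever your file already holds.

```python
import json
import tempfile
from pathlib import Path


def set_nested_userns(path: Path, enabled: bool) -> dict:
    """Hypothetical helper: write the setting and keep every other key."""
    settings = json.loads(path.read_text()) if path.exists() else {}
    # Assumption: sandbox.allowNestedUserNamespaces is a key nested under "sandbox".
    settings.setdefault("sandbox", {})["allowNestedUserNamespaces"] = enabled
    path.parent.mkdir(parents=True, exist_ok=True)
    path.write_text(json.dumps(settings, indent=2) + "\n")
    return settings


# Demo on a throwaway file so no real settings are changed.
with tempfile.TemporaryDirectory() as tmp:
    demo = Path(tmp) / "settings.json"
    # Assumption: "enabled" stands in for an existing key that should survive.
    demo.write_text('{"sandbox": {"enabled": true}}')
    result = set_nested_userns(demo, True)

print(json.dumps(result))
# {"sandbox": {"enabled": true, "allowNestedUserNamespaces": true}}
```

Passing False to the same helper turns the setting back off.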

There's a real tradeoff: code from a sandboxed command can end up running outside the sandbox, so don't rely on any of the sandbox's restrictions while the setting is on. Turn it on only where you need it.
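
One way to keep track of where it's on is to scan your settings files. This is a rough sketch, assuming plain JSON files with the key nested under "sandbox". The files_with_nested_userns helper and the demo file names are hypothetical, and it reports only what each file says, not how Claude Code combines multiple settings files.

```python
import json
import tempfile
from pathlib import Path


def files_with_nested_userns(paths: list) -> list:
    """Hypothetical helper: return the files that set the option to true."""
    hits = []
    for path in paths:
        if not path.is_file():
            continue  # Skip settings files that don't exist.
        # Assumption: the option is a key nested under "sandbox".
        sandbox = json.loads(path.read_text()).get("sandbox", {})
        if sandbox.get("allowNestedUserNamespaces") is True:
            hits.append(path)
    return hits


# Demo with made-up file names in a throwaway directory.
with tempfile.TemporaryDirectory() as tmp:
    root = Path(tmp)
    (root / "browser-tests.json").write_text(
        '{"sandbox": {"allowNestedUserNamespaces": true}}'
    )
    (root / "backend.json").write_text("{}")
    names = ["browser-tests.json", "backend.json", "missing.json"]
    found = [p.name for p in files_with_nested_userns([root / n for n in names])]

print(found)  # ['browser-tests.json']
```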
