Screen reader mode for Claude Code

Use a flag, an environment variable, or a setting to opt in to plain-text rendering built for screen reader users.

Surface: CLI
Department: Engineering
[Image: Claude Code terminal in screen reader mode, showing plain labeled lines, turned on with an environment variable]

Claude Code now has an opt-in mode for screen reader users that renders the interface as plain text, so you can follow what Claude is doing without the terminal layout getting in the way.

Turn it on by running claude --ax-screen-reader, by setting the environment variable CLAUDE_AX_SCREEN_READER=1, or by adding "axScreenReader": true to your settings.
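
If you go the settings route, the one thing to watch is keeping the keys you already have. Here is a minimal sketch, assuming your settings file is a single JSON object and that "axScreenReader" sits at its top level. The helper name enable_screen_reader is hypothetical and not part of Claude Code.

```python
import json
from pathlib import Path


def enable_screen_reader(settings_path):
    """Hypothetical helper: add "axScreenReader": true to a JSON settings file."""
    path = Path(settings_path)

    # Assumption: the file holds one JSON object. A missing or empty file
    # is treated as having no settings yet.
    text = path.read_text(encoding="utf-8") if path.exists() else ""
    settings = json.loads(text) if text.strip() else {}

    # Assumption: the key is top-level. All other keys are left unchanged.
    settings["axScreenReader"] = True

    # Create the parent directory if needed, then write the merged settings.
    path.parent.mkdir(parents=True, exist_ok=True)
    path.write_text(json.dumps(settings, indent=2) + "\n", encoding="utf-8")
    return settings
```

For example, call enable_screen_reader(Path.home() / ".claude" / "settings.json"), assuming that is where your user settings live; check the path on your machine first. Reading the file before writing it is what preserves your existing settings, and running the helper twice leaves the same result.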
