Beta · Aug 6, 2026

Run Claude Code sessions on your own compute

Self-hosted environments, in public beta, run sessions inside your network instead of on our infrastructure.

Account type: Team, Enterprise
[Image: Admin sidebar with Cloud environments selected, and a Healthy self-hosted environment list]

With self-hosted environments, you can now run Claude Code sessions on infrastructure you own. To set one up, open Manage self-hosted environments in admin settings.

You still start sessions from the web, mobile, desktop, or a routine. The difference is where they run: inside your network, close to your internal services, your toolchains, and your security controls.

For most enterprises, we still recommend the hosted offering, which leaves you nothing to run or maintain. Self-hosting is for teams whose network, tooling, or compliance requirements call for it, and it requires a team to own setup and ongoing upkeep.

Self-hosted environments are in public beta on Team and Enterprise plans. They are off by default and not currently available to organizations using zero data retention.
