Claude Code settings by group

Enterprise Owners can now give each group of members its own Claude Code settings instead of one configuration for everyone.

Department: IT and admins
Account type: Enterprise

Owners on Enterprise plans can now give each group its own Claude Code server-managed settings, instead of one organization-wide configuration. Groups come from your identity provider through SCIM, or you create them in the admin console.

Group-based Claude Code settings are generally available, except for organizations with HIPAA enabled. A group's model limits apply only in local sessions.

You rank the groups. Each member gets the entire configuration of the highest-ranked group they belong to; configurations from multiple groups don't merge. Members in no group get the "Everyone else" configuration if you set one, and no server-managed settings if you don't.
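
The ranking rule can be sketched in a few lines of Python. This is a minimal model of the behavior described here, not the actual implementation or API: the function name, group names, and setting keys are all hypothetical.

```python
from typing import Optional

Config = dict[str, str]


def effective_settings(
    member_groups: set[str],
    ranked_groups: list[tuple[str, Config]],
    everyone_else: Optional[Config] = None,
) -> Optional[Config]:
    """Hypothetical helper: pick the one configuration a member receives.

    ranked_groups is ordered from highest rank to lowest.
    None means no server-managed settings.
    """
    for name, config in ranked_groups:
        if name in member_groups:
            # First match wins: return it whole, with nothing merged in.
            return dict(config)
    # Members in no group get the Everyone else configuration, if one is set.
    return dict(everyone_else) if everyone_else is not None else None


# Hypothetical group names and setting keys, for illustration only.
ranked = [
    ("security", {"setting_a": "strict"}),
    ("engineering", {"setting_a": "relaxed", "setting_b": "on"}),
]
fallback = {"setting_a": "default"}

print(effective_settings({"engineering", "security"}, ranked, fallback))
# {'setting_a': 'strict'}
print(effective_settings(set(), ranked, fallback))
# {'setting_a': 'default'}
print(effective_settings(set(), ranked))
# None
```

In the first call, the member belongs to both groups but doesn't receive setting_b, because only the lower-ranked group defines it. A setting you want for a member who is in both groups has to appear in the higher-ranked group's configuration.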

Nothing changes until an Owner or Primary Owner switches to group-based configurations, and they can switch back later. Before you switch, use the "Check effective settings" tool to see what a given member would receive. To get started, open Claude Code managed settings and read how group settings work.
