
The /skill-doctor command in Claude Code now lists which loaded skills go unused and what each one costs in context. Every skill that loads takes up room in the conversation, so the list shows you which ones to prune instead of leaving you to guess.
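
The pruning decision can be sketched as a filter and a sort. This is a minimal sketch, not how /skill-doctor is implemented: the Skill record, its fields, the use of tokens as the unit of cost, and the sample names and numbers are all hypothetical.

```python
from dataclasses import dataclass


@dataclass(frozen=True)
class Skill:
    # Hypothetical record; not the format /skill-doctor reports.
    name: str
    context_tokens: int  # assumed unit of context cost
    times_used: int


def prune_candidates(skills: list[Skill]) -> list[Skill]:
    """Return the unused skills, most expensive first."""
    unused = [s for s in skills if s.times_used == 0]
    return sorted(unused, key=lambda s: s.context_tokens, reverse=True)


# Made-up skills and costs, for illustration only.
loaded = [
    Skill("pdf-forms", 1200, 0),
    Skill("code-review", 800, 5),
    Skill("slides", 2000, 0),
]

candidates = prune_candidates(loaded)
reclaimable = sum(s.context_tokens for s in candidates)
print([s.name for s in candidates], reclaimable)  # ['slides', 'pdf-forms'] 3200
```

Sorting by cost puts the removal that frees the most room at the top of the list.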

In fullscreen mode, /diff toggles a panel beside the conversation that shows your uncommitted changes as Claude edits.

Describe agents, environments, skills, memory stores, and deployments in files, then run ant apply and approve the resulting plan.
Claude can now use apps on your Mac in the background from Claude Cowork and Claude Code, in beta on Pro and Max plans.
On Team and Enterprise plans, you can now share a plugin with specific colleagues the same way you share skills. On Enterprise plans, you can also share it with groups once an admin allows it.
A new managed setting lets an organization provide HTTP or SSE MCP servers to every user.
A blueprint covers two kinds of agent: a shopping agent that acts for the customer and a merchant agent that acts for the store.
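
The ant apply workflow (describe, plan, approve) resembles a general declarative pattern: compare the described state with the current state, list the differences, and change nothing until the plan is approved. Below is a minimal sketch of that pattern, not the ant CLI's actual behavior. The function names and the resource keys and fields are placeholders.

```python
# Hypothetical model: resources keyed by "kind/name"; not ant's file format.
State = dict[str, dict]
Plan = list[tuple[str, str]]


def make_plan(desired: State, current: State) -> Plan:
    """List the creates and updates that `current` needs to match `desired`."""
    plan: Plan = []
    for key in sorted(desired):
        if key not in current:
            plan.append(("create", key))
        elif desired[key] != current[key]:
            plan.append(("update", key))
    return plan


def apply_plan(plan: Plan, desired: State, current: State, approved: bool) -> State:
    """Return the new state, which is unchanged unless the plan is approved."""
    result = dict(current)
    if not approved:
        return result
    for _, key in plan:
        result[key] = desired[key]
    return result


# Made-up resources, for illustration only.
current = {"agent/support": {"skills": ["faq"]}}
desired = {"agent/support": {"skills": ["faq", "refunds"]}, "skill/refunds": {}}

plan = make_plan(desired, current)
for action, key in plan:
    print(action, key)
```

Keeping planning separate from applying is what makes the approval step useful: the plan is computed without side effects, so rejecting it costs nothing.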

Eligible enterprises can now request access to Enterprise Frontier Safeguards, which starts rolling out later this fall and will store data in cloud infrastructure that the enterprise controls.
Three betas target long conversations: per-message effort, turn-scoped system messages, and progress notes from thinking.
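
"Turn-scoped" means that a system message reaches the model for one turn: with its `clear_at` field set to `"next_user_message"`, its text renders only while no user message comes after it. The beta requires the `mid-conversation-system-clear-at-2026-08-21` beta header. The following is a minimal local sketch of that rule, not an API call: the Message record and the active_messages helper are the sketch's own.

```python
from dataclasses import dataclass


@dataclass(frozen=True)
class Message:
    # Local record; clear_at is "never" (the default) or "next_user_message".
    role: str
    text: str
    clear_at: str = "never"


def active_messages(history: list[Message]) -> list[Message]:
    """Keep unscoped messages, plus scoped ones with no later user message."""
    # A turn-scoped message stops rendering once a later user message exists.
    return [
        m
        for i, m in enumerate(history)
        if m.clear_at != "next_user_message"
        or not any(later.role == "user" for later in history[i + 1 :])
    ]


history = [
    Message("user", "Summarize this log."),
    Message("system", "Answer in one line.", clear_at="next_user_message"),
    Message("assistant", "The build failed at the test step."),
    Message("user", "Now explain the failure."),
]

# On turn 2, the one-line instruction from turn 1 is no longer active.
for message in active_messages(history):
    print(message.role, message.text)
```

Once cleared, a one-off instruction stays in the history but renders nothing for the rest of a long conversation.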