Claude Code's native downloads are smaller and its sessions use less memory

The native binary is now zstd compressed, so native install and auto-update downloads drop from about 340 MB to about 75 MB on Linux x64.

Surface: CLI
Department: Engineering

Claude Code's native binary now ships zstd compressed, which cuts native install and auto-update downloads on Linux x64 from about 340 MB to about 75 MB, a reduction of roughly 78%. Code also loads on demand instead of the whole bundle staying in memory, which saves roughly 40 to 70 MB per session.
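
The general idea behind on-demand loading is to hold a cheap placeholder and import the real code the first time something uses it. Here is a minimal sketch of that pattern, not Claude Code's own loader: `LazyModule` is a hypothetical helper, and the standard library's `colorsys` stands in for a rarely used part of a bundle.

```python
import importlib
from types import ModuleType
from typing import Any, Optional


class LazyModule:
    """Hypothetical helper that defers an import until first use."""

    def __init__(self, name: str) -> None:
        self._name = name
        self._module: Optional[ModuleType] = None

    @property
    def loaded(self) -> bool:
        """True once this placeholder has imported its module."""
        return self._module is not None

    def __getattr__(self, attr: str) -> Any:
        # Runs only for names the placeholder itself does not define,
        # so the first such access triggers the import.
        if self._module is None:
            self._module = importlib.import_module(self._name)
        return getattr(self._module, attr)


# Assumption: colorsys stands in for a feature most sessions never touch.
feature = LazyModule("colorsys")
print(feature.loaded)                     # False
print(feature.rgb_to_hsv(1.0, 0.0, 0.0))  # (0.0, 1.0, 1.0)
print(feature.loaded)                     # True
```

In this pattern, a session that never touches the feature never loads it. The trade-off is a one-time load cost on first use.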

Startup is faster too: sandbox and MCP setup no longer hold up the first frame.
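
One common way to take setup off the startup path is to schedule it in the background, draw the first frame, and wait for it only where its results are needed. This sketch assumes that approach for illustration and does not describe Claude Code's internals: `set_up`, `start_session`, the delays, and the event labels are all hypothetical.

```python
import asyncio
from typing import List


async def set_up(name: str, delay: float, events: List[str]) -> None:
    """Hypothetical setup step; the sleep stands in for slow I/O."""
    await asyncio.sleep(delay)
    events.append(f"{name} ready")


async def start_session() -> List[str]:
    """Hypothetical startup sequence that records the order of events."""
    events: List[str] = []

    # Schedule both steps without waiting on them (delays are made up).
    pending = [
        asyncio.create_task(set_up("sandbox", 0.01, events)),
        asyncio.create_task(set_up("MCP", 0.05, events)),
    ]

    # Nothing has been awaited yet, so the frame is recorded first.
    events.append("first frame")

    # Wait only at the point that depends on the setup results.
    await asyncio.gather(*pending)
    events.append("tools available")
    return events


print(asyncio.run(start_session()))
# ['first frame', 'sandbox ready', 'MCP ready', 'tools available']
```

The setup work still happens in this sketch. It just finishes after the first frame instead of before it.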
