Forked subagents in Claude Code now start out knowing your conversation

A forked subagent inherits the full conversation and prompt cache, so it starts with everything you already covered.

Department: Engineering

[Image: Claude Code terminal calling a fork subagent, with the Agent tool input in its own card]

A subagent in Claude Code can now start out knowing what you've already discussed. Forking is on by default, so a subagent started with subagent_type: "fork" inherits the full conversation and its prompt cache instead of starting from a blank context.
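
To make the difference concrete, here is a toy model of a forked start versus a blank start. It is a rough sketch, not how Claude Code is implemented. Only subagent_type: "fork" comes from this update; the Context class, the spawn_subagent helper, the "prompt" key, the "other" type, and counting the cache in messages are all hypothetical.

```python
from dataclasses import dataclass, field


@dataclass
class Context:
    """Hypothetical stand-in for what an agent knows when it starts."""
    messages: list[str] = field(default_factory=list)
    # Assumption: the prompt cache is modeled as a count of leading messages.
    cached_prefix: int = 0


def spawn_subagent(parent: Context, tool_input: dict) -> Context:
    """Hypothetical helper that builds a subagent's starting context."""
    if tool_input["subagent_type"] == "fork":
        # A fork copies the parent's history and keeps its cached prefix.
        child = Context(list(parent.messages), parent.cached_prefix)
    else:
        # In this model, any other type starts from a blank context.
        child = Context()
    # Assumption: the task arrives under a "prompt" key and is appended last.
    child.messages.append(tool_input["prompt"])
    return child


parent = Context(["user: auth tokens live in Redis", "assistant: noted"], cached_prefix=2)
forked = spawn_subagent(parent, {"subagent_type": "fork", "prompt": "Audit token expiry."})
# "other" is a made-up placeholder for a non-fork subagent type.
blank = spawn_subagent(parent, {"subagent_type": "other", "prompt": "Audit token expiry."})

print(len(forked.messages), forked.cached_prefix)  # 3 2
print(len(blank.messages), blank.cached_prefix)    # 1 0
```

In this model the fork can act on a short prompt because the Redis detail is already in its history, while the blank subagent would need that detail restated.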

In interactive sessions, spawned agents that aren't teammates also run in the background by default, so you can keep working while they run.
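
As a loose analogy for what running in the background changes, the sketch below uses Python's asyncio to compare a background spawn with one you have to wait on. It assumes nothing about Claude Code's internals; the agent and session functions, the background flag, and the log messages are hypothetical.

```python
import asyncio


async def agent(log: list[str]) -> None:
    """Hypothetical spawned agent; the sleep stands in for real work."""
    await asyncio.sleep(0.01)
    log.append("agent finished")


async def session(background: bool) -> list[str]:
    """Hypothetical session that records the order events happen in."""
    log: list[str] = []
    task = asyncio.create_task(agent(log))
    if not background:
        # Foreground: block until the agent is done before doing anything else.
        await task
    log.append("you keep working")
    # Collect the agent at the end; this returns at once if it already finished.
    await task
    return log


background_order = asyncio.run(session(background=True))
foreground_order = asyncio.run(session(background=False))

print(background_order)  # ['you keep working', 'agent finished']
print(foreground_order)  # ['agent finished', 'you keep working']
```

The background=True case corresponds to the default for non-teammate spawns in interactive sessions: your next step doesn't wait on the agent.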
