Your claude.ai skills and plugins come with you to Claude Code

Feature: Plugins
Surface: CLI
Department: Engineering
[Image: Claude Code's Skills list with five skills, each labeled "claude.ai sync"]

Skills and plugins you've enabled on your claude.ai account now sync to Claude Code sessions in the terminal that are signed in with the same account, so you don't have to install them twice or keep two copies in step.

If Claude edits a synced skill in the terminal, Claude Code tells you that the change isn't saved to your account and explains how to save it. To opt out of syncing, set syncClaudeAiSkills (for skills) or syncClaudeAiPlugins (for plugins) to false.
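
If you'd rather script the opt-out than edit by hand, here is a minimal sketch. The opt_out_of_sync helper and its parameters are hypothetical and not part of Claude Code.

```python
import json
from pathlib import Path


def opt_out_of_sync(path: Path, skills: bool = True, plugins: bool = True) -> dict:
    """Hypothetical helper: turn off claude.ai sync in a JSON settings file."""
    # Load existing settings so unrelated keys survive; start empty if there is no file.
    settings = json.loads(path.read_text(encoding="utf-8")) if path.exists() else {}

    # Set each chosen setting to false to opt out.
    if skills:
        settings["syncClaudeAiSkills"] = False
    if plugins:
        settings["syncClaudeAiPlugins"] = False

    # Create the parent directory if needed, then write the merged settings back.
    path.parent.mkdir(parents=True, exist_ok=True)
    path.write_text(json.dumps(settings, indent=2) + "\n", encoding="utf-8")
    return settings
```

For example, with your user settings in ~/.claude/settings.json, calling opt_out_of_sync(Path.home() / ".claude" / "settings.json", plugins=False) sets only syncClaudeAiSkills to false and leaves the plugin setting untouched.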
