Type ultrathink to run one turn at xhigh effort

In the terminal, typing ultrathink can raise the current turn to xhigh effort on supported models without changing your session's effort setting.

Surface: CLI
Department: Engineering
Image: the Claude Code terminal, with ultrathink in rainbow colors in the prompt and the spinner reading "thinking with xhigh effort"

When you type ultrathink in the terminal, it can now raise that turn to xhigh effort without changing your session's effort setting. This works on Claude Opus 5.5, Claude Sonnet 5.5, Claude Haiku 5.5, and Claude Fable 5.1 through the Claude API.
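One way to picture the per-turn behavior is the minimal sketch below, which is an illustration rather than Claude Code's actual implementation. The model names and the xhigh level come from this update; "medium" is an effort level below xhigh, and Session and turn_effort are the example's own helper names.

```python
from dataclasses import dataclass

# Model names listed in this update.
SUPPORTED_MODELS = {
    "Claude Opus 5.5",
    "Claude Sonnet 5.5",
    "Claude Haiku 5.5",
    "Claude Fable 5.1",
}


@dataclass(frozen=True)  # frozen: a turn cannot modify the session setting
class Session:
    """Hypothetical stand-in for a terminal session."""
    model: str
    effort: str
    via_claude_api: bool


def turn_effort(session: Session, ultrathink_typed: bool) -> str:
    """Hypothetical helper: return the effort level for one turn."""
    eligible = session.via_claude_api and session.model in SUPPORTED_MODELS
    if ultrathink_typed and eligible:
        # Raise this turn to xhigh.
        return "xhigh"
    # Every other turn uses the unchanged session setting.
    return session.effort


# "medium" is an effort level below xhigh.
session = Session(model="Claude Opus 5.5", effort="medium", via_claude_api=True)
print(turn_effort(session, ultrathink_typed=True))   # xhigh
print(turn_effort(session, ultrathink_typed=False))  # medium
```

Because the boost doesn't change the session's effort setting, the next turn without the word falls back to the session's setting.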

Type it while Claude is working to raise effort for the rest of that turn. This requires Claude Code 2.1.311 or later.
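If you want to check the version requirement in a script, a rough sketch follows. It assumes you already have the version as text containing a major.minor.patch number; meets_minimum_version is a hypothetical helper, not part of Claude Code.

```python
import re

# Minimum version stated in this update.
MINIMUM_VERSION = (2, 1, 311)


def meets_minimum_version(version_text: str) -> bool:
    """Hypothetical helper: compare the first x.y.z in the text to the minimum."""
    # Assumption: the text contains a major.minor.patch number.
    match = re.search(r"(\d+)\.(\d+)\.(\d+)", version_text)
    if match is None:
        raise ValueError(f"no version number found in {version_text!r}")
    # Integer tuples compare component by component, left to right.
    return tuple(int(part) for part in match.groups()) >= MINIMUM_VERSION


print(meets_minimum_version("2.1.311"))  # True
print(meets_minimum_version("2.1.99"))   # False
```

Comparing integers matters here: compared as plain strings, "2.1.99" would sort after "2.1.311" and pass by mistake.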

The word appears in rainbow colors only where it can raise effort, so it stays plain when it's quoted, part of a file path, or held back by a lower effort limit. On a provider where it can't raise effort, such as Amazon Bedrock, set the effort level instead.
