Claude is now available on Apple Watch

Talk with Claude from your wrist. Claude for Apple Watch is available on all plans.

Product: Claude
Feature: Voice
Surface: Mobile
[Image: Claude's Apple Watch screen thinking, with mic and cancel buttons, on a sage green background]

You can now talk with Claude from your wrist. Start a new voice conversation, like asking what to make for dinner while you walk, or approve actions.

Claude for Apple Watch is available on Free, Pro, Max, Ultra, Team, and Enterprise plans. On Enterprise, it's off by default at launch, and an owner can turn it on. It isn't available to some organizations, including those that have enabled HIPAA.

To start, update Claude on your iPhone, then open Claude on your watch with your iPhone nearby. If Claude doesn't appear on your watch, install it from the Watch app on your iPhone.
