Beta · Oct 8, 2026

Claude Dashboards and Claude Motion are now available in beta

Ask Claude for a dashboard that stays current with your data, or an animated explainer built as code you can edit.

Feature: Artifacts
[Image: A "Store returns" dashboard marked "Updated now", with a bar chart of returns by store]

Claude Dashboards and Claude Motion are now available in beta:

  • Claude Dashboards connects to a data platform such as Amazon Redshift, BigQuery, ClickHouse, Databricks, or Snowflake, and works with your other connectors, such as Salesforce. Ask a question in plain language, and Claude builds the dashboard and keeps it current as the data changes. Each chart shows the query behind it. Claude Dashboards is in beta on paid plans.
  • Claude Motion animates your text, charts, shapes, and images by writing code, not by calling a video generation model. Because the animation is code, any word, number, or timing stays editable. Claude Motion is in beta on Team and Enterprise plans.
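To illustrate why an animation written as code stays editable, here is a minimal sketch, assuming each element is a text label with a linear fade-in. The names `FadeIn` and `render`, the sample labels, and the timings are hypothetical; this is not the format Claude Motion produces.

```python
from dataclasses import dataclass, replace


# Hypothetical type for illustration only, not Claude Motion's output format.
@dataclass(frozen=True)
class FadeIn:
    text: str        # label shown on screen
    start: float     # seconds at which the fade begins
    duration: float  # seconds the fade lasts (assumed to be > 0)

    def opacity(self, t: float) -> float:
        # Linear progress through the fade, clamped to the range [0, 1].
        progress = (t - self.start) / self.duration
        return min(1.0, max(0.0, progress))


def render(scene: list, t: float) -> list:
    # Hypothetical helper: compute each label's opacity at time t.
    return [(item.text, item.opacity(t)) for item in scene]


# Made-up sample scene.
scene = [FadeIn("Store returns", 0.0, 1.0), FadeIn("by store", 1.0, 2.0)]

# Change one word and one timing; the first element is reused unchanged.
edited = [scene[0], replace(scene[1], text="by region", duration=0.5)]

print(render(scene, 2.0))   # [('Store returns', 1.0), ('by store', 0.5)]
print(render(edited, 2.0))  # [('Store returns', 1.0), ('by region', 1.0)]
```

In this sketch every frame is computed from the parameters, so changing a word or a timing is a small edit to one element and the rest of the scene is untouched.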

On Enterprise plans, Claude Dashboards and Claude Motion are off by default. Admins can turn them on in Organization settings > Artifacts.
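The dashboard behavior described above, where a chart shows its query and stays current as data changes, can be sketched as a chart that stores a query rather than a snapshot of results. This is a minimal sketch, assuming an in-memory SQLite database stands in for the data platform. The `Chart` class, the `store_returns` table, and the sample rows are hypothetical, and how Claude Dashboards actually refreshes may differ.

```python
import sqlite3
from dataclasses import dataclass


# Hypothetical type for illustration only, not the Claude Dashboards API.
@dataclass(frozen=True)
class Chart:
    title: str
    query: str  # kept with the chart so a reader can inspect it

    def refresh(self, conn: sqlite3.Connection) -> list:
        # Re-run the stored query so the result reflects the current rows.
        return conn.execute(self.query).fetchall()


# Assumption: SQLite stands in for a warehouse; the rows are made up.
conn = sqlite3.connect(":memory:")
conn.execute("CREATE TABLE store_returns (store TEXT)")
conn.executemany(
    "INSERT INTO store_returns VALUES (?)", [("A",), ("A",), ("B",)]
)

chart = Chart(
    title="Store returns",
    query="SELECT store, COUNT(*) FROM store_returns GROUP BY store ORDER BY store",
)

before = chart.refresh(conn)
conn.execute("INSERT INTO store_returns VALUES ('B')")  # new data arrives
after = chart.refresh(conn)

print(chart.query)
print(before)  # [('A', 2), ('B', 1)]
print(after)   # [('A', 2), ('B', 2)]
```

Storing the query serves both goals in this sketch: the same string can be displayed for review and re-run to pick up new rows.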
