Claude Data certified queries and live sharing now generally available

Certified queries and live sharing in Claude Data are now out of beta.

Product: Claude
Feature: Artifacts
Department: Data science
Account type: Team, Enterprise

Certified queries and live sharing in Claude Data are now generally available. Your data team can certify the official queries it has approved so that new dashboards can reuse them. Any chart built on a certified query carries a badge.

On Team plans, certified queries and live sharing are both on by default. For most Enterprise organizations, certified queries turn on by default on January 6, 2027. Live sharing stays off by default on Enterprise plans. Organizations that turned live sharing on during the beta keep it on.

With live sharing, people in your organization who open a dashboard you've shared see results from your connections, even if they don't have access to the data source behind that dashboard. Live sharing covers only the queries the dashboard needs.

Certified queries and live sharing are available in Claude Data on Team and Enterprise plans, on web, desktop, and mobile. Both require a data connector, such as a warehouse or CRM.

Admins can turn Claude Data on or off at any time in Organization settings > Artifacts, and can turn live sharing on or off separately in the same place.

Earlier updates

Dec 17, 2026

Dictate with quick write

Quick write, now rolling out in beta, lets you dictate with Claude in other apps on macOS, Windows, and Linux (X11). What you say is typed at your cursor.

[Image: A dictation bar listening below an email draft, with typed words ending at a blue text cursor]

Dec 16, 2026