Claude Dashboards is now generally available as Claude Data

The release adds data stories, certified queries, live sharing, design systems, caching, and tracked changes. Certified queries and live sharing are in beta.

Product: Claude
Feature: Artifacts
Department: Data science
[Image: The shared Pie pre-orders dashboard with stat cards and a flavor chart]

Claude Dashboards is now generally available under a new name, Claude Data, because it covers more than dashboards. Claude can help you draft data stories or narrated videos from your metrics, which you review before sharing.

Dashboards can follow your design system, and caching makes them load faster. You can set a refresh cadence for each dashboard. Tracked changes show who edited what, so you can go back to an earlier version.

Certified queries and live sharing are in beta. Your data team can certify the queries everyone should use, and charts built on those queries carry a certified badge. With live sharing, colleagues see up-to-date numbers when they open a shared dashboard, even without access to the connectors behind it. They see the results of the queries you've approved and can't run any other queries with your access.
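The live sharing rules can be sketched as an allowlist: viewers ask for an approved query by name, the query runs on the owner's connection, and anything else is refused. This is a rough illustration, not Claude Data's implementation. The `SharedDashboard` class, its `view` method, the query names, and the sample rows are hypothetical, and an in-memory SQLite database stands in for a warehouse connector.

```python
import sqlite3


class SharedDashboard:
    """Hypothetical allowlist model of live sharing; not a Claude Data API."""

    def __init__(self, owner_conn, approved, certified):
        self._conn = owner_conn           # the owner's access to the data
        self._approved = dict(approved)   # query name -> SQL the owner approved
        self._certified = set(certified)  # names the data team has certified

    def view(self, name):
        # Viewers pass a query name, not SQL, and unapproved names are refused.
        if name not in self._approved:
            raise PermissionError(f"query not approved: {name}")
        # The query runs on each view, so the result reflects current data.
        rows = self._conn.execute(self._approved[name]).fetchall()
        return {"rows": rows, "certified": name in self._certified}


# Placeholder data in SQLite, standing in for a warehouse.
conn = sqlite3.connect(":memory:")
conn.execute("CREATE TABLE preorders (flavor TEXT, qty INTEGER)")
conn.executemany(
    "INSERT INTO preorders VALUES (?, ?)", [("apple", 3), ("cherry", 2)]
)

dashboard = SharedDashboard(
    conn,
    approved={"total": "SELECT SUM(qty) FROM preorders"},
    certified={"total"},
)

before = dashboard.view("total")
conn.execute("INSERT INTO preorders VALUES (?, ?)", ("apple", 4))
after = dashboard.view("total")
print(before)  # {'rows': [(5,)], 'certified': True}
print(after)   # {'rows': [(9,)], 'certified': True}
```

Approval and certification are kept separate here because they come from different people: you approve what a shared dashboard can run, while the data team certifies which queries earn the badge.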

Claude Data is available on all paid plans, on web, desktop, and mobile. It requires a data connector, such as a warehouse or CRM. It's on by default for Team plans and turns on by default for Enterprise plans on November 20. Admins can change this setting at any time in Organization settings > Artifacts.
