Dec 14, 2026

Claude Design is now built into Claude

You can now go from an idea to a design in the same Claude conversation, so we closed the separate site at claude.ai/design on December 14, 2026.

Product: Claude

Claude Design now works inside Claude, so you can start a design in any chat, in Claude Code, or from the Artifacts page. New designs open on a full canvas.

Claude Design is available on Free, Pro, Max, Ultra, Team, and Enterprise plans.

Because designing no longer needs a separate site, we closed claude.ai/design on December 14, 2026. Visiting that address now opens Claude.

If you still have projects from that site, the Help Center covers how to move or download them before they're deleted. Chats and comments from claude.ai/design don't move over and can no longer be read.
