Beta · Jun 17, 2026

Claude Design now follows your design system

Claude Design keeps to your components across projects, lets you edit on the canvas, and hands finished designs off to Claude Code.

Feature: Design
Department: Design
Claude Design now sticks to your design system

Claude Design now keeps to your design system across projects, lets you edit directly on the canvas, and connects to more of the tools you use. It also has a new home in the sidebar of the Claude desktop app.

Moving between design and code is easier too. You can pull in your design system with /design-sync, hand a finished design to Claude Code, or start from a Claude Code session with /design. Larger teams also get a new admin role that can approve a single standard design system and lock down edits.

Claude Design now shares usage limits with the rest of your work in Claude. It is in beta on paid plans: on by default on Pro, Max, Ultra, and Team, and off by default on Enterprise until an admin turns it on.
