Dec 1, 2026

Claude Design has moved into Claude

Claude Design now lives in Claude. The standalone site at claude.ai/design will close on December 14, so move or download your projects before then.

Product: Claude

Claude Design now lives inside Claude as an artifact type on every plan. The standalone site at claude.ai/design closes on December 14, 2026.

A project's owner can keep it by choosing Move to Claude in that project or by downloading the project's files as a ZIP. Neither option includes chats or comments. A move can't be undone, and the original project becomes read-only. Move to Claude is rolling out to paid plans in stages. Design systems that have already moved become read-only on the standalone site once Move to Claude reaches your organization.

Organizations with the HIPAA-ready configuration can move projects once an Owner turns on Artifacts and Design. Organizations with zero data retention (ZDR) for Claude Code can move projects once an Owner turns on artifacts. Moved projects and design systems aren't covered under your business associate agreement (BAA), so keep protected health information (PHI) out of them. ZDR doesn't cover artifacts.

To keep anything that can't be moved, its owner must download it as a ZIP before December 14.
