Beta · Jun 30, 2026

Claude Desktop is now available on Linux

Claude Desktop is now in beta on Ubuntu and Debian, with chat, Claude Cowork, and Claude Code in one app.

Surface: Desktop

Claude Desktop now runs on Linux in beta, so you can work with Claude in its own app instead of a browser tab or the terminal. Chat, Claude Cowork, and Claude Code work as they do on macOS and Windows, apart from Computer Use and dictation.

Chat, Claude Cowork, and Claude Code are available on all paid plans. The app runs on Ubuntu and Debian, on x64 and arm64.
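To check whether a machine matches that list, here is a minimal sketch. It assumes the distribution identifies itself through the ID field in /etc/os-release and that dpkg reports the package architecture (Debian and Ubuntu call x64 "amd64"). The is_supported helper is a hypothetical name for illustration, not an Anthropic tool.

```shell
#!/bin/sh
# Hypothetical helper: succeeds only for the distros and architectures listed above.
is_supported() {
  case "$1" in ubuntu|debian) ;; *) return 1 ;; esac
  case "$2" in amd64|arm64) ;; *) return 1 ;; esac  # amd64 is Debian's name for x64
  return 0
}

# Assumption: /etc/os-release sets ID and dpkg is installed; otherwise use "unknown".
distro=$( (. /etc/os-release && echo "$ID") 2>/dev/null || echo unknown )
arch=$(dpkg --print-architecture 2>/dev/null || echo unknown)

if is_supported "$distro" "$arch"; then
  echo "$distro/$arch is on the supported list"
else
  echo "$distro/$arch is not on the supported list"
fi
```

The check matches the ID exactly, so derivatives that report their own ID come back as not listed.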

To start, add Anthropic's apt repository, then run:

sudo apt install claude-desktop

After that, updates come with your regular system package updates.
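If you want to update just this package instead of the whole system, a minimal sketch with standard apt commands might look like this, assuming Anthropic's repository is already configured. The update_claude_desktop function and its runner argument are hypothetical names for illustration.

```shell
#!/bin/sh
# Hypothetical helper. Assumption: Anthropic's apt repository is already added.
# Pass "echo" to preview the commands; with no argument, "env" runs them.
update_claude_desktop() {
  runner=${1:-env}
  # Refresh package lists, then upgrade claude-desktop only if it is already installed.
  "$runner" sudo apt update &&
    "$runner" sudo apt install --only-upgrade claude-desktop
}

# Preview the commands without changing anything.
update_claude_desktop echo
```

Call update_claude_desktop with no argument to apply the update. A regular sudo apt update followed by sudo apt upgrade picks up the new version along with everything else.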
