Beta | Jun 22, 2026

The full Claude Desktop app is now available on AWS, Google Cloud, and Microsoft Foundry

Organizations on AWS, Google Cloud, and Microsoft Foundry now get chat, Cowork, and Claude Code in one desktop app.

Surface: Desktop
Department: IT and admins
Account type: API

If your organization uses Claude Desktop through AWS, Google Cloud, or Microsoft Foundry, you now get chat, Claude Cowork, and Claude Code in one app, currently in beta. Each of these surfaces has its own policy key, so you decide who gets access to which.

Inference goes through the cloud provider you configure, and conversation history is stored locally. IT teams can roll the app out with per-user SSO, MDM policy templates, and an offline installer. A Microsoft 365 connector can also run entirely on the device.
