Submit plugins to the Claude directory with a new submission portal

Developers on paid Claude plans can now submit plugins to the Claude directory through a new submission portal.

Feature: Plugins
Department: Engineering

[Image: plugin submission form steps shown behind a submitted plugin's "In review" status page]

You can point the portal at a remote Model Context Protocol (MCP) server, or submit a GitHub repo that bundles MCP servers and skills.
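
If you take the GitHub route, it can help to confirm what your repo bundles before you submit it. Here is a minimal sketch of such a check. It assumes servers are declared under `mcpServers` in a root `.mcp.json` and that each skill lives at `skills/<name>/SKILL.md`; this announcement does not specify the layout the portal expects. The `inventory` helper, the server and skill names, and the URL are hypothetical.

```python
import json
import tempfile
from pathlib import Path


def inventory(repo: Path) -> dict[str, list[str]]:
    """Hypothetical helper: list the MCP servers and skills found in a repo."""
    # Assumption: servers are keys under "mcpServers" in a root .mcp.json.
    config = repo / ".mcp.json"
    servers: list[str] = []
    if config.is_file():
        servers = sorted(json.loads(config.read_text()).get("mcpServers", {}))
    # Assumption: each skill is a folder under skills/ containing SKILL.md.
    skills = sorted(p.parent.name for p in repo.glob("skills/*/SKILL.md"))
    return {"servers": servers, "skills": skills}


# Build a throwaway repo with one placeholder server and one placeholder skill.
with tempfile.TemporaryDirectory() as tmp:
    repo = Path(tmp)
    server = {"type": "http", "url": "https://mcp.example.com/mcp"}  # placeholder
    (repo / ".mcp.json").write_text(
        json.dumps({"mcpServers": {"example-server": server}})
    )
    skill_dir = repo / "skills" / "example-skill"
    skill_dir.mkdir(parents=True)
    (skill_dir / "SKILL.md").write_text("# Example skill\n")
    found = inventory(repo)

print(found)  # {'servers': ['example-server'], 'skills': ['example-skill']}
```

This only lists what is present locally; it does not reproduce the portal's validation or safety scan.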

Each submission is validated and safety-scanned as soon as you send it. The portal shows the review status and any recommended changes. After a plugin is approved, you decide when to publish it.
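
One way to picture this flow is as a small state machine in which approval and publishing are separate steps. This is a sketch: "Draft", "In review", "Changes requested", "Approved", and "Published" are directory submission statuses, while the event names are the example's own.

```python
from enum import Enum


class Status(Enum):
    DRAFT = "Draft"
    IN_REVIEW = "In review"
    CHANGES_REQUESTED = "Changes requested"
    APPROVED = "Approved"
    PUBLISHED = "Published"


# Hypothetical (status, event) -> next status table.
TRANSITIONS = {
    (Status.DRAFT, "submit"): Status.IN_REVIEW,
    (Status.IN_REVIEW, "request_changes"): Status.CHANGES_REQUESTED,
    (Status.IN_REVIEW, "approve"): Status.APPROVED,
    (Status.CHANGES_REQUESTED, "resubmit"): Status.IN_REVIEW,
    # Publishing is only allowed from APPROVED and needs its own event.
    (Status.APPROVED, "publish"): Status.PUBLISHED,
}


def advance(status: Status, event: str) -> Status:
    """Hypothetical helper: return the next status, or reject the event."""
    try:
        return TRANSITIONS[(status, event)]
    except KeyError:
        raise ValueError(f"cannot {event!r} while {status.value}") from None


status = Status.DRAFT
for event in ("submit", "approve"):
    status = advance(status, event)

print(status.value)  # Approved
```

In this model an approved plugin stays unpublished until you send the `publish` event yourself.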

Once a plugin is live, usage analytics show installs by product surface and version, how often the listing is viewed, and which searches lead to it.
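
To make those three metrics concrete, here is a rough sketch of how they could be derived from raw events. The event schema, surface names, and sample records are made up for illustration; the announcement does not describe an events export or API.

```python
from collections import Counter

# Hypothetical sample events with an assumed schema, not real analytics data.
events = [
    {"type": "view", "query": "issue tracker"},
    {"type": "view", "query": "issue tracker"},
    {"type": "view", "query": "tickets"},
    {"type": "view", "query": None},  # visit that did not come from a search
    {"type": "install", "surface": "surface-a", "version": "1.0.0"},
    {"type": "install", "surface": "surface-a", "version": "1.1.0"},
    {"type": "install", "surface": "surface-b", "version": "1.1.0"},
]

# Installs, grouped by (product surface, version).
installs = Counter(
    (e["surface"], e["version"]) for e in events if e["type"] == "install"
)

# Total listing views, whether or not a search led to them.
views = sum(1 for e in events if e["type"] == "view")

# Search queries that led to a view of the listing.
searches = Counter(
    e["query"] for e in events if e["type"] == "view" and e["query"]
)

print(views)                    # 4
print(searches.most_common(1))  # [('issue tracker', 2)]
```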

Claude supports MCP 2.0, with the MCP Apps and Enterprise Managed Auth extensions.
