Dec 14, 2026

Claude Docs links can now open without an account

Most new Claude Docs you share by link can now open for people who don't have a Claude account.

Product: Claude
Feature: Artifacts
[Diagram: a Claude Docs page shared with anyone with the link, viewable with no Claude account]

Most new Claude Docs you share using the "Anyone with the link" option now open for people without a Claude account, so someone outside your organization can read your doc without signing up first.

To share a doc this way, open it, click Share, and choose "Anyone with the link." People who open the doc from the link can only view it.

The "Anyone with the link" option is available on Free, Pro, Max, and Ultra plans, and on eligible Team and Enterprise plans. On Team and Enterprise plans, organization Owners decide whether people can use this option through the External sharing setting in Organization settings > Artifacts.
