Dec 10, 2026

Claude Duet is out of research preview

Claude Duet, our proactive agent that checks connected tools like your email and calendar and picks up tasks without waiting to be asked, is out of research preview. It's available on Pro, Max, Ultra, and Team plans.

[Image: a phone with the Claude Duet app open on a morning brief, showing interview scheduling and a permit awaiting OK, on a lavender background]

Claude Duet is out of research preview, with no waitlist. It's available on iOS, Android, Mac, and the web to all Pro, Max, Ultra, and Team subscribers, except in the EEA, the UK, and Switzerland, where we are working to add support. On Team plans, it turns on by default on December 17, 2026; owners can turn it on sooner or keep it off.

What we learned during the research preview shaped the version of Claude Duet rolling out today in four ways: it finishes more of the work, interrupts you less often, integrates more deeply with other Claude products, and shows you more of what it's doing.

Claude Duet is built to check with you before taking important actions, like sending an email or making a purchase. It won't always ask first, though: for example, it may not ask when it runs a task you've scheduled.
