Beta · Oct 21, 2026

Claude Duet can now pay with Link

Connect Link, Stripe's digital wallet, and Claude Duet can pay for purchases you approve.

Feature
Plugins

Claude Duet can now pay with Link, Stripe's digital wallet, for purchases you approve. To start, select the Plugins icon in Claude Duet, then Payments, then Link.

Link in Claude Duet is available on Pro, Max, and Ultra plans in the US and requires a US payment method.

Ask Claude Duet for something, like ink for the office printer, and it finds the item and asks you to approve the purchase. Once you approve the amount in the Link mobile app or at app.link.com, Claude Duet pays with a one-time card limited to that amount.

Claude Duet doesn't have access to your full card or bank account numbers.
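
To make the approval flow concrete, here is a minimal sketch of the rules described above: no card without your approval, one charge per card, and never more than the approved amount. It is an illustration only, not how Link or Claude Duet is built. Every name (`OneTimeCard`, `issue_card`, `PaymentDeclined`) and the $45.99 price are hypothetical.

```python
from dataclasses import dataclass


class PaymentDeclined(Exception):
    """Hypothetical error raised when a payment breaks one of the rules."""


@dataclass
class OneTimeCard:
    """Hypothetical one-time card. It holds a spending limit only,
    with no field for the full card or bank account number."""

    limit_cents: int
    used: bool = False

    def charge(self, amount_cents: int) -> None:
        if self.used:
            raise PaymentDeclined("card already used")
        if amount_cents > self.limit_cents:
            raise PaymentDeclined("amount exceeds the approved limit")
        self.used = True


def issue_card(amount_cents: int, approved: bool) -> OneTimeCard:
    """Hypothetical helper: issue a card capped at the approved amount."""
    if not approved:
        raise PaymentDeclined("purchase not approved")
    return OneTimeCard(limit_cents=amount_cents)


# Hypothetical purchase: printer ink approved at $45.99.
card = issue_card(4599, approved=True)
card.charge(4599)
```

In this sketch, a second charge on the same card is declined, so each new purchase needs its own approval.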
