Beta · Oct 21, 2026

Claude Duet is now available as a research preview

Claude Duet is a new app in which Claude works as a proactive agent. Access is by waitlist, starting with Pro, Max, and Ultra subscribers in the US.

Account type: Individual

Claude Duet opens as a research preview

Claude Duet, a new app in which Claude acts as a proactive agent, is now available as a research preview for Pro, Max, and Ultra plans.

Claude surfaces what needs your attention, does the tasks you hand it, keeps working after you step away, and can take action in the apps you've connected.

Claude Duet carries over the memory, skills, and connected apps from your Claude account. It also has a virtual machine with its own browser, so your laptop or phone doesn't have to be on while it works.

You can use Claude Duet on claude.ai or as a standalone app on iOS and Android. During the research preview, it's included in Pro, Max, and Ultra plans and shares their usage limits. Access is by waitlist, starting in the US.
