Claude Fable 5.1 and Claude Mythos 5.1

[Image: Claude model menu open under the message box with Fable 5.1 checked]

Claude Fable 5.1 succeeds Claude Fable 5 for long-running agentic coding, knowledge work, and research. Claude Mythos 5.1 ships alongside it for Project Glasswing participants.

Both models have a 1M token context window by default, 128K max output tokens, and always-on adaptive thinking. Pricing is $10 per million input tokens and $50 per million output tokens, the same as Fable 5. Cache reads drop to $0.25 per million tokens. Fable 5.1 is available on the Claude API, Amazon Bedrock, Google Cloud, and Microsoft Foundry.
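
To see what these rates mean for a single request, here is a minimal sketch of the arithmetic. It assumes $10 applies to uncached input tokens, $50 to output tokens, and $0.25 to input tokens read from the cache; it leaves out cache writes and any platform-specific pricing. The function name estimate_cost and the token counts are hypothetical.

```python
from decimal import Decimal

# Rates in USD per million tokens. Assumption: $10 covers uncached input
# and $50 covers output. Cache-write pricing is not modeled.
INPUT_RATE = Decimal("10")
OUTPUT_RATE = Decimal("50")
CACHE_READ_RATE = Decimal("0.25")
MILLION = Decimal(1_000_000)


def estimate_cost(uncached_input: int, cached_input: int, output: int) -> Decimal:
    """Hypothetical helper: return the estimated USD cost of one request."""
    total = (
        uncached_input * INPUT_RATE
        + cached_input * CACHE_READ_RATE
        + output * OUTPUT_RATE
    )
    return total / MILLION


# Illustrative 200K-token prompt with a 4K-token reply, first with no cache
# hits, then with 190K of the prompt served from the cache.
cold = estimate_cost(uncached_input=200_000, cached_input=0, output=4_000)
warm = estimate_cost(uncached_input=10_000, cached_input=190_000, output=4_000)

print(f"cold: ${cold:.4f}")  # cold: $2.2000
print(f"warm: ${warm:.4f}")  # warm: $0.3475
```

Under these assumptions a cached input token costs 1/40 of an uncached one, which matters most for long-running agents that resend a large, stable prefix on every turn.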

Two API restrictions apply:

  • Setting tool_choice to type "any" or "tool" returns a 400 error on these models; use strict tool use or structured outputs instead
  • Thinking blocks can be sent back only to the model that produced them or a newer one
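
One way a client could account for both restrictions before sending a request is sketched here, using plain dictionaries and no network calls. It assumes that "auto" remains an accepted tool_choice type, that strict tool use is enabled with a "strict" flag on each tool definition, and that thinking blocks carry the type "thinking" or "redacted_thinking". The model labels, MODEL_RANK, both helper functions, and the get_weather tool are hypothetical.

```python
import copy

# Hypothetical labels, not official model IDs; a higher rank means newer.
MODEL_RANK = {"fable-5": 0, "fable-5.1": 1}

# tool_choice types that return a 400 on the 5.1 models.
REJECTED_TOOL_CHOICES = {"any", "tool"}

# Assumption: these are the content block types that hold thinking.
THINKING_TYPES = {"thinking", "redacted_thinking"}


def migrate_tool_choice(request: dict) -> dict:
    """Hypothetical helper: return a copy with forced tool choice replaced."""
    migrated = copy.deepcopy(request)
    if migrated.get("tool_choice", {}).get("type") in REJECTED_TOOL_CHOICES:
        # Assumption: "auto" is still accepted and "strict" is the opt-in flag.
        migrated["tool_choice"] = {"type": "auto"}
        for tool in migrated.get("tools", []):
            tool["strict"] = True
    return migrated


def replayable_blocks(blocks: list, produced_by: str, target: str) -> list:
    """Hypothetical helper: drop thinking blocks if the target model is older."""
    if MODEL_RANK[target] >= MODEL_RANK[produced_by]:
        return list(blocks)
    return [block for block in blocks if block["type"] not in THINKING_TYPES]


# Hypothetical request that forces a specific tool.
request = {
    "tool_choice": {"type": "tool", "name": "get_weather"},
    "tools": [
        {
            "name": "get_weather",
            "input_schema": {
                "type": "object",
                "properties": {"city": {"type": "string"}},
                "required": ["city"],
                "additionalProperties": False,
            },
        }
    ],
}
migrated = migrate_tool_choice(request)
print(migrated["tool_choice"])  # {'type': 'auto'}

# A turn produced by the newer model, replayed to the older one.
turn = [{"type": "thinking", "thinking": "..."}, {"type": "text", "text": "Done."}]
kept = replayable_blocks(turn, produced_by="fable-5.1", target="fable-5")
print([block["type"] for block in kept])  # ['text']
```

The swap is not an exact equivalent: with "auto" the model may answer without calling a tool, so code that only used a forced tool call to get schema-shaped JSON is likely a better fit for structured outputs.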
