Claude Fable 5.2 and Claude Mythos 5.2

Claude Fable 5.2 is for your hardest, longest-running technical work: up to 30% faster and 20% cheaper than Claude Fable 5.1. Claude Mythos 5.2 is for cyber and life sciences organizations in our verification programs.

[Image: Messages API call in Python with the model set to claude-fable-5-2, highlighted]

Claude Fable 5.2 takes on the most ambitious, open-ended technical work, like a software migration that runs for hours. It generates output up to 30% faster than Fable 5.1 and costs less: $8 per million input tokens and $40 per million output tokens, down from $10 and $50.
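
To see what those rates mean for a single job, here is a minimal sketch of the arithmetic. The prices are the ones above; the estimate_cost helper and the token counts are hypothetical, and the sketch assumes plain per-token billing with no discounts or surcharges.

```python
# USD per million tokens as (input, output), using the prices listed above.
PRICES = {
    "Fable 5.1": (10, 50),
    "Fable 5.2": (8, 40),
}


def estimate_cost(model: str, input_tokens: int, output_tokens: int) -> float:
    """Hypothetical helper. Assumes plain per-token billing, nothing else."""
    input_price, output_price = PRICES[model]
    return (input_tokens * input_price + output_tokens * output_price) / 1_000_000


# Hypothetical workload: 2M input tokens and 500K output tokens.
old_cost = estimate_cost("Fable 5.1", 2_000_000, 500_000)
new_cost = estimate_cost("Fable 5.2", 2_000_000, 500_000)

print(f"${old_cost:.2f} -> ${new_cost:.2f}")      # $45.00 -> $36.00
print(f"{1 - new_cost / old_cost:.0%} cheaper")   # 20% cheaper
```

Both rates drop by the same fraction, so the saving is 20% for any mix of input and output, provided the token counts stay the same.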

For most coding and knowledge work, start with Claude Opus 5.5 and move up to Fable 5.2 when the task outgrows it.

To use Fable 5.2, pick it in the model selector, run /model fable in Claude Code 2.1.321 or later, or call claude-fable-5-2 through the API. It has a 1M token context window and 128K max output tokens, and it is available on the Claude API, Claude Platform on AWS, Amazon Bedrock, Google Cloud, and Microsoft Foundry.
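
For the API route, here is a minimal sketch of a Messages API call using only the Python standard library. The model ID comes from above. The endpoint URL, the headers, the anthropic-version value, and the ANTHROPIC_API_KEY variable follow the usual Claude API conventions; the build_request helper, the prompt, and the max_tokens value are hypothetical. Other platforms may use different endpoints, authentication, and model IDs.

```python
import json
import os
import urllib.request

# The standard Claude API endpoint and version header.
API_URL = "https://api.anthropic.com/v1/messages"
API_VERSION = "2026-10-21"


def build_request(prompt: str, api_key: str, max_tokens: int = 1024):
    """Hypothetical helper: build (but do not send) a Messages API request."""
    body = {
        "model": "claude-fable-5-2",
        "max_tokens": max_tokens,  # illustrative, far below the 128K limit
        "messages": [{"role": "user", "content": prompt}],
    }
    return urllib.request.Request(
        API_URL,
        data=json.dumps(body).encode("utf-8"),
        headers={
            "x-api-key": api_key,
            "anthropic-version": API_VERSION,
            "content-type": "application/json",
        },
        method="POST",
    )


# Send only when a key is set (variable name: ANTHROPIC_API_KEY).
key = os.environ.get("ANTHROPIC_API_KEY")
if key:
    request = build_request("Outline a plan for a database migration.", key)
    with urllib.request.urlopen(request) as response:
        reply = json.load(response)
    # Print only the text blocks of the reply.
    for block in reply["content"]:
        if block["type"] == "text":
            print(block["text"])
```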

Claude Mythos 5.2 is the same model, offered to organizations in the Cyber and Life Sciences Verification Programs. Claude Security now scans with it.

  • For computer use with Fable 5.2, switch to the computer_toolset_20260801 toolset. The switch isn't needed on Amazon Bedrock.
  • If you use the advisor tool with Fable 5.2, the advisor must be Fable 5.2 or Claude Mythos 5.2.
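
These two rules can be sketched as a local pre-flight check to run before switching a workload to Fable 5.2. The toolset name and the allowed advisors come from the notes above; the check_fable_config function, its parameters, and the use of display names instead of API model IDs are hypothetical and not part of any SDK.

```python
from typing import List, Optional

REQUIRED_TOOLSET = "computer_toolset_20260801"
# Assumption: display names stand in for the real API model IDs.
ALLOWED_ADVISORS = {"Claude Fable 5.2", "Claude Mythos 5.2"}


def check_fable_config(
    platform: str,
    computer_toolset: Optional[str] = None,
    advisor: Optional[str] = None,
) -> List[str]:
    """Hypothetical helper: list problems; None means the feature is unused."""
    problems = []
    # Computer use needs the new toolset everywhere except Amazon Bedrock.
    if (
        computer_toolset is not None
        and platform != "Amazon Bedrock"
        and computer_toolset != REQUIRED_TOOLSET
    ):
        problems.append(f"switch to {REQUIRED_TOOLSET}")
    # The advisor must be one of the two 5.2 models.
    if advisor is not None and advisor not in ALLOWED_ADVISORS:
        problems.append(f"unsupported advisor: {advisor}")
    return problems


# "older_toolset" is a made-up placeholder for any earlier toolset.
print(check_fable_config("Claude API", "older_toolset", "Claude Opus 5.5"))
# ['switch to computer_toolset_20260801', 'unsupported advisor: Claude Opus 5.5']
print(check_fable_config("Amazon Bedrock", "older_toolset"))
# []
```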
