Claude Fable 5 and Claude Mythos 5

Claude Fable 5 is our most capable model open to all customers. Claude Mythos 5 is available to Project Glasswing participants.

[Image: code card of a Python Messages API call with the claude-fable-5 model line highlighted]

Claude Fable 5 (claude-fable-5) is a Mythos-class model that we've made safe for general use, and the most capable model we have opened to all customers.
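
A minimal sketch of selecting the model by its ID in a Messages API request, using only the Python standard library. The model ID comes from this post. The endpoint URL, header names, ANTHROPIC_API_KEY variable, and max_tokens value are assumptions based on the usual Messages API shape, and build_request is a hypothetical helper, so check them against the current API reference.

```python
import json
import os
import urllib.request

# Messages API endpoint and version header.
API_URL = "https://api.anthropic.com/v1/messages"
API_VERSION = "2026-10-21"


def build_request(prompt, api_key, model="claude-fable-5", max_tokens=1024):
    """Hypothetical helper: build (but do not send) a single-turn request."""
    body = {
        "model": model,            # the model ID selects Fable 5
        "max_tokens": max_tokens,  # illustrative cap on generated tokens
        "messages": [{"role": "user", "content": prompt}],
    }
    return urllib.request.Request(
        API_URL,
        data=json.dumps(body).encode("utf-8"),
        headers={
            "x-api-key": api_key,
            "anthropic-version": API_VERSION,
            "content-type": "application/json",
        },
        method="POST",
    )


if __name__ == "__main__":
    key = os.environ.get("ANTHROPIC_API_KEY")  # assumed variable name
    request = build_request("Hello, Claude", key or "missing-key")
    if key:
        with urllib.request.urlopen(request) as response:
            reply = json.load(response)
        # Assumption: content may hold non-text blocks, so print only text.
        for block in reply["content"]:
            if block["type"] == "text":
                print(block["text"])
    else:
        # Without a key, show the payload that would be sent.
        print(request.data.decode("utf-8"))
```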

Claude Mythos 5 (claude-mythos-5) is the same underlying model with safeguards lifted in specific areas, and it is available to Project Glasswing participants. Both models cost $10 per million input tokens and $50 per million output tokens.
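
A quick sketch of how these rates translate into a per-request cost. It assumes the two list prices are the only charges, with no discounts or other adjustments. The estimate_cost helper and the token counts are hypothetical.

```python
# List prices in USD per million tokens (same for both models).
INPUT_PRICE_PER_MTOK = 10
OUTPUT_PRICE_PER_MTOK = 50


def estimate_cost(input_tokens, output_tokens):
    """Hypothetical helper: USD cost, assuming list prices only."""
    return (
        input_tokens * INPUT_PRICE_PER_MTOK
        + output_tokens * OUTPUT_PRICE_PER_MTOK
    ) / 1_000_000


# Illustrative request: $2.00 of input plus $0.40 of output.
print(f"${estimate_cost(200_000, 8_000):.2f}")  # prints $2.40
```

At these rates, one output token costs as much as five input tokens.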

Both models have a 1M-token context window and always-on adaptive thinking. Fable 5 also runs safety classifiers.
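
A rough sketch of budgeting against the context window. It assumes that 1M means exactly 1,000,000 tokens and that the prompt, thinking, and reply all share the window; any separate per-request output limit is ignored. The remaining_budget helper and the prompt size are hypothetical.

```python
# Assumption: "1M" is exactly 1,000,000 tokens.
CONTEXT_WINDOW = 1_000_000


def remaining_budget(prompt_tokens):
    """Hypothetical helper: tokens left for thinking and the reply.

    Assumes prompt, thinking, and reply share one window.
    """
    if prompt_tokens > CONTEXT_WINDOW:
        raise ValueError("prompt exceeds the context window")
    return CONTEXT_WINDOW - prompt_tokens


# Illustrative large prompt.
print(remaining_budget(850_000))  # prints 150000
```

Because thinking is always on, it makes sense to leave headroom rather than fill the window with the prompt.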

Fable 5 is fully available on the Claude API and on consumption-based Enterprise plans. Subscription plans get access in stages; see the announcement for the schedule.
