Dec 18, 2026

Have Claude find verification codes on Team plans

On Team plans, Claude can now find a two-step verification code during a browser task and fill it in once you give your OK.

Product: Claude
Account type: Individual, Team
[Image: Verification code card showing a found code, with "Dismiss", "Type it instead", and "Fill in" buttons]

When a site asks for a two-step verification code partway through a browser task, you can now have Claude find the code in a connected app, like your email, and fill it in with your OK. This works in the built-in browser in Claude Cowork, in Claude in Chrome, and in the cloud browser. Claude can see the codes it finds, so you can type a code yourself instead whenever you prefer.

Having Claude find codes is now generally available on Team plans and was already available on Pro, Max, and Ultra plans. It's on by default, and admins can turn it off in Organization settings. On Enterprise plans, it will turn on by default on January 19, 2027. Team and Enterprise plans don't include the cloud browser.

Earlier updates

Dec 18, 2026
Dec 17, 2026

Dictate with quick write

Quick write, now rolling out in beta, lets you dictate with Claude in other apps on macOS, Windows, and Linux (X11). What you say is typed where your cursor is.

[Image: A dictation bar listening below an email draft, with typed words ending at a blue text cursor]