Claude for Excel, PowerPoint, and Word are now generally available

The three add-ins leave beta, Claude for Outlook enters public beta, and one conversation carries across all four.

Claude for Excel, PowerPoint, and Word are now generally available, and Claude for Outlook is in public beta. All four are open to Mac and Windows users on any paid plan.

Claude keeps the context of your conversation as you move between apps. You can triage an email in Outlook, draft the memo in Word, build the analysis in Excel, and turn it into a deck in PowerPoint without explaining the work again.

Admins deploy the add-ins from Microsoft AppSource through the Microsoft admin center. On the Enterprise plan, you can also stream prompts, tool calls, and document references to your own OpenTelemetry collector.
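
If you are setting up a collector to receive this data, here is a minimal sketch of the collector side. It accepts OTLP, the standard OpenTelemetry protocol, over HTTP, with pipelines for traces and logs. The port is the OTLP/HTTP default.

```yaml
receivers:
  otlp:  # Accept OTLP over HTTP
    protocols:
      http:
        endpoint: 0.0.0.0:4318  # Default OTLP/HTTP port, all interfaces

processors:
  batch: {}  # Group records before export, using default settings

exporters:
  debug:
    verbosity: detailed  # Print each record in full to the collector's console output

service:
  pipelines:
    # Traces go to /v1/traces and log records to /v1/logs, so accept both
    logs:
      receivers: [otlp]
      processors: [batch]
      exporters: [debug]
    traces:
      receivers: [otlp]
      processors: [batch]
      exporters: [debug]
```

The debug exporter is a quick way to confirm that records are arriving. Because the stream includes prompts and document references, you would likely add TLS and authentication on the receiver and swap in an exporter for your own backend before using a setup like this in production.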
