Claude for Financial Advisors is now available

A plugin that bundles advisor skills with new connectors to portfolio platforms, CRMs, and planning tools.

Product: Claude
Feature: Plugins
Department: Finance
[Image: Claude for Financial Advisors plugin page listing Wealthbox, Addepar, and BlackRock connectors]

Claude for Financial Advisors is now available. The plugin bundles advisor skills with new connectors to portfolio platforms, CRMs, and planning tools, including BlackRock, Addepar, Envestnet, iCapital, Orion, Wealthbox, Wealth.com, and Zocks.

The skills cover meeting prep, portfolio rebalance reviews, estate and tax briefs, post-meeting follow-up, and compliance review.

Claude prepares briefs and drafts, and it stages actions such as CRM updates for the advisor to approve. Find the plugin in Cowork's plugin browser. We recommend Enterprise plans for registered investment advisers because their audit logs support recordkeeping.
