Beta · Oct 6, 2026

Claude now works inside Google Docs, Sheets, and Slides

The Claude for Google Workspace add-on is now in public beta on paid plans, along with connectors that let you edit files from Claude.

Product: Claude
Feature: Plugins
[Image: Claude side panels in browser windows open to Google Docs, Sheets, and Slides]

Claude for Google Workspace is now in public beta on all paid plans. The add-on opens Claude in a sidebar next to your doc, sheet, or deck.

Claude can read the open file, see what you have selected, and edit the file directly. In the default "Ask before edits" mode, each change appears as an approval card, and Claude waits for you to approve it.

New Google Docs, Sheets, and Slides connectors, also in beta, work the other way around: you start in Claude, which creates and edits your Google files from the chat.

Admins can deploy the add-on to their domain or to selected groups from the Google Admin console. On Team and Enterprise plans, an Owner has to enable the connectors first. On Enterprise, the Compliance API, customer-managed encryption keys, and OpenTelemetry audit export apply to the add-on too.
