Beta · Jul 7, 2026

Claude Code and Cowork are now available in Claude for Government

Both are now in public beta in Claude for Government Desktop, delivered through a FedRAMP High authorized environment.

Surface: Desktop

Public sector teams can now use Claude Code and Claude Cowork, both in public beta, in Claude for Government Desktop.

Claude for Government Desktop is built on the same application our commercial customers use and is delivered through a FedRAMP High authorized environment, so a team can modernize the software behind a public service or work directly with files on the desktop.

Administrators can set defaults, allocate and control spending across departments, and track usage per user and per model. Security teams get tamper-evident audit logs and documentation to support their agency's authorization to operate (ATO) process.
