Oct 5, 2026

Claude for Intune is now available

Organizations that manage iPhones and iPads with Microsoft Intune can now give employees a managed Claude app on both company and personal devices.

Product: Claude
Surface: Mobile
Department: IT and admins
Account type: Enterprise

Claude for Intune is now available as a separate Claude app for iPhone and iPad. Your IT team can protect it with Microsoft Entra Conditional Access and Intune app-protection policies, whether the device belongs to your company or to an employee.

To get started, ask your account team or Claude support to enable Microsoft sign-in for your email domains. After your IT team finishes setup, employees download the app, listed as "Claude Intune," from the App Store or your Company Portal, then sign in with Microsoft and your company's SSO.

Claude for Intune is available on Enterprise plans that have SSO set up for Claude.
