
A refreshed look for Claude's mobile apps is rolling out gradually, starting with Claude for iOS. Your chats, projects, and plan stay the same.
The new look needs iOS 26 or later and an up-to-date app. There's nothing to turn on.

The Claude Enterprise Analytics API now counts a chat in Chat and Cowork unified as a session on each UTC day when Claude successfully runs a Bash command, creates a file, or edits a file in that chat. The change is rolling out gradually.
Admins who manage Claude Desktop from the Enterprise Admin Console can now also manage Claude Code and Claude for Excel, PowerPoint, Word, and Outlook from the same console, in beta.
The Cyber Verification Program (CVP) is accepting constrained product applications for Defense Access. Data retention is required.
Computer use is rolling out gradually in beta to Team and Enterprise plans, and it stays off until an Owner or Primary Owner turns it on for the organization.
With easel, a new built-in mod, you can now ask Claude Code for a chart and see charts under metrics results from MCP servers.
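
The Analytics API session rule can be read as counting distinct (chat, UTC day) pairs. Here is a minimal sketch of that reading, not the API's implementation. The Event record, its fields, the action names, the count_sessions function, and the sample events are all hypothetical. The sketch also assumes that "successfully" applies to file creation and edits as well as to Bash commands.

```python
from dataclasses import dataclass
from datetime import datetime, timedelta, timezone

# Hypothetical action names, not identifiers from the Analytics API.
QUALIFYING_ACTIONS = {"bash", "file_create", "file_edit"}


@dataclass(frozen=True)
class Event:
    """Hypothetical record of one action Claude took in a chat."""
    chat_id: str
    action: str
    succeeded: bool
    at: datetime  # timezone-aware timestamp


def count_sessions(events):
    """Count distinct (chat, UTC day) pairs with a successful qualifying action."""
    sessions = {
        (e.chat_id, e.at.astimezone(timezone.utc).date())
        for e in events
        # Assumption: success is required for all three action types.
        if e.succeeded and e.action in QUALIFYING_ACTIONS
    }
    return len(sessions)


# Made-up sample events, all on one local day at UTC-8.
local = timezone(timedelta(hours=-8))
sample_events = [
    Event("a", "bash", True, datetime(2025, 1, 1, 10, tzinfo=local)),         # Jan 1 UTC
    Event("a", "file_create", True, datetime(2025, 1, 1, 11, tzinfo=local)),  # Jan 1 UTC, same session
    Event("a", "file_edit", True, datetime(2025, 1, 1, 17, tzinfo=local)),    # Jan 2 UTC
    Event("b", "bash", False, datetime(2025, 1, 1, 12, tzinfo=local)),        # failed, not counted
]
print(count_sessions(sample_events))  # prints 2
```

Under this reading, one chat can count as two sessions within a single local day if its activity crosses midnight UTC.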

A single Plugins page now replaces the separate Skills, Connectors, and Plugins tabs on Free, Pro, Max, and Ultra plans.
Organizations that run Claude Desktop version 4.16336.0 or later through a third-party provider can now ask Claude for a design or slide deck and edit it, in beta.
In a public beta rolling out on Enterprise plans, your organization can now pick Microsoft Purview sensitivity labels. On a best-effort basis, Claude won't read the content of Microsoft 365 files and email that carry those labels.