Claude for Manufacturing is now available

Claude for Manufacturing is a plugin that drafts quotes, quality reports, and supplier requests from the systems you already run. It includes 17 skills and four connectors.

Product: Claude
Feature: Plugins
Department: Operations
Account type: Team, Enterprise
[Image: Claude for Manufacturing selected in the plugin list, beside a plant quality report]

You can now install Claude for Manufacturing on Team and Enterprise plans. With the plugin, an estimator can, for example, have Claude read a customer's request, compare costs on similar jobs, and draft the quote.

The four connectors cover Autodesk Fusion, Infor, Microsoft 365, and Oracle NetSuite. For systems with no connector, save regular exports to Microsoft 365, and Claude works from those files. The skills are built to end with a person's review before any work reaches a customer or supplier.

To start, install the Claude for Manufacturing plugin and tell Claude, “Set us up.”
