Claude for Outlook is now generally available

Claude for Outlook, the Claude add-in for your Outlook inbox and calendar, is now out of public beta and available on all paid plans.

[Image: Claude pane in Outlook beside an email, with a reply it drafted waiting unsent in the compose box]

Claude for Outlook is now generally available on all paid plans. With this release, all four Claude add-ins for Microsoft 365 are generally available. In Outlook, Claude can triage unread mail, summarize long threads, and draft replies. If you let Claude learn your voice, it can write those replies in it. Drafts stay unsent in the compose pane.

The add-in works in Outlook on the web, in new and classic Outlook on Windows, and in Outlook on Mac. The Windows and Mac clients require a Microsoft 365 subscription. On every client, your mailbox must be on Exchange Online.

If you already use the add-in, you don't need to do anything: installs, permissions, and Microsoft admin consent work as they did in beta. If you're new to the add-in, install it from the Microsoft Marketplace to get started.
