Claude for PowerPoint now builds slides in parallel

Claude for PowerPoint now builds several slides at once, so you can get a full deck back sooner.

Product: Claude

Claude for PowerPoint now builds several slides in parallel, so decks are ready faster.

Claude also follows the look and conventions of the deck or template you are adding to, uses your templates as a starting point, and picks a chart that fits your data.

Claude for PowerPoint is generally available on Pro, Max, Team, and Enterprise plans, in supported versions of PowerPoint on the web, Windows, and Mac. It uses your existing Claude account and is subject to that account's usage limits.
