Claude for Small Business is now available

One toggle puts Claude to work in QuickBooks, PayPal, HubSpot, Canva, Docusign, Google Workspace, and Microsoft 365.

Product: Claude
Feature: Plugins
[Image: Small Business plugin selected in the list, beside a payroll reply with overdue invoices]

Claude for Small Business is now available. It's a package of connectors and ready-to-run workflows for the tools small businesses already depend on: Intuit QuickBooks, PayPal, HubSpot, Canva, Docusign, Google Workspace, and Microsoft 365.

Toggle it on in Claude Cowork, connect your tools, and pick a job, such as planning payroll, closing the month, or chasing invoices. Nothing is sent, posted, or paid until you approve it.

A free on-demand course, AI Fluency for Small Business, is available alongside the package.
