Claude for Small Business adds 27 integrations

Claude for Small Business now includes 43 workflows and 27 new integrations, including Shopify, Xero, Gusto, and Square.

Product: Claude
Feature: Plugins
Department: Operations
[Image: Small Business plugin selected, with Shopify, Gusto, and Square connected]

Claude for Small Business now includes 43 workflows and 27 new integrations with tools owners already use, including Shopify, Xero, Gusto, Square, Stripe, and Zapier. Built around what owners asked for on the spring tour, the workflows extend Claude from running the back office to growing the business.

Claude for Small Business runs in Claude Cowork: install the plugin, run /smb-onboard, connect your tools, and pick a task. Free workshops in 10 US cities and partner webinars run through the fall.
