Claude for Teachers is free for verified US K-12 educators

Verified teachers get premium Claude capabilities, teaching skills, and curricula mapped to standards in all 50 states.

Product: Claude
Feature: Plugins
Account type: Individual
[Image: Teachers page with "Plan a lesson" and "Build a rubric" cards, each with "Try in chat"]

If you're a verified K-12 educator in the US, Claude for Teachers is now free. You get premium Claude capabilities, a library of teaching skills, and a link to evidence-based curricula. Model training is turned off for verified teacher accounts.

The Learning Commons connector lets Claude draw on academic standards from all 50 states, down to the smaller learning competencies under each standard.
