Claude for Teachers is now available to US K-12 schools and districts

Schools and districts can bring Claude for Teachers to every teacher through a free Enterprise offering.

Product: Claude
Account type: Enterprise
[Image: completed application form to verify a school district for Claude for Teachers]

US K-12 schools and districts can now bring Claude for Teachers to every teacher through a free Enterprise offering, with single sign-on, role-based access control, domain capture, and a K-12 data processing agreement.

Teachers get the same teaching skills and the same connection to academic standards in all 50 states, and administrators get the controls they need to roll out Claude for Teachers. The offering is free for qualifying organizations.
