Dec 16, 2026

Claude for Word now lists its redlines in one place

Claude for Word now lists its edits to a counterparty's markup as tracked changes in one place, so you can accept or reject each one.

Product: Claude
Department: Legal

You can now ask Claude for Word to work through a counterparty's markup. In tracked changes mode, each edit Claude makes comes back as a tracked change. The changes are listed in one place, so you can review them and accept or reject each one yourself.

The new editing and redlining experience is available in the Claude for Word add-in on Pro, Max, Team, and Enterprise plans.
