Claude Haiku 5.5

Our cheapest, fastest, and most capable small model costs around 75% less to run than Claude Haiku 4.5.

[Image: Messages API request with the model set to claude-haiku-5-5, highlighted]

Claude Haiku 5.5 (claude-haiku-5-5) is our new small model: cheaper, faster, and more capable than any small model we've shipped before. It is built for high-volume, cost-sensitive work such as summaries, classification, database queries, and subagent tasks.

For prompts under 100K tokens, it costs $0.10 per million input tokens and $0.50 per million output tokens. For prompts over 100K tokens, it costs $0.50 per million input tokens and $2.50 per million output tokens. On average, it costs around 75% less to run than Claude Haiku 4.5.
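
A minimal sketch of how the two price tiers translate into a per-request cost. The estimate_cost helper is hypothetical. It assumes that the prompt size picks the tier and that the tier's rates apply to every token in the request. 100K means 100,000, and a prompt of exactly 100K tokens falls in the lower tier.

```python
# Rates in USD per million tokens, as (input, output).
SHORT_PROMPT_RATES = (0.10, 0.50)  # prompts up to 100K tokens
LONG_PROMPT_RATES = (0.50, 2.50)   # prompts over 100K tokens
TIER_THRESHOLD = 100_000           # 100K means 100,000


def estimate_cost(input_tokens: int, output_tokens: int) -> float:
    """Hypothetical helper: estimate the cost of one request in USD."""
    # Assumption: the prompt size selects the rates for the whole request.
    # A prompt of exactly 100K tokens is billed at the lower tier.
    if input_tokens <= TIER_THRESHOLD:
        input_rate, output_rate = SHORT_PROMPT_RATES
    else:
        input_rate, output_rate = LONG_PROMPT_RATES
    return (input_tokens * input_rate + output_tokens * output_rate) / 1_000_000


print(f"${estimate_cost(20_000, 1_000):.4f}")   # $0.0025
print(f"${estimate_cost(200_000, 1_000):.4f}")  # $0.1025
```

Both rates are five times higher in the upper tier, so under these assumptions, keeping prompts at or below 100K tokens has a large effect on cost.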

The context window is 1M tokens, the maximum output is 128K tokens, and adaptive thinking works with the effort parameter. The model is available on the Claude API, Claude Platform on AWS, Claude in Amazon Bedrock, Claude on Google Cloud, and Claude in Microsoft Foundry.
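
A rough sketch of a Messages API request body that sets effort and stays within the output limit. The build_request helper is hypothetical. Placing effort under an output_config field, using "low" as a value, and reading 128K as 128,000 are all assumptions, so check them against the API reference for your platform.

```python
import json

MODEL = "claude-haiku-5-5"
MAX_OUTPUT_TOKENS = 128_000  # assumption: 128K means 128,000


def build_request(prompt: str, max_tokens: int = 1024, effort: str = "low") -> dict:
    """Hypothetical helper: build a request body without sending it."""
    if not 0 < max_tokens <= MAX_OUTPUT_TOKENS:
        raise ValueError(f"max_tokens must be between 1 and {MAX_OUTPUT_TOKENS}")
    return {
        "model": MODEL,
        "max_tokens": max_tokens,
        # Assumption: effort lives under output_config and accepts "low".
        "output_config": {"effort": effort},
        "messages": [{"role": "user", "content": prompt}],
    }


body = build_request("Summarize this support ticket in one sentence.")
print(json.dumps(body, indent=2))
```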

Code written for Haiku 4.5 can break:

  • Requests that use manual extended thinking (budget_tokens), temperature, top_p, top_k, or assistant message prefill can return a 400 error.
  • The computer_20250124 computer use tool returns a 400 error. Use computer_toolset_20260801 on the Claude API and Google Cloud, or computer_20251124 on Amazon Bedrock.
  • Adaptive thinking is on by default, so a response can begin with thinking blocks.
  • Expect the same text to use more tokens than it did on Haiku 4.5.
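
One way to act on this list is to check existing requests before switching models and to read responses by block type. This is a sketch: both helpers and the platform keys are hypothetical, and it assumes the usual Messages API shape, where budget_tokens sits inside a thinking object, a prefill is a trailing assistant message, and each response content block carries a type field.

```python
SAMPLING_FIELDS = ("temperature", "top_p", "top_k")

# Platform keys are hypothetical labels; tool versions come from the list above.
COMPUTER_TOOL_REPLACEMENT = {
    "claude_api": "computer_toolset_20260801",
    "google_cloud": "computer_toolset_20260801",
    "bedrock": "computer_20251124",
}


def find_migration_issues(request: dict, platform: str) -> list:
    """Hypothetical helper: list settings that may return a 400 error."""
    issues = [f"remove {name}" for name in SAMPLING_FIELDS if name in request]
    # Assumption: manual extended thinking is set as thinking.budget_tokens.
    if "budget_tokens" in request.get("thinking", {}):
        issues.append("remove budget_tokens")
    # Assumption: a trailing assistant message is a prefill.
    messages = request.get("messages", [])
    if messages and messages[-1]["role"] == "assistant":
        issues.append("remove assistant prefill")
    for tool in request.get("tools", []):
        if tool.get("type") == "computer_20250124":
            new_type = COMPUTER_TOOL_REPLACEMENT.get(platform, "a supported version")
            issues.append(f"replace computer_20250124 with {new_type}")
    return issues


def response_text(content: list) -> str:
    """Hypothetical helper: join text blocks and skip all other block types."""
    return "".join(block["text"] for block in content if block["type"] == "text")


old_request = {
    "temperature": 0.2,
    "messages": [
        {"role": "user", "content": "Classify this ticket."},
        {"role": "assistant", "content": "Label:"},
    ],
}
print(find_migration_issues(old_request, "claude_api"))
# ['remove temperature', 'remove assistant prefill']
```

The check reports problems instead of rewriting the request, because dropping a prefill or swapping a tool version may need other changes. Filtering by block type avoids assuming that the first content block is text.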
