Beta · Jun 9, 2026

Call Claude from Apple's Foundation Models framework

A new Swift package, in beta, puts Claude behind the same API as Apple's on-device model.

Department: Engineering
Account type: API

You can now call Claude from Apple's Foundation Models framework through the same LanguageModelSession API you use for Apple's on-device model.
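
To show what a shared API means at the call site, here is a minimal sketch, assuming a deployment target where Foundation Models is available. The ask and summarizeOnDevice functions are hypothetical helpers, not part of either library. The sketch only builds the default on-device session. It assumes that a Claude-backed session, created however the package's documentation describes, can be passed to the same helper.

```swift
// Compile this code only where the framework exists.
#if canImport(FoundationModels)
import FoundationModels

/// Hypothetical helper: sends one prompt to a session and returns the text reply.
/// Assumption: this call works the same whichever model backs the session.
func ask(_ prompt: String, in session: LanguageModelSession) async throws -> String {
    let response = try await session.respond(to: prompt)
    return response.content
}

/// Hypothetical caller: uses the default session, backed by Apple's on-device model.
func summarizeOnDevice(_ note: String) async throws -> String {
    let session = LanguageModelSession()
    return try await ask("Summarize in one sentence: \(note)", in: session)
}
#endif
```

Because ask takes the session as a parameter, switching models should change only the line that creates the session.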

A new Swift package adds Claude as a server-side LanguageModel, so an app can keep quick, local tasks on the device and hand a request off to Claude when it needs multi-step reasoning, code generation, web search, or code execution.
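
One way an app might make that handoff is sketched here, assuming the app tags each request with the capabilities it needs. Capability, Request, and pickSession are hypothetical names and the routing rule is an assumption, not something the package is stated to provide. The function is generic so the sketch runs without either model; in an app, Session would be LanguageModelSession.

```swift
/// Hypothetical: the kinds of work that justify a server-side call.
enum Capability {
    case multiStepReasoning, codeGeneration, webSearch, codeExecution
}

/// Hypothetical: a prompt plus the capabilities the app says it needs.
struct Request {
    let prompt: String
    var needs: Set<Capability> = []
}

/// Hypothetical router. Assumption: a request with no special needs stays
/// on the device, and any other request goes to the Claude-backed session.
func pickSession<Session>(
    for request: Request,
    onDevice: Session,
    claude: Session
) -> Session {
    request.needs.isEmpty ? onDevice : claude
}

// Strings stand in for real sessions in this example.
let quick = Request(prompt: "Suggest a title for this note")
let heavy = Request(prompt: "Find recent sources and compare them",
                    needs: [.webSearch, .multiStepReasoning])

print(pickSession(for: quick, onDevice: "on-device", claude: "claude")) // prints "on-device"
print(pickSession(for: heavy, onDevice: "on-device", claude: "claude")) // prints "claude"
```

Keeping the decision in one small function leaves the code that sends the prompt identical for both paths.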

The package is in beta and works on iOS 27, iPadOS 27, macOS 27, visionOS 27, and watchOS 27.
