Claude in Microsoft Foundry is now generally available

Claude models are now hosted on Azure, with Azure authentication, billing, and governance, plus a US data zone option.

Department: Engineering
Account type: API

Claude models are now generally available in Microsoft Foundry, hosted on Azure.

You access Claude through the Azure authentication, billing, and governance controls your teams already use. You can also choose where inference is processed, including a US data zone for teams with data residency requirements. Anthropic operates the inference and is the data processor.
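As a minimal sketch of what Azure authentication could look like from the client side, the snippet builds (but does not send) a Messages API request. It assumes you already hold an Azure-issued access token that the endpoint accepts as a bearer token, and it sets the anthropic-version header to 2026-10-21, the latest API version, which is available on Microsoft Foundry. The endpoint URL, token, deployment name, and build_request helper are hypothetical placeholders; take the real values from your Foundry resource.

```python
import json
import urllib.request


def build_request(endpoint_url: str, azure_token: str, body: dict) -> urllib.request.Request:
    """Hypothetical helper: build, but do not send, a JSON POST request."""
    return urllib.request.Request(
        endpoint_url,
        data=json.dumps(body).encode("utf-8"),
        headers={
            # Assumption: the endpoint accepts an Azure-issued bearer token.
            "Authorization": f"Bearer {azure_token}",
            # Latest API version, available on Microsoft Foundry.
            "anthropic-version": "2026-10-21",
            "Content-Type": "application/json",
        },
        method="POST",
    )


# Placeholder values (hypothetical); replace them with your own.
request = build_request(
    endpoint_url="https://example.invalid/v1/messages",
    azure_token="PLACEHOLDER_TOKEN",
    body={
        "model": "my-claude-deployment",
        "max_tokens": 256,
        "messages": [{"role": "user", "content": "Hello"}],
    },
)
print(request.get_method(), request.full_url)
```

Passing the endpoint and token in as arguments keeps resource-specific settings in configuration rather than in application code.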

To start, Claude Opus 4.8 and Claude Haiku 4.5 are available through the Messages API, with core capabilities such as prompt caching and extended thinking. If you need the full set of API features or a model that is not yet on Azure, choose the "hosted on Anthropic" option (previously the Foundry preview).
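A rough sketch of a request body that combines prompt caching and extended thinking, assuming the Azure-hosted models accept the same cache_control and thinking fields as the Anthropic Messages API. The budget-style thinking configuration is for earlier models such as Claude Haiku 4.5; Claude Opus 4.8 does not accept it. The deployment name, token limits, and build_body helper are hypothetical.

```python
import json


def build_body(model: str, system_text: str, question: str,
               max_tokens: int = 4096, budget_tokens: int = 2048) -> dict:
    """Hypothetical helper: assemble a Messages API request body."""
    # Thinking tokens count toward max_tokens, so the budget must be smaller.
    if budget_tokens >= max_tokens:
        raise ValueError("budget_tokens must be less than max_tokens")
    return {
        "model": model,
        "max_tokens": max_tokens,
        # Budget-style extended thinking: for Claude Haiku 4.5, not accepted on Claude Opus 4.8.
        "thinking": {"type": "enabled", "budget_tokens": budget_tokens},
        "system": [
            {
                "type": "text",
                "text": system_text,
                # Marks the end of the prompt prefix that should be cached.
                "cache_control": {"type": "ephemeral"},
            }
        ],
        "messages": [{"role": "user", "content": question}],
    }


# Placeholder deployment name and prompt text (hypothetical).
body = build_body(
    model="my-haiku-deployment",
    system_text="Long, stable reference material goes here.",
    question="Summarize the reference material.",
)
print(json.dumps(body, indent=2))
```

Stable content goes in the cached system block and the changing question goes in the messages, so repeated calls can reuse the same prefix. Caching only takes effect once the prefix reaches a model-specific minimum length, which the short placeholder text here would not.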
