Claude Managed Agents for Amazon Bedrock is now available in beta
Amazon Bedrock customers in supported regions can now run Claude Managed Agents, in beta, without hosting the agent harness themselves. Some Claude Managed Agents features aren't available on Amazon Bedrock yet, and the beta isn't eligible for zero data retention.

Earlier updates
Claude is now available on Apple Watch
Talk with Claude from your wrist. Claude for Apple Watch is available on all plans.

Claude auto-connect is now generally available
Once an admin turns on auto-connect, members with a matching account are connected to supported apps automatically on first use, with no sign-in screen.

Owners can now limit linked GitHub accounts in Claude Code on the web
In Claude Code on the web, Team and Enterprise Owners can now choose which GitHub organizations and personal accounts can be linked to their Claude organization.

Plugins page starts rolling out to Team plans
The Plugins page gives you one place to find, add, and manage your Claude add-ons. It is now rolling out to Team plans, with Enterprise plans to follow.

Claude Sonnet 4.5 is now retired
Requests to Claude Sonnet 4.5 on the Claude API now return an error. Move any app that still calls it to Claude Sonnet 5.5.
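
One way to make the move is to swap the model in a single place before each request is sent. This is a minimal sketch, assuming your app builds each request as a dict with a "model" key. The helper name migrate_request is hypothetical.

```python
RETIRED_ID = "claude-sonnet-4-5"
REPLACEMENT_ID = "claude-sonnet-5-5"


def migrate_request(request: dict) -> dict:
    """Hypothetical helper: return a copy of the request, with the
    retired model replaced if the request names it."""
    model = request.get("model", "")
    # Match the bare ID and any variant with a hyphenated suffix.
    if model == RETIRED_ID or model.startswith(RETIRED_ID + "-"):
        return {**request, "model": REPLACEMENT_ID}
    # Requests for other models are copied unchanged.
    return dict(request)


old_request = {"model": RETIRED_ID, "max_tokens": 256}
new_request = migrate_request(old_request)
print(new_request["model"])  # prints "claude-sonnet-5-5"
```

Changing the model ID only redirects the request. Responses from a different model can differ, so rerun your tests after switching.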

Projects is now in beta on Team and Enterprise plans
The new version of Projects, where Claude runs related work as parallel threads, is now in beta on Team and Enterprise plans.

Claude Mythos 5.2 is now available in AWS GovCloud (US)
U.S. public sector security teams can now apply to work with Claude Mythos 5.2 for cyber defense through Amazon Bedrock in AWS GovCloud (US).

Ask Claude from inside an artifact, now in beta
You can now ask Claude for changes without leaving an artifact. The beta is rolling out to some Pro, Max, and Ultra accounts.