Claude Marketplace is now available

Claude Marketplace brings connectors and plugins, Claude-powered agents and products, and service partners into one place.

Product: Claude
Feature: Plugins
[Image: Claude Marketplace search bar above three groups of partner names in white pills, on a sage green background]

Claude Marketplace is now available, putting connectors and plugins, Claude-powered agents and products, and service partners in one place.

Choose from more than 2,000 connectors and plugins, and apply a portion of your committed Anthropic spend toward agents and products from companies such as CrowdStrike, Cursor, Harvey, and Snowflake.

If you build on Claude, you can list a connector or plugin based on the Model Context Protocol (MCP) and Agent Skills, apply to list a Claude-powered product, or join the Claude Partner Network to appear as a service partner.