Beta · Nov 12, 2026

Claude Meetings is now available in beta

When you add Claude to a Google Meet call, it writes notes, answers questions, and builds docs live with your team.

Product: Claude
Account type: Team, Enterprise
[Image: Meeting notes doc with Claude's action items beside Claude's Google Meet call tile]

Claude Meetings is now in beta, rolling out on Team and Enterprise plans. Claude joins Google Meet calls as a visible participant and writes the notes and action items, so no one on the call has to.

On Team plans, two settings are on by default: Claude Meetings itself and joining calls with outside guests. An Owner can turn either off. On Enterprise plans, an Owner must turn each one on. On calls with outside guests, Claude takes notes but doesn't reply in the call chat.

While it's in beta, Claude Meetings isn't available to some organizations, including those with zero data retention (ZDR), a HIPAA-ready configuration, or customer-managed encryption keys (CMEK).
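
The plan defaults, guest rule, and beta exclusions above can be combined into one decision. This is a minimal sketch, not Claude's actual settings or API: `Org`, `is_on`, `call_behavior`, and every field and label are hypothetical names. It assumes Claude can reply in the chat on calls without outside guests, and it covers only the three exclusions named above, which may not be the full list.

```python
from dataclasses import dataclass
from typing import Optional

# Hypothetical labels for the three named exclusions (the list is not exhaustive).
BETA_EXCLUSIONS = frozenset({"ZDR", "HIPAA", "CMEK"})


@dataclass
class Org:
    """Hypothetical model of an organization's settings."""
    plan: str                        # "team" or "enterprise"
    configs: frozenset = frozenset() # e.g. frozenset({"ZDR"})
    meetings: Optional[bool] = None  # Owner's choice; None means untouched
    guests: Optional[bool] = None    # Owner's choice; None means untouched


def is_on(org: Org, owner_choice: Optional[bool]) -> bool:
    """An Owner's choice wins; otherwise Team defaults to on, Enterprise to off."""
    return org.plan == "team" if owner_choice is None else owner_choice


def call_behavior(org: Org, has_outside_guests: bool) -> list:
    """Return what Claude does on a call; an empty list means it doesn't join."""
    if org.configs & BETA_EXCLUSIONS:
        return []  # not available to this organization during the beta
    if not is_on(org, org.meetings):
        return []
    if has_outside_guests:
        # Notes only, and only if joining calls with outside guests is on.
        return ["notes"] if is_on(org, org.guests) else []
    # Assumption: chat replies are allowed when no outside guests are present.
    return ["notes", "chat"]


print(call_behavior(Org("team"), has_outside_guests=True))         # ['notes']
print(call_behavior(Org("enterprise"), has_outside_guests=False))  # []
```

In this sketch, an Enterprise Owner who turns on only Claude Meetings gets Claude on internal calls but not on calls with outside guests, since each setting is turned on separately.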

Before you add Claude or turn on auto-join, make sure everyone on your calls is okay with being transcribed.
