Claude Models on Google Cloud is now available

The Claude API, operated by Anthropic, with Google Cloud IAM for access and Google Cloud Marketplace for billing.

Department: Engineering
Account type: API

Claude Models on Google Cloud (Anthropic managed) is now available. It's the Claude API, run by Anthropic and reached through your Google Cloud project.

If your team already runs on Google Cloud, you use Claude through your existing access and billing setup: Google Cloud IAM controls access, and Google Cloud Marketplace handles billing. Fast mode is available for Claude Opus 5.5 through this offering.
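
IAM controls access, and in IAM you grant a team a role by adding a role binding to your project's allow policy. Here is a minimal sketch of that edit on the policy's JSON form. The role name, group address, and etag value are placeholders, and `grant_role` is this example's own helper; this update does not name the role or permissions Claude access requires.

```python
import copy

# Placeholder: substitute the role your setup actually requires.
CLAUDE_ROLE = "ROLE_NAME"


def grant_role(policy, role, member):
    """Hypothetical helper: return a copy of an IAM allow policy with member bound to role."""
    updated = copy.deepcopy(policy)  # leaves the input untouched and keeps its etag
    bindings = updated.setdefault("bindings", [])
    for binding in bindings:
        # Reuse only an unconditional binding, so the grant does not inherit a condition.
        if binding["role"] == role and "condition" not in binding:
            if member not in binding["members"]:
                binding["members"].append(member)
            return updated
    # No matching binding exists yet, so add one.
    bindings.append({"role": role, "members": [member]})
    return updated


# Hypothetical policy and group, for illustration only.
current = {"version": 1, "etag": "example-etag", "bindings": []}
proposed = grant_role(current, CLAUDE_ROLE, "group:engineering@example.com")
```

In practice you could read the policy with `gcloud projects get-iam-policy PROJECT_ID --format=json` and write it back with `gcloud projects set-iam-policy PROJECT_ID policy.json`. Keeping the etag lets IAM reject the write if someone else changed the policy in between.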

Subscribing to the Marketplace listing creates a new Anthropic organization for your project, separate from any organization your company already has. If you have a discount, talk to your account representative before you start.
