Claude Motion is now generally available

Claude Motion is now generally available on Team and Enterprise plans: animate your charts, text, shapes, and images, then change any word, number, or timing.

Product: Claude
Feature: Artifacts
Account type: Enterprise, Team

Claude Motion is now out of beta and generally available on Team and Enterprise plans. You can turn your own charts, text, shapes, and images into animations that Claude writes as code, so you can edit any word, number, or timing.

On January 6, Claude Motion turns on by default for eligible Enterprise organizations that haven't already chosen a setting.

See the Help Center to get started.

Earlier updates

Dec 17, 2026

Dictate with quick write

Quick write, now rolling out in beta, lets you dictate with Claude in other apps on macOS, Windows, and Linux (X11). What you say is typed at your cursor.

[Image: A dictation bar listening below an email draft, with typed words ending at a blue text cursor]

Dec 16, 2026