Beta · Aug 21, 2026

Claude Mythos 5 is now available in Claude Security

Claude Mythos 5 is now available in Claude Security, and it's coming soon to partners' cyber defense tools.

Department: Security
Account type: Enterprise

Security teams on Claude Enterprise plans can now use Claude Mythos 5 in Claude Security, in public beta. Mythos 5 is also coming soon to partners' cyber defense tools, so teams can use it in the tools they already work in.

We're also launching a $35M fund to help secure open-source software, and sharing plans to expand our Cyber Verification Program.
