Deprecated · Aug 5, 2026

Claude Opus 4.1 is now retired

Requests to Claude Opus 4.1 on the Claude API now return an error.

Department: Engineering
Account type: API

Claude Opus 4.1 is now retired, and requests to claude-opus-4-1-20250805 on the Claude API return an error. Any application still calling it needs a different model ID, and we recommend Claude Opus 5.
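
One way to make the switch is to replace the retired ID in a single place before each request is sent. The following is a minimal sketch, assuming your application builds its request parameters as a dictionary with a "model" key. The helper name with_supported_model is hypothetical, and REPLACEMENT_MODEL_ID is a placeholder for the ID of the model you migrate to.

```python
# The retired model ID; requests that use it now return an error.
RETIRED_MODEL_ID = "claude-opus-4-1-20250805"


def with_supported_model(params: dict, replacement_id: str) -> dict:
    """Hypothetical helper: return a copy of params without the retired model ID.

    Assumes the model is selected through a "model" key in params.
    """
    if params.get("model") != RETIRED_MODEL_ID:
        # Any other model is left as it is.
        return dict(params)
    # Swap only the model ID and keep every other parameter unchanged.
    return {**params, "model": replacement_id}


# Placeholder, not a real model ID: substitute the ID of the model you migrate to.
replacement = "REPLACEMENT_MODEL_ID"

request = {"model": RETIRED_MODEL_ID, "max_tokens": 1024}
updated = with_supported_model(request, replacement)
print(updated["model"])
```

Passing the replacement ID as an argument, for example from configuration, means a future model change does not require editing every call site.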

Researchers can request ongoing access through the External Researcher Access Program.
