Deprecated · Nov 23, 2026

Claude Opus 4.5 is now deprecated

Move apps that call Claude Opus 4.5 to a newer model before it retires: January 22, 2027 on the Claude API, Claude Platform on AWS, Claude Models on Google Cloud (Anthropic managed), and Microsoft Foundry. AWS lists May 23, 2027 for Amazon Bedrock.

Department: Engineering
Account type: API

Claude Opus 4.5 is now deprecated and retires on the Claude API, Claude Platform on AWS, Claude Models on Google Cloud (Anthropic managed), and Microsoft Foundry on January 22, 2027. AWS lists May 23, 2027 for Amazon Bedrock.

Claude Models on Google Cloud (Google managed) and Amazon Bedrock set their own schedules, so dates there can differ.
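
Because the date depends on the platform, it can help to track it per deployment. Here is a minimal sketch using only the dates in this update. The platform keys and the function name are hypothetical, and Claude Models on Google Cloud (Google managed) is left out because no date is given for it here.

```python
from datetime import date
from typing import Optional

# Dates come from this update. The keys are hypothetical labels,
# not official platform identifiers.
OPUS_4_5_RETIREMENT = {
    "claude_api": date(2027, 1, 22),
    "claude_platform_on_aws": date(2027, 1, 22),
    "google_cloud_anthropic_managed": date(2027, 1, 22),
    "microsoft_foundry": date(2027, 1, 22),
    "amazon_bedrock": date(2027, 5, 23),  # Date listed by AWS.
}


def days_until_retirement(platform: str, today: date) -> Optional[int]:
    """Hypothetical helper: days left, or None if no date is recorded."""
    retirement = OPUS_4_5_RETIREMENT.get(platform)
    if retirement is None:
        return None
    # Zero on the retirement date, negative after it.
    return (retirement - today).days


print(days_until_retirement("claude_api", date(2026, 11, 23)))  # 60
```

Returning None for an unlisted platform avoids guessing a date for a provider that sets its own schedule.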

Once Opus 4.5 retires on a platform, requests to it on that platform fail. Replace Claude Opus 4.5 with a newer model anywhere you've set it, and ask your administrator to do the same anywhere they've set it.
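
One way to find where the model is set is a plain text search of your code and config files. This sketch assumes your references contain the text claude-opus-4-5, which may not hold for every platform's model ID. The function name is hypothetical.

```python
from pathlib import Path
from typing import List, Tuple

# Assumption: references to the model contain this text.
SEARCH_TEXT = "claude-opus-4-5"


def find_model_references(
    root: str, needle: str = SEARCH_TEXT
) -> List[Tuple[Path, int]]:
    """Hypothetical helper: list (file, line number) pairs containing needle."""
    matches = []
    for path in sorted(Path(root).rglob("*")):
        if not path.is_file():
            continue
        # Drop undecodable bytes so binary files don't stop the scan.
        text = path.read_text(encoding="utf-8", errors="ignore")
        for number, line in enumerate(text.splitlines(), start=1):
            if needle in line:
                matches.append((path, number))
    return matches
```

Calling find_model_references(".") scans the current directory. It only sees files on disk, so check values set elsewhere, such as environment variables or admin settings, separately.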

On the Claude API, change the model in your requests from claude-opus-4-5-20251101 to claude-opus-5-5. Other platforms use their own model IDs. The migration guide lists the other changes to test before retirement.
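
As a minimal sketch of that change, assume your app builds each Claude API request body as a dictionary with a model field. The two model IDs come from this update; the helper name and the sample request values are illustrative.

```python
OLD_MODEL = "claude-opus-4-5-20251101"
NEW_MODEL = "claude-opus-5-5"


def migrate_request(body: dict) -> dict:
    """Hypothetical helper: return a copy of body with the model ID updated."""
    updated = dict(body)  # Shallow copy, so the caller's dict is unchanged.
    if updated.get("model") == OLD_MODEL:
        updated["model"] = NEW_MODEL
    return updated


# Illustrative request body (assumed shape and values); nothing is sent.
request = {
    "model": OLD_MODEL,
    "max_tokens": 1024,
    "messages": [{"role": "user", "content": "Hello"}],
}
print(migrate_request(request)["model"])  # claude-opus-5-5
```

The exact match leaves requests for other models untouched. The sketch changes only the model ID and doesn't cover the other changes in the migration guide.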
