Claude Opus 4.8

Claude Opus 4.8 improves on Opus 4.7 in coding, agentic work, reasoning, and knowledge work, at the same price.

Claude Opus 4.8 (model ID claude-opus-4-8) is a step up from Opus 4.7 in coding, reasoning, agentic skills, and practical knowledge work. Pricing is unchanged from Opus 4.7 at $5 per million input tokens and $25 per million output tokens.
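
As a rough guide to what those rates mean per request, here is a minimal sketch of the arithmetic. The estimate_cost helper and the token counts are hypothetical, and the sketch assumes every token is billed at the base rate, with no caching or other price adjustments.

```python
# Base rates for Claude Opus 4.8, in US dollars per million tokens.
INPUT_USD_PER_MTOK = 5
OUTPUT_USD_PER_MTOK = 25


def estimate_cost(input_tokens: int, output_tokens: int) -> float:
    """Hypothetical helper: estimate the cost of one request in dollars.

    Assumption: all tokens are billed at the base rates above.
    """
    input_cost = input_tokens * INPUT_USD_PER_MTOK / 1_000_000
    output_cost = output_tokens * OUTPUT_USD_PER_MTOK / 1_000_000
    return input_cost + output_cost


# Illustrative request: a 200,000-token prompt and an 8,000-token reply.
print(f"${estimate_cost(200_000, 8_000):.2f}")  # prints $1.20
```

An output token costs five times as much as an input token, so a short reply to a long prompt can still be a noticeable share of the total: here it is $0.20 of the $1.20.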

For developers:

  • The context window is 1M tokens by default on the Claude API, Amazon Bedrock, and Google Cloud, and 200K tokens on Microsoft Foundry. Maximum output is 128K tokens.
  • The effort parameter defaults to high on every surface, including Claude Code and the Messages API.
  • The minimum cacheable prompt length drops to 1,024 tokens.
  • As on Opus 4.7, a request that sets temperature, top_p, or top_k to a non-default value returns a 400 error.
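
One way to apply these points when moving an existing Messages API request body to Opus 4.8 is sketched below. It makes no network call. The migrate_request helper and the sample request are hypothetical. Three details are assumptions to check against the API reference: that effort is sent as output_config.effort, that "medium" is an accepted effort value, and that 128K means 128,000 tokens.

```python
import copy
from typing import Optional

MODEL_ID = "claude-opus-4-8"
MAX_OUTPUT_TOKENS = 128_000  # Assumption: 128K read as 128,000.
SAMPLING_KEYS = ("temperature", "top_p", "top_k")


def migrate_request(body: dict, effort: Optional[str] = None) -> dict:
    """Hypothetical helper: return a copy of body adjusted for Opus 4.8."""
    migrated = copy.deepcopy(body)
    migrated["model"] = MODEL_ID

    # Non-default sampling values return a 400 error, so drop the keys.
    for key in SAMPLING_KEYS:
        migrated.pop(key, None)

    # Cap the requested output at the model's limit.
    if "max_tokens" in migrated:
        migrated["max_tokens"] = min(migrated["max_tokens"], MAX_OUTPUT_TOKENS)

    # Effort defaults to high, so only send it to override that default.
    # Assumption: the field is output_config.effort.
    if effort is not None:
        migrated.setdefault("output_config", {})["effort"] = effort

    return migrated


# Hypothetical request written for an earlier model.
old_request = {
    "model": "earlier-model-id",
    "max_tokens": 4096,
    "temperature": 0.2,
    "messages": [{"role": "user", "content": "Summarize this diff."}],
}

# Assumption: "medium" is an accepted effort value.
new_request = migrate_request(old_request, effort="medium")
print(sorted(new_request))
# prints ['max_tokens', 'messages', 'model', 'output_config']
```

Dropping the sampling keys outright avoids hard-coding their default values in client code.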

In claude.ai and Cowork, a new control next to the model selector lets you choose how much effort Claude puts into a response. It is available on all plans.
