Claude Opus 5

Claude Opus 5 comes close to Claude Fable 5 at half the price, costs the same as Opus 4.8, and is the new default on Max.

[Chart of reasoning pass rate: Opus 5 above Fable 5 and Opus 4.8 at the same cost per task]

Claude Opus 5 (claude-opus-5) is thoughtful and proactive, and it gets close to the frontier intelligence of Claude Fable 5 for half the price.

At $5 per million input tokens and $25 per million output tokens, it costs the same as Claude Opus 4.8. It is the new default model on Claude Max and the strongest model on Claude Pro.
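
To see what those rates mean for a single request, here is a minimal sketch of the arithmetic. It assumes the two listed prices apply flat to every token, with no discounts or surcharges, and that any thinking tokens are already counted in the output total. The function name estimate_cost_usd is hypothetical.

```python
# Listed prices, in US dollars per million tokens.
INPUT_USD_PER_MILLION = 5
OUTPUT_USD_PER_MILLION = 25


def estimate_cost_usd(input_tokens: int, output_tokens: int) -> float:
    """Hypothetical helper: rough cost of one request.

    Assumptions: flat pricing with no discounts or surcharges, and
    output_tokens already includes any thinking tokens.
    """
    weighted = (input_tokens * INPUT_USD_PER_MILLION
                + output_tokens * OUTPUT_USD_PER_MILLION)
    return weighted / 1_000_000


# 200,000 input tokens ($1.00) plus 10,000 output tokens ($0.25).
print(estimate_cost_usd(200_000, 10_000))  # prints 1.25
```

An output token costs five times as much as an input token, so long responses can drive the bill even when the prompt is larger.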

For developers:

  • A 1M token context window, which is both the default and the maximum, and 128K max output tokens.
  • Thinking is on by default and can be turned off only at effort high or below. At xhigh or max, thinking: {"type": "disabled"} fails with a 400 error, which breaks Opus 4.8 code that disables thinking at those levels.
  • Effort is the main control, and all five levels are available: low, medium, high, xhigh, and max.
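
One way to catch the 400 error before it happens is to check these rules on the client. The sketch below only builds a request body and sends nothing. The helper build_request is hypothetical. It assumes that 128K means 128,000 tokens, that the body uses model, max_tokens, and messages fields, and that effort goes under output_config, so check those names against the API reference.

```python
# The effort ladder, ordered from lowest to highest.
EFFORT_LEVELS = ("low", "medium", "high", "xhigh", "max")
MAX_OUTPUT_TOKENS = 128_000  # Assumption: 128K means 128,000.


def build_request(prompt: str, effort: str, max_tokens: int,
                  disable_thinking: bool = False) -> dict:
    """Hypothetical helper: validate settings and build a request body."""
    if effort not in EFFORT_LEVELS:
        raise ValueError(f"unknown effort level: {effort}")
    if not 0 < max_tokens <= MAX_OUTPUT_TOKENS:
        raise ValueError(f"max_tokens must be 1 to {MAX_OUTPUT_TOKENS}")
    # Thinking can be turned off only at effort high or below.
    above_high = EFFORT_LEVELS.index(effort) > EFFORT_LEVELS.index("high")
    if disable_thinking and above_high:
        raise ValueError(f"cannot disable thinking at effort {effort}")

    # Assumption: these field names and the placement of effort.
    request = {
        "model": "claude-opus-5",
        "max_tokens": max_tokens,
        "messages": [{"role": "user", "content": prompt}],
        "output_config": {"effort": effort},
    }
    # Thinking is on by default, so the field is set only to turn it off.
    if disable_thinking:
        request["thinking"] = {"type": "disabled"}
    return request


quick = build_request("Summarize this file.", "low", 1024, disable_thinking=True)
deep = build_request("Review this design.", "max", 32_000)
```

Raising an error, rather than silently lowering effort or turning thinking back on, leaves the caller to decide which setting matters more.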

You can use Opus 5 on the Claude API, Claude Platform on AWS, Claude in Amazon Bedrock, Claude on Google Cloud, and Claude in Microsoft Foundry.
