Claude Opus 5.5

Claude Opus 5.5 performs at the level of Claude Fable 5.1 on most work and costs about 40% less to run than Opus 5.

Claude Opus 5.5, the first model in the Claude 5.5 family, performs at the level of Claude Fable 5.1 on most work and costs about 40% less to run than Opus 5 on typical workloads.

Input costs $4 and output costs $20 per million tokens, 20% less than Opus 5. Cache reads drop 60% to $0.20 per million tokens, and Opus 5.5 generates output more than 30% faster.
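On price alone, the saving falls between 20% and 60% depending on how much of a workload is cache reads. A minimal sketch of that arithmetic follows. The Opus 5 prices are back-calculated from the stated percentages, cache writes are ignored, and the helper names and token counts are hypothetical. The mix was picked to land on 40%; it is not the workload behind the announced figure.

```python
# Opus 5.5 prices in USD per million tokens, as listed in this update.
OPUS_5_5 = {"input": 4.00, "output": 20.00, "cache_read": 0.20}

# Assumption: Opus 5 prices derived by undoing the 20% and 60% reductions.
OPUS_5 = {
    "input": OPUS_5_5["input"] / 0.8,
    "output": OPUS_5_5["output"] / 0.8,
    "cache_read": OPUS_5_5["cache_read"] / 0.4,
}


def cost_usd(tokens: dict[str, int], prices: dict[str, float]) -> float:
    """Hypothetical helper: sum token counts times per-million prices."""
    return sum(count * prices[kind] for kind, count in tokens.items()) / 1_000_000


def saving(tokens: dict[str, int]) -> float:
    """Hypothetical helper: fraction saved versus Opus 5 at identical token counts."""
    return 1 - cost_usd(tokens, OPUS_5_5) / cost_usd(tokens, OPUS_5)


# Hypothetical cache-heavy workload, chosen only for illustration.
workload = {"input": 500_000, "cache_read": 10_000_000, "output": 100_000}
print(f"${cost_usd(workload, OPUS_5):.2f} -> ${cost_usd(workload, OPUS_5_5):.2f}")
# $10.00 -> $6.00
print(f"{saving(workload):.0%} saved")  # 40% saved
```

With no cache reads, the same function returns 20%, so substituting your own token counts gives a better estimate than the headline number.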

Opus 5.5 has a 1M-token context window by default, up to 128K output tokens, and always-on adaptive thinking. It is available on the Claude API, Amazon Bedrock, Claude Platform on AWS, Google Cloud, and Microsoft Foundry.
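The two limits can interact on very long prompts. This sketch assumes that 1M and 128K mean 1,000,000 and 128,000, and that prompt and output tokens share the context window; the output_budget helper is hypothetical.

```python
# Assumption: decimal readings of "1M" and "128K".
CONTEXT_WINDOW = 1_000_000
MAX_OUTPUT = 128_000


def output_budget(prompt_tokens: int) -> int:
    """Hypothetical helper: largest output size that fits both limits."""
    # Assumption: prompt and output draw from the same context window.
    remaining = CONTEXT_WINDOW - prompt_tokens
    if remaining <= 0:
        raise ValueError("prompt leaves no room for output")
    return min(MAX_OUTPUT, remaining)


print(output_budget(200_000))  # 128000 (the output cap is the limit)
print(output_budget(950_000))  # 50000 (the context window is the limit)
```

Under these assumptions, the full output allowance is available for prompts of up to 872,000 tokens.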

Five-hour usage limits are now higher on Pro, Max, Team, and seat-based Enterprise plans. Fast mode (research preview) runs up to 2.5x faster in Claude Code and on the Claude Platform, at $8 per million input tokens and $40 per million output tokens.
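Fast mode doubles the standard per-token prices in exchange for up to 2.5x the speed. A rough sketch of that trade, assuming the full 2.5x applies to the whole request (a best case) and leaving out caching; the helper, token counts, and 300-second baseline are hypothetical.

```python
# USD per million tokens (input, output), as listed in this update.
STANDARD = (4.00, 20.00)
FAST = (8.00, 40.00)
MAX_SPEEDUP = 2.5  # "up to", so this is an upper bound


def fast_mode_tradeoff(
    input_tokens: int, output_tokens: int, standard_seconds: float
) -> tuple[float, float]:
    """Hypothetical helper: return (extra USD, best-case seconds saved)."""
    extra_usd = (
        input_tokens * (FAST[0] - STANDARD[0])
        + output_tokens * (FAST[1] - STANDARD[1])
    ) / 1_000_000
    # Assumption: the speedup applies to total request time.
    seconds_saved = standard_seconds - standard_seconds / MAX_SPEEDUP
    return extra_usd, seconds_saved


# Hypothetical request that takes 300 seconds at standard speed.
extra, saved = fast_mode_tradeoff(200_000, 20_000, 300)
print(f"+${extra:.2f} for up to {saved:.0f}s saved")  # +$1.20 for up to 180s saved
```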

  • Thinking can't be turned off: omit the thinking field and control thinking depth with the effort setting
  • The tool_choice types any and tool return a 400 error; use auto with strict tool use instead
  • On the Claude API and Google Cloud, computer use requires the computer_toolset_20260801 toolset
  • In Claude Code, Pro and Team Standard plans now default to Opus
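The thinking and tool_choice changes above can be sketched as a transform on an existing request body. The migrate_request helper, the example tool, and the model placeholder are hypothetical. Placing effort under output_config, the value "medium", and a per-tool strict flag are assumptions about the request shape, so check them against the API reference. The sketch makes no network call.

```python
import copy


def migrate_request(request: dict, effort: str = "medium") -> dict:
    """Hypothetical helper: return a copy of a request adapted for Opus 5.5."""
    out = copy.deepcopy(request)

    # Thinking is always on, so drop the field and set depth with effort.
    out.pop("thinking", None)
    # Assumption: effort lives under output_config; keep any existing value.
    out.setdefault("output_config", {}).setdefault("effort", effort)

    # The types "any" and "tool" return a 400 error; switch to "auto".
    if out.get("tool_choice", {}).get("type") in ("any", "tool"):
        out["tool_choice"] = {"type": "auto"}
        for tool in out.get("tools", []):
            if "input_schema" in tool:
                # Assumption: strict tool use is enabled per tool definition.
                tool["strict"] = True
    return out


old_request = {
    "model": "YOUR_MODEL_ID",  # placeholder, not a real model ID
    "max_tokens": 4096,
    "thinking": {"type": "disabled"},
    "tool_choice": {"type": "tool", "name": "get_weather"},
    "tools": [
        {
            "name": "get_weather",  # hypothetical tool
            "description": "Look up the current weather for a city.",
            "input_schema": {
                "type": "object",
                "properties": {"city": {"type": "string"}},
                "required": ["city"],
                "additionalProperties": False,
            },
        }
    ],
    "messages": [{"role": "user", "content": "What is the weather in Oslo?"}],
}

new_request = migrate_request(old_request)
print(new_request["tool_choice"])  # {'type': 'auto'}
print("thinking" in new_request)  # False
```

Because auto lets the model decide whether to call a tool, code that relied on a forced call should also handle a response that contains none.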
