Claude Opus 5.6 and Claude Sonnet 5.6

Claude Opus 5.6 and Claude Sonnet 5.6, smarter models for everyday coding and professional work, are now available.

[Image: Claude Opus 5.6 over a green beetle shell, beside Claude Sonnet 5.6 over white leaf veins on blue]

Claude Opus 5.6 and Claude Sonnet 5.6 are now available, and they improve on Opus 5.5 and Sonnet 5.5 in coding and professional work.

Opus 5.6 can work for hours with little steering on complex jobs, like auditing a large codebase or tracing an outage to its root cause. It's also better at understanding charts, diagrams, and 3D designs. Sonnet 5.6 is built for everyday coding and professional work, including high-volume tasks like fixing bugs, drafting reports, and filling in forms.

You can use both models in the Claude apps and Claude Code on paid plans, and Sonnet 5.6 is also available in the Claude apps on the Free plan. On Enterprise, both are off by default, and an owner can turn them on in Organization settings > Models. On January 5, Enterprise access and defaults will update based on your current settings unless an owner opts out first. Both models are also available on AWS, Google Cloud, and Microsoft Foundry.

On the Claude Platform, use the model IDs claude-opus-5-6 and claude-sonnet-5-6, which have the same input and output token prices as the 5.5 models. On both models, structured outputs no longer guarantee a schema match, and thinking summaries no longer stream. Thinking is now always on in Sonnet 5.6.
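
Since a schema match is no longer guaranteed, you may want to check structured responses in your own code before using them. Here is a minimal sketch of one way to do that: validate each reply and retry on a mismatch. Only the model ID comes from this announcement; call_model, TICKET_SCHEMA, the retry prompt, and the limit of three attempts are hypothetical, and the stub stands in for whatever client you use.

```python
import json
from typing import Callable

# Hypothetical schema for illustration: required field name -> expected type.
TICKET_SCHEMA = {"title": str, "severity": int}


def schema_errors(raw: str, schema: dict) -> list:
    """Return a list of problems; an empty list means the reply matches."""
    try:
        data = json.loads(raw)
    except json.JSONDecodeError as exc:
        return [f"invalid JSON: {exc.msg}"]
    if not isinstance(data, dict):
        return ["top-level value is not an object"]
    errors = []
    for field, expected in schema.items():
        if field not in data:
            errors.append(f"missing field: {field}")
        # Exact type check, so True is not accepted where an int is expected.
        elif type(data[field]) is not expected:
            errors.append(f"wrong type for field: {field}")
    return errors


def request_validated(
    call_model: Callable[[str, str], str],  # hypothetical: (model, prompt) -> text
    model: str,
    prompt: str,
    schema: dict,
    max_attempts: int = 3,  # assumed limit, not a platform setting
) -> dict:
    """Call the model until its reply matches the schema, or raise ValueError."""
    current_prompt = prompt
    errors = []
    for _ in range(max_attempts):
        raw = call_model(model, current_prompt)
        errors = schema_errors(raw, schema)
        if not errors:
            return json.loads(raw)
        # Append the validation errors to the original prompt for the next try.
        current_prompt = f"{prompt}\n\nFix these problems: {'; '.join(errors)}"
    raise ValueError(f"no valid reply after {max_attempts} attempts: {errors}")


# Hypothetical stub replies: the first has a wrong type, the second is valid.
replies = iter([
    '{"title": "Login fails", "severity": "high"}',
    '{"title": "Login fails", "severity": 2}',
])
ticket = request_validated(
    lambda model, prompt: next(replies),
    "claude-sonnet-5-6",
    "Summarize this bug report as JSON.",
    TICKET_SCHEMA,
)
print(ticket)  # {'title': 'Login fails', 'severity': 2}
```

This check covers only required top-level fields and their types. For nested or constrained schemas, a full JSON Schema validator is likely a better fit.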

Opus 5.6 is available with Zero Data Retention (ZDR) for eligible enterprise customers on the Claude Platform or through cloud platforms that have a relationship with Anthropic or our partners.

Earlier updates

Dec 21, 2026
Dec 19, 2026

Also shipped this week: December 14–18

Developers can now use the keyboard to select text and open links in Claude Code's fullscreen mode, and they can bring back older messages in VS Code. Admins can set up company sign-in for Claude Code through their LLM gateway.

Dec 18, 2026