Dec 21, 2026

Claude Opus 5.6 requires data retention by default

If you have zero data retention (ZDR), check whether you're eligible to keep it before switching to Opus 5.6.

Department: Engineering
Account type: API
[Image: Messages API call to claude-opus-5-6, with a comment that it requires data retention by default]

Claude Opus 5.6 requires data retention by default, whether you use it directly from Anthropic or through a cloud provider. On the Claude API, if you have ZDR and aren't eligible to use it with Opus 5.6, requests return an error until you turn retention on.
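If you want that failure to be easy to spot after switching, here's a minimal sketch of a Messages API call to claude-opus-5-6 that surfaces the error and adds a reminder about retention. This update doesn't give the error's status code or text, so the sketch adds the reminder to any HTTP error. The build_request and send helpers are hypothetical names.

```python
import json
import urllib.error
import urllib.request

# Messages API endpoint and version header.
API_URL = "https://api.anthropic.com/v1/messages"
API_VERSION = "2026-10-21"


def build_request(api_key, prompt):
    """Hypothetical helper: build a POST request for a single user message."""
    body = {
        # This model requires data retention by default.
        "model": "claude-opus-5-6",
        "max_tokens": 1024,
        "messages": [{"role": "user", "content": prompt}],
    }
    return urllib.request.Request(
        API_URL,
        data=json.dumps(body).encode("utf-8"),
        headers={
            "x-api-key": api_key,
            "anthropic-version": API_VERSION,
            "content-type": "application/json",
        },
        method="POST",
    )


def send(request, opener=urllib.request.urlopen):
    """Hypothetical helper: send the request and return the parsed JSON reply."""
    try:
        with opener(request) as response:
            return json.load(response)
    except urllib.error.HTTPError as err:
        # Other causes (such as a bad API key) also land here, so keep
        # the server's own message and only append a hint.
        detail = err.read().decode("utf-8", errors="replace")
        raise RuntimeError(
            f"Request rejected ({err.code}): {detail}. "
            "If you have ZDR, check your eligibility for this model."
        ) from err
```

Call it as send(build_request(your_api_key, "Hello")). The sketch reports the error instead of retrying, because an ineligible ZDR account keeps getting the error until retention is turned on.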

Earlier updates

Dec 19, 2026

Also shipped this week: December 14–18

Developers can now use the keyboard to select text and open links in Claude Code's fullscreen mode, and they can bring back older messages in VS Code. Admins can set up company sign-in for Claude Code through their LLM gateway.

Dec 18, 2026