Claude Platform on AWS is now generally available

Get the full set of Claude Platform features with AWS authentication, AWS billing, and spend that draws down your AWS commitments.

Department: Engineering
Account type: API

AWS customers can now use the full Claude Platform through AWS. You authenticate with AWS IAM, audit with CloudTrail, and pay on a single AWS invoice that counts toward your existing commitments.
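
Auditing with CloudTrail might look like the minimal sketch below, which counts calls per IAM principal in a decompressed CloudTrail log file. It relies on the standard CloudTrail record fields (Records, eventSource, eventName, userIdentity.arn). The event source value, the event names, the ARNs, and the helper function are hypothetical, so check your own trail for the real values.

```python
import json
from collections import Counter

# Hypothetical placeholder: use the eventSource value found in your own trail.
CLAUDE_EVENT_SOURCE = "claude-platform.example"


def calls_by_principal(log_text: str, event_source: str) -> Counter:
    """Hypothetical helper: count records per IAM ARN for one event source."""
    counts = Counter()
    for record in json.loads(log_text)["Records"]:
        if record.get("eventSource") != event_source:
            continue  # Skip activity from other services.
        # Some identity types carry no ARN, so fall back to a label.
        principal = record.get("userIdentity", {}).get("arn", "unknown")
        counts[principal] += 1
    return counts


# Made-up sample records, trimmed to a few fields.
sample_log = json.dumps({"Records": [
    {"eventSource": CLAUDE_EVENT_SOURCE, "eventName": "ExampleCall",
     "userIdentity": {"arn": "arn:aws:iam::111122223333:user/alice"}},
    {"eventSource": CLAUDE_EVENT_SOURCE, "eventName": "ExampleCall",
     "userIdentity": {"arn": "arn:aws:iam::111122223333:user/alice"}},
    {"eventSource": "s3.amazonaws.com", "eventName": "ListBuckets",
     "userIdentity": {"arn": "arn:aws:iam::111122223333:user/bob"}},
]})

usage = calls_by_principal(sample_log, CLAUDE_EVENT_SOURCE)
print(dict(usage))
```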

The offering covers the Messages, Files, and Message Batches APIs, as well as Claude Managed Agents, Agent Skills, tool use, and code execution. New features and betas arrive the same day they reach the Claude API.
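
To show how two of these APIs relate, the sketch below builds Messages request bodies and wraps them in a Message Batches request body. It assumes the bodies keep the same shape on AWS as on the Claude API. The model ID and both helper functions are hypothetical, and the endpoint and IAM authentication are left out.

```python
import json

MODEL_ID = "your-model-id"  # Hypothetical placeholder, not a real model ID.


def message_params(prompt: str, max_tokens: int = 256) -> dict:
    """Hypothetical helper: body for a single-turn Messages request."""
    return {
        "model": MODEL_ID,
        "max_tokens": max_tokens,
        "messages": [{"role": "user", "content": prompt}],
    }


def batch_body(prompts: list) -> dict:
    """Hypothetical helper: wrap many Messages requests into one batch body."""
    # Assumption: the body shape on AWS matches the Claude API.
    return {
        "requests": [
            # Each entry gets a unique custom_id for matching results later.
            {"custom_id": f"prompt-{i}", "params": message_params(prompt)}
            for i, prompt in enumerate(prompts)
        ]
    }


body = batch_body(["Summarize this invoice.", "Classify this ticket."])
print(json.dumps(body, indent=2))
```

Batch results may come back in a different order than the requests, so match them on custom_id rather than on position.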

Claude on Amazon Bedrock remains available. The difference is who runs the service: Claude Platform on AWS runs on infrastructure that Anthropic manages, while on Bedrock, AWS is the data processor.
