Test whether a change made a plugin better or worse with claude plugin eval

The claude plugin eval command runs a plugin's eval suite against Claude Code and returns scored, reproducible results as JSON and an HTML report.

Feature: Plugins
Surface: CLI
Department: Engineering
[Image: Terminal running claude plugin eval. One case scores 1.00 with the plugin and 0.33 without it.]

claude plugin eval runs a plugin's eval suite against Claude Code and returns scored, reproducible results as JSON and an HTML report. You can now tell whether a change made a plugin better or worse before you ship it. Run claude plugin eval --help to see the available options.
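
One way to act on the results is to compare per-case scores from two runs and flag any case that dropped. Here is a minimal sketch that takes each run's scores as a mapping from case name to score; the case name example-case and both helper functions are the example's own. The two sample scores, 0.33 without the plugin and 1.00 with it, come from the terminal image.

```python
BASELINE = {"example-case": 0.33}
CANDIDATE = {"example-case": 1.00}


def score_deltas(
    baseline: dict[str, float], candidate: dict[str, float]
) -> dict[str, float]:
    """Return candidate minus baseline for cases present in both runs."""
    return {
        name: candidate[name] - baseline[name]
        for name in sorted(baseline.keys() & candidate.keys())
    }


def regressions(deltas: dict[str, float]) -> list[str]:
    """List the cases whose score went down."""
    return [name for name, delta in deltas.items() if delta < 0]


deltas = score_deltas(BASELINE, CANDIDATE)
for name, delta in deltas.items():
    print(f"{name}: {delta:+.2f}")  # prints "example-case: +0.67"
print("regressions:", regressions(deltas))  # prints "regressions: []"
```

The same comparison applies to a run before a change and a run after it. Comparing case by case, rather than by an overall average, keeps a gain on one case from hiding a drop on another.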
