Beta | Dec 15, 2026

Claude profiles now available on Max plans

Claude profiles and usernames (in beta) now come with Max plans as well as Ultra plans, so Max subscribers can set up their own profiles.

Product: Claude
Feature: Artifacts
Account type: Individual
[Image: Claude profile page for Your Name, @username, with a faded photo and a trip planner, on a peach background]

Max plans now include Claude profiles and usernames, so you can pick a unique @name and share your artifacts on your own profile, at a link like claude.ai/u/your-username. To start, select your name or initials at the bottom left of claude.ai, then select Create Claude profile.

Claude profiles and usernames are in beta on Max and Ultra plans.
