Beta · Nov 30, 2026

Projects is now in beta on Team and Enterprise

The new Projects, where Claude runs related work as parallel threads, is now in beta on Team and Enterprise plans.

Feature: Projects
Department: IT and admins
[Image: Claude replies to one launch request by starting three threads in a project]

Claude projects are in beta on Team and Enterprise plans. Send Claude related work in one conversation, and Claude splits it into threads, runs them in parallel, and tells you what needs your input. Set the project's instructions once, and every thread starts with them.

An Owner can turn on Projects in Organization settings > Projects.

Projects works on web, desktop, and mobile for eligible organizations, and your existing projects stay in place. The admin Help Center article covers eligibility and setup.
