Work with your Gmail attachments in Claude

With the Gmail connector, Claude can now download a file attached to an email, such as a PDF or Office file, and work with it.

Product: Claude
Feature: Plugins
[Image: Claude chat showing a Gmail attachment download tool row, then a summary of a lease PDF]

Through the Gmail connector, Claude can now download a file attached to one of your emails, such as a PDF or Office file, and then read it or work with it. This is available on Pro, Max, Ultra, Team, and Enterprise plans.

To start, connect Gmail on the Connectors page in Claude and ask about an attachment. In chat, code execution and file creation need to be turned on. On Team and Enterprise plans, an Owner or Primary Owner must enable the connector first.

Opening attachments isn't available in every organization. It's also unavailable when an organization blocks reading email or sets it to require approval.
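
Because these requirements combine, it can help to read them as a checklist. The following is a minimal sketch for chat, based only on the conditions described in this update. The names `Setup` and `missing_requirements`, the field names, and the policy values are hypothetical; they are not a Claude API and may not reflect how Claude performs these checks.

```python
from dataclasses import dataclass

# Plans named in the update.
SUPPORTED_PLANS = {"Pro", "Max", "Ultra", "Team", "Enterprise"}
# Plans where an Owner or Primary Owner enables the connector first.
OWNER_MANAGED_PLANS = {"Team", "Enterprise"}


@dataclass
class Setup:
    """Hypothetical description of one user's chat setup (not a Claude API)."""
    plan: str
    gmail_connected: bool
    code_execution_and_file_creation_on: bool
    owner_enabled_connector: bool = False
    available_in_org: bool = True
    # Assumed values: "allowed", "needs_approval", or "blocked".
    email_read_policy: str = "allowed"


def missing_requirements(setup: Setup) -> list[str]:
    """Return the unmet conditions; an empty list means none were found."""
    missing = []
    if setup.plan not in SUPPORTED_PLANS:
        missing.append("supported plan")
    # The owner step only applies to Team and Enterprise plans.
    if setup.plan in OWNER_MANAGED_PLANS and not setup.owner_enabled_connector:
        missing.append("connector enabled by an owner")
    if not setup.gmail_connected:
        missing.append("Gmail connected")
    if not setup.code_execution_and_file_creation_on:
        missing.append("code execution and file creation on")
    if not setup.available_in_org:
        missing.append("available in the organization")
    # Requiring approval rules the feature out just as blocking does.
    if setup.email_read_policy != "allowed":
        missing.append("email reading allowed without approval")
    return missing


team_user = Setup("Team", gmail_connected=True,
                  code_execution_and_file_creation_on=True)
print(missing_requirements(team_user))  # ['connector enabled by an owner']
```

Returning the list of unmet conditions, rather than a single yes or no, shows which setting to check next.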
