Claude now saves files to SharePoint and OneDrive faster

When Claude saves to SharePoint or OneDrive, the Claude app can now supply the file's contents instead of Claude typing them out, so saves finish sooner.

Product: Claude
Feature: Plugins
Account type: Team, Enterprise

When Claude saves a file to SharePoint or OneDrive, the Claude app can now supply the file's contents directly. Because Claude no longer has to write out the full contents itself, saves finish sooner. Saves still go through the connector's write tools.

Faster file saving is generally available for eligible organizations on Team and Enterprise plans.
