Beta · Jun 30, 2026

Claude Science is now available in beta

A new app brings together the tools researchers use most, produces auditable artifacts, and runs jobs on your compute.

Claude Science, a workbench for scientists, is in beta

Claude Science, a new app for research work, is now available in beta. It integrates the tools and packages researchers use most, produces auditable artifacts, and gives you flexible access to computing resources.

For large analyses, Claude drafts a plan, asks for permission before it accesses new resources, and submits the job to the compute your lab already uses: your own HPC cluster over SSH, or your Modal account.
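
As a rough illustration of that plan, ask, submit flow, here is a minimal sketch of an approval gate. It is not how Claude Science is built: Plan, run_plan, the ask and submit callbacks, and the resource names are all hypothetical.

```python
from dataclasses import dataclass
from typing import Callable, Optional


@dataclass(frozen=True)
class Plan:
    """Hypothetical: a drafted analysis and what it needs in order to run."""
    steps: tuple[str, ...]
    resources: frozenset[str]  # e.g. datasets the analysis reads
    target: str                # e.g. an HPC cluster or a Modal account


def run_plan(
    plan: Plan,
    approved: set[str],
    ask: Callable[[str], bool],
    submit: Callable[[Plan], str],
) -> Optional[str]:
    """Hypothetical gate: ask about each new resource, then submit the job."""
    needed = plan.resources | {plan.target}
    # Only resources that were not approved earlier trigger a question.
    for resource in sorted(needed - approved):
        if not ask(resource):
            return None
    return submit(plan)


# Stand-in callbacks: approve everything and return a made-up job ID.
plan = Plan(("align", "count"), frozenset({"lab-data"}), "hpc-over-ssh")
approved = {"lab-data"}
job_id = run_plan(plan, approved, ask=lambda r: True, submit=lambda p: "job-1")
```

In this sketch only the compute target is new, so it is the one resource that prompts a question before the job goes out.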

The beta is available on macOS and Linux for Pro, Max, Team, and Enterprise plans. On Team and Enterprise plans, an admin has to enable it.
