Beta · Dec 2, 2026

Access to Claude Science is moving into Claude

Access to Claude Science (beta) is rolling out inside Claude, on the web and in the Claude desktop app. Access via the standalone Claude Science app will close.

Department: Data science

Access to Claude Science is moving into Claude on the web and in the desktop app, where you can use it once you add the Claude Science plugin. This change is rolling out to Pro, Max, and Ultra plans first, with Team and Enterprise plans to follow.

Prior work from the standalone Claude Science app stays on the computer or device where you used the app. Chats, projects, and artifacts from the standalone app don't move into Claude automatically; you choose what to copy over (your admin may need to turn this option on). The originals stay where they are.

Existing users of the standalone app can continue using it where it's installed until December 16, 2026 (January 8, 2027, on Enterprise plans). After that, you can use Claude Science in Claude once it's available to you there.

Update, December 15: Claude Science is now also available in Claude on eligible Team and Enterprise plans, once an Owner turns it on. See the blog post for more details.
