Beta | Oct 21, 2026

Claude Security keeps scanning as your code changes

It now follows your repositories, tracks findings until they are fixed, and connects to your tools through an API and MCP.

Department: Security
Account type: Enterprise
[Image: Claude Security Activity tab watching for changes, beside the Claude sidebar with Security selected]

Claude Security no longer waits for someone to start a scan. It follows your repositories as the code changes and tracks each finding until it is fixed. The context your team adds helps it decide which findings matter.
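
One way to picture tracking a finding until it is fixed is the small sketch here. It is an illustration, not how Claude Security is built: the `FindingTracker` class, the finding IDs, and the "open" and "fixed" states are all hypothetical. It also assumes that each finding keeps a stable ID and that every scan covers the whole repository.

```python
from dataclasses import dataclass, field


@dataclass
class FindingTracker:
    """Hypothetical model of tracking findings across repeated scans."""

    # Assumption: each finding has a stable ID that survives code changes.
    status: dict[str, str] = field(default_factory=dict)

    def record_scan(self, detected: set[str]) -> None:
        # Assumption: the scan covers the whole repository, so an open
        # finding that is no longer detected can be marked fixed.
        for finding_id, state in self.status.items():
            if state == "open" and finding_id not in detected:
                self.status[finding_id] = "fixed"
        # Anything detected now is open: new, still present, or regressed.
        for finding_id in detected:
            self.status[finding_id] = "open"

    def open_findings(self) -> list[str]:
        # Sort the IDs so the output order is stable.
        return sorted(f for f, s in self.status.items() if s == "open")


tracker = FindingTracker()
tracker.record_scan({"sql-injection", "hardcoded-secret"})  # first scan
tracker.record_scan({"hardcoded-secret"})  # scan after a fix lands
print(tracker.open_findings())  # ['hardcoded-secret']
```

Because state carries over between scans in this sketch, a finding that reappears after being fixed is simply reopened.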

Findings reach your tools through an API, and Claude Security is available as an MCP connector in claude.ai and Claude Code. With the new role-based access controls, admins choose who may create projects, who may view them, and who may triage findings.
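
The three permissions admins can assign (create projects, view them, triage findings) can be sketched as a minimal role-based check. The role names, the permissions each role holds, and the `is_allowed` helper are hypothetical, chosen for illustration rather than taken from the product.

```python
from enum import Flag, auto


class Permission(Flag):
    """The three actions admins control; member names are hypothetical."""

    CREATE_PROJECT = auto()
    VIEW_PROJECT = auto()
    TRIAGE_FINDING = auto()


# Assumption: example roles and grants, not the product's built-in roles.
ROLES: dict[str, Permission] = {
    "viewer": Permission.VIEW_PROJECT,
    "triager": Permission.VIEW_PROJECT | Permission.TRIAGE_FINDING,
    "owner": (
        Permission.CREATE_PROJECT
        | Permission.VIEW_PROJECT
        | Permission.TRIAGE_FINDING
    ),
}


def is_allowed(role: str, needed: Permission) -> bool:
    """Return True if the role holds every requested permission."""
    # Unknown roles get an empty permission set, so access is denied.
    granted = ROLES.get(role, Permission(0))
    return needed in granted


print(is_allowed("triager", Permission.TRIAGE_FINDING))  # True
print(is_allowed("viewer", Permission.CREATE_PROJECT))  # False
```

Keeping the three permissions separate means a role can triage findings without also being able to create projects.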

This version is in public beta for Claude Enterprise customers, and admins can enable it in the admin console. Organizations receive up to $25,000 in free usage credits each month for two months, applicable to usage through December 31, 2026. See the full terms.
