Beta · Jul 22, 2026

Vulnerability scanning in Claude Code

Claude Security now runs in Claude Code as a beta plugin that finds and verifies vulnerabilities, then drafts patches for you to apply.

[Image: Claude Code terminal, where /claude-security finds a verified SQL injection and writes a patch]

Claude Security now runs in Claude Code as a plugin, in beta for all Claude Code users in the terminal, the VS Code extension, and the desktop app. You can check a whole codebase or only your changes before you commit, and the plugin works on any repository you can clone.

The plugin maps your repository, sends agents to look for vulnerabilities, and has separate agents verify each finding. It can also draft fixes as patch files that you review and apply yourself. Each scan counts toward your usage.
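
One way to handle the review-and-apply step is a minimal sketch like this, assuming the drafted fix is a standard unified diff and your project is a Git repository. The helper name apply_reviewed_patch and the file name fix.patch are hypothetical, not part of the plugin.

```shell
# Hypothetical helper: apply a patch file you have already read.
# Assumption: the patch is a unified diff with paths relative to the repo root.
apply_reviewed_patch() {
  patch_file="$1"

  # Summarize which files the patch touches; this does not modify anything.
  git apply --stat "$patch_file" || return 1

  # Dry run: stop here if the patch does not fit the working tree.
  git apply --check "$patch_file" || return 1

  # Apply to the working tree only; nothing is staged or committed.
  git apply "$patch_file"
}
```

Run apply_reviewed_patch fix.patch from the repository root. The change stays uncommitted, so you can inspect it with git diff, run your tests, and undo it with git apply -R fix.patch if needed.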

To start, install claude-security from the official Anthropic marketplace through /plugin, then run /claude-security.
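
If you prefer to script the install instead of using /plugin, a sketch like this may work. It assumes your Claude Code version supports the claude plugin install command and that the official marketplace is registered as claude-plugins-official; check the name shown in /plugin. The helper name install_claude_security is hypothetical.

```shell
# Hypothetical helper: install the plugin from a shell.
# Assumption: the official marketplace is named "claude-plugins-official";
# pass a different name as the first argument to override it.
install_claude_security() {
  marketplace="${1:-claude-plugins-official}"
  claude plugin install "claude-security@${marketplace}"
}
```

After running install_claude_security, start Claude Code in the repository you want to scan and enter /claude-security at the prompt.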
