Beta · Nov 24, 2026

Claude Security plugin triages findings

In beta, the Claude Security plugin for Claude Code now triages findings you already have, analyzes a repository's attack surface, and reviews pull requests in GitHub Actions.

Feature: Plugins

The Claude Security plugin for Claude Code now triages a findings list you already have. It takes findings from your existing scanners as a SARIF file, checks each one, and returns the ones it judges valid, in the order to fix them. Review the findings it rejects, and give it only a list from a source you trust.
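
One way to see what triage rejected is to compare the SARIF file you supplied with the findings that came back. The sketch below reads standard SARIF 2.1.0 fields (runs, results, ruleId, locations). It assumes you have copied the kept findings into (rule, file, line) tuples yourself, since the plugin's output format isn't described here. The function names, rule IDs, and file paths are hypothetical.

```python
import json


def finding_keys(sarif):
    """Return a (rule, file, line) key for each result in a SARIF log."""
    keys = []
    for run in sarif.get("runs") or []:
        for result in run.get("results") or []:
            # Use the first location only; locations are optional in SARIF.
            location = (result.get("locations") or [{}])[0]
            physical = location.get("physicalLocation", {})
            uri = physical.get("artifactLocation", {}).get("uri")
            line = physical.get("region", {}).get("startLine")
            keys.append((result.get("ruleId"), uri, line))
    return keys


def rejected_findings(sarif, kept):
    """Return the input findings that are missing from the kept list."""
    kept_set = set(kept)
    return [key for key in finding_keys(sarif) if key not in kept_set]


# Hypothetical scanner output with two findings.
SARIF_TEXT = """
{"version": "2.1.0", "runs": [{
  "tool": {"driver": {"name": "example-scanner"}},
  "results": [
    {"ruleId": "sql-injection", "message": {"text": "Unsafe query"},
     "locations": [{"physicalLocation": {
       "artifactLocation": {"uri": "app/db.py"},
       "region": {"startLine": 42}}}]},
    {"ruleId": "weak-hash", "message": {"text": "MD5 in use"},
     "locations": [{"physicalLocation": {
       "artifactLocation": {"uri": "app/cache.py"},
       "region": {"startLine": 7}}}]}
  ]}]}
"""

# Assumption: the kept findings were copied by hand into this shape.
kept = [("sql-injection", "app/db.py", 42)]
to_review = rejected_findings(json.loads(SARIF_TEXT), kept)
print(to_review)  # [('weak-hash', 'app/cache.py', 7)]
```

Two findings with the same rule, file, and line share a key here, so a dense findings list may need a finer key.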

The plugin also analyzes a repository's attack surface and reviews pull requests in GitHub Actions. Pull request review runs through the plugin's GitHub Action, which needs a GitHub-hosted Linux runner on GitHub.com and either Claude API access or a third-party provider. The action can't sign in with a Claude subscription.
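
The runner requirements can be checked from inside a job. This minimal sketch reads three default GitHub Actions environment variables: RUNNER_OS, RUNNER_ENVIRONMENT, and GITHUB_SERVER_URL. It is a hypothetical preflight step, not part of the plugin, and it doesn't check the credential.

```python
import os


def runner_problems(env):
    """List the runner requirements that env does not meet (hypothetical helper)."""
    problems = []
    if env.get("RUNNER_OS") != "Linux":
        problems.append("runner is not Linux")
    if env.get("RUNNER_ENVIRONMENT") != "github-hosted":
        problems.append("runner is not GitHub-hosted")
    if env.get("GITHUB_SERVER_URL") != "https://github.com":
        problems.append("workflow is not running on GitHub.com")
    return problems


# Print each unmet requirement for the current environment.
for problem in runner_problems(os.environ):
    print(problem)
```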

Use pull request review only in a repository where you trust everyone who can push. Text or code in a pull request can steer the scan, make it run the pull request's code, and use the job's credential. In a public repository, the review's results can disclose a live vulnerability.
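
To check who can push before you turn on review, you could compare the repository's collaborators with a list of people you trust. The sketch below assumes you have already fetched the JSON from GitHub's list repository collaborators endpoint, where each entry has a login and a permissions object with a push flag. The function name, the logins, and the trusted list are hypothetical.

```python
def untrusted_pushers(collaborators, trusted):
    """Return sorted logins that have push access but are not in trusted."""
    # GitHub logins are case-insensitive, so compare in lowercase.
    trusted_lower = {login.lower() for login in trusted}
    return sorted(
        person["login"]
        for person in collaborators
        if person.get("permissions", {}).get("push")
        and person["login"].lower() not in trusted_lower
    )


# Hypothetical response, trimmed to the fields used above.
collaborators = [
    {"login": "maintainer-a", "permissions": {"pull": True, "push": True}},
    {"login": "contractor-b", "permissions": {"pull": True, "push": True}},
    {"login": "reader-c", "permissions": {"pull": True, "push": False}},
]

unexpected = untrusted_pushers(collaborators, trusted=["maintainer-a"])
print(unexpected)  # ['contractor-b']
```

This covers user accounts only. Deploy keys and GitHub Apps with write access can also push and need a separate check.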

By default, the GitHub Action's job fails on pull requests from forks. With the sample workflow, Dependabot pull requests pass with no scan. Draft pull requests from a branch of your repository also pass with no scan until they're marked ready for review. You review and apply any suggested patch or fix yourself.
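
These defaults can be sketched as a decision over the pull_request object in a GitHub event payload. This is an illustration of the rules above, not the action's code. The function name, the outcome strings, the sample repositories, and the order of the checks are assumptions; in particular, it assumes a draft from a fork fails like any other fork pull request.

```python
def expected_outcome(pr):
    """Predict the default job outcome for a pull request (illustrative only)."""
    # head.repo can be null, for example after a fork is deleted.
    head_repo = pr["head"]["repo"]
    same_repo = (
        head_repo is not None
        and head_repo["full_name"] == pr["base"]["repo"]["full_name"]
    )
    # Assumption: the fork check comes first, so fork drafts also fail.
    if not same_repo:
        return "fail"
    if pr["user"]["login"] == "dependabot[bot]":
        return "pass, no scan"
    if pr["draft"]:
        return "pass, no scan"
    return "scan"


def make_pr(head, author="dev", draft=False):
    """Build a trimmed, hypothetical payload targeting example/app."""
    return {
        "head": {"repo": {"full_name": head}},
        "base": {"repo": {"full_name": "example/app"}},
        "user": {"login": author},
        "draft": draft,
    }


print(expected_outcome(make_pr("someone/app")))              # fail
print(expected_outcome(make_pr("example/app", draft=True)))  # pass, no scan
print(expected_outcome(make_pr("example/app")))              # scan
```

Because two of these cases pass without scanning, a passing check doesn't always mean the pull request was reviewed.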

The plugin runs on a paid plan, the Claude API, Amazon Bedrock, Google Cloud's Agent Platform, or Microsoft Foundry. On the Pro plan, turn on dynamic workflows in /config before you use the plugin.

To install the plugin, run /plugin install claude-security@claude-plugins-official in Claude Code, as the Claude Security plugin docs show. For pull request review, add the workflow file to your repository. Each run of triage or attack surface analysis counts toward your usage, and pull request review counts toward the usage of the account that owns the job's credential.
