Beta · Apr 30, 2026

Claude Security is now available in public beta for Enterprise

Scan your code for vulnerabilities and get proposed fixes. Now open to every Claude Enterprise organization.

Department: Security
Account type: Enterprise
[Image: Claude Security finding page showing Critical severity, what Claude found, and how to fix it]

Claude Security is now available in public beta for Enterprise. It scans your codebases for vulnerabilities and drafts targeted patches for what it finds, so your team gets a proposed fix to review along with each finding.

After a limited research preview under the name Claude Code Security, it's now open to all Claude Enterprise customers. Admins turn it on in the admin console.
