Beta · Nov 10, 2026

Claude Sheets is now available in beta

Claude builds a spreadsheet with tabs and formulas from a prompt, and then you, your team, and Claude edit it together.

Product: Claude
Feature: Artifacts
[Image: The Order ahead pilot sheet in Claude, with shops, owners, status, and minutes saved]

Claude Sheets is now available in beta. Ask for a campaign tracker or a hiring budget, and Claude can build it as a spreadsheet with tabs, formulas, formatting, and drop-downs.

Claude edits directly in the cells and outlines each change so you can follow what it did. Share the sheet, and your team can work on it with you and Claude.

The spreadsheet functions are simple for now. When you need all of Excel, export to .xlsx or CSV, or use Claude for Excel. You can also continue your work in tools including Airtable, Asana, monday.com, and Smartsheet.

Claude Sheets is available on all paid plans, on web, desktop, and mobile. It's on by default on Team plans. On Enterprise plans, it stays off until an admin turns it on in Organization settings > Artifacts.
