Claude Sheets is now generally available

Ask for a tracker, budget, or financial model, and Claude builds a working sheet that you, your team, and Claude can edit together.

Product: Claude
Feature: Artifacts
[Image: Recruiting tracker in Claude Sheets with stage dropdowns, people chips, and a stacked bar chart]

Claude Sheets is now generally available and rolling out on all plans, including Free. Ask Claude for a tracker, budget, or model in any chat, and you get a spreadsheet with tabs and formulas that you and your team can keep editing with Claude.

You can now also use:

  • Connected sheets: Fill a tab from a connector, then refresh it with a click instead of exporting the data again.
  • Dynamic sheets: Test scenarios in a model by moving sliders, and trace any number back to its formula.
  • Custom visuals: Describe a chart, and it appears directly on the grid.
  • Walkthroughs: Get a step-by-step tour of a large sheet from Claude.

Claude Data can now read data in Claude Sheets.

You also get pivot tables, filter views, more functions, and support for larger sheets.

On Enterprise plans, Claude Sheets turns on by default on January 6 for eligible organizations that haven't yet chosen a setting for it. The Help Center lists which organizations are eligible.

Earlier updates

Dec 17, 2026

Dictate with quick write

Quick write, now rolling out in beta, lets you dictate with Claude in other apps on macOS, Windows, and Linux (X11). What you say is typed wherever your cursor is.

[Image: A dictation bar listening below an email draft, with typed words ending at a blue text cursor]
Dec 16, 2026