Beta · Nov 23, 2026

Claude Ship is now available in beta

Claude Ship is now available for GitHub repositories on Team and Enterprise plans. It brings together Code Review, which is already generally available, with PR Steward and Claude Approvals, both in public beta.

Department: Engineering
Account type: Team, Enterprise
[Figure: Flow of a pull request through review, fix, and approve until it is ready to merge]

Claude Ship is made up of Code Review, which is already generally available, and two new agents in public beta: PR Steward and Claude Approvals.

PR Steward works on failing checks, merge conflicts, and review feedback, and is designed not to approve or merge pull requests. Claude Approvals applies an approval policy your team writes as a file in the repository, and is designed to approve only the changes that policy allows.

An admin turns on Code Review and PR Steward per repository in organization settings. Claude Approvals starts when a policy file is merged to the default branch, and an Owner can turn it off. You can start in observe mode, which reports what your policy would decide. Your settings and GitHub branch rules determine what merges, so a change can merge without a person's review if both your policy and your branch rules allow it.

The agents are billed by token through usage credits, separately from your plan's included usage, and observe mode is billed too. PR Steward has no spend limit of its own until you set one. A policy can start billed reviews even in repositories where Code Review is off, and turning off usage credits doesn't stop an agent that's already on.
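These billing rules can be restated as a checklist over a repository's settings. The following is a minimal sketch, not a product API: RepoSettings, its fields, and billing_notes are hypothetical names chosen for illustration.

```python
from dataclasses import dataclass
from typing import Optional


@dataclass(frozen=True)
class RepoSettings:
    # Hypothetical fields; they do not mirror a real settings schema.
    code_review_on: bool
    pr_steward_on: bool
    approvals_on: bool
    observe_mode: bool
    usage_credits_on: bool
    steward_spend_limit: Optional[float] = None  # None means no limit set


def billing_notes(s: RepoSettings) -> list[str]:
    """Return one note for each billing rule these settings trigger."""
    notes = []
    if s.pr_steward_on and s.steward_spend_limit is None:
        notes.append("PR Steward has no spend limit of its own")
    if s.approvals_on and s.observe_mode:
        notes.append("observe mode is still billed")
    if s.approvals_on and not s.code_review_on:
        notes.append("the policy can start billed reviews with Code Review off")
    if not s.usage_credits_on and (s.pr_steward_on or s.approvals_on):
        notes.append("agents that are on keep running with usage credits off")
    return notes


# Example: only Claude Approvals is on, in observe mode.
example = RepoSettings(code_review_on=False, pr_steward_on=False,
                       approvals_on=True, observe_mode=True,
                       usage_credits_on=True)
for note in billing_notes(example):
    print(note)
```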

The agents aren't available to organizations with zero data retention, the HIPAA configuration, or customer-managed encryption keys. Organizations with FERPA or Access Transparency settings can't start Claude Approvals.
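The two tiers of restriction can be written as a simple lookup. This sketch assumes "the agents" means PR Steward and Claude Approvals and that no other restrictions apply. The setting keys and the function available_agents are hypothetical, not real identifiers.

```python
# Hypothetical keys standing in for the organization settings named in the text.
BLOCKS_BOTH_AGENTS = {"zero_data_retention", "hipaa", "customer_managed_keys"}
BLOCKS_APPROVALS = {"ferpa", "access_transparency"}


def available_agents(org_settings: set[str]) -> list[str]:
    """Return the agents an organization with these settings could start."""
    if org_settings & BLOCKS_BOTH_AGENTS:
        return []  # any one of these rules out both agents
    if org_settings & BLOCKS_APPROVALS:
        return ["PR Steward"]  # Claude Approvals cannot be started
    return ["PR Steward", "Claude Approvals"]


print(available_agents({"ferpa"}))  # ['PR Steward']
print(available_agents({"ferpa", "hipaa"}))  # []
```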

You can also run the new /ship command, which is rolling out in Claude Code. When a change is finished, Claude opens the pull request, reviews it, and works on feedback and failing checks while your session stays open. Monitoring isn't available on native Windows. Running /ship counts as regular Claude Code usage.
