Deprecated · Sep 30, 2026

Claude Sonnet 4.5 retires on November 30

Claude Sonnet 4.5 is deprecated and retires on the Claude API on November 30, 2026.

Department: Engineering
Account type: API

Claude Sonnet 4.5 (claude-sonnet-4-5-20250929) retires on the Claude API on November 30, 2026. Applications that still call it must switch to another model before that date to keep working.
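
One way to check whether an application still calls this model is to search its files for the model ID. The minimal sketch below assumes the ID appears as literal text in source or configuration files. The function find_model_references is a hypothetical helper written for illustration, not part of the Claude API or any SDK.

```python
from pathlib import Path

# Model ID from this announcement.
RETIRING_MODEL = "claude-sonnet-4-5-20250929"


def find_model_references(root, model_id=RETIRING_MODEL):
    """Hypothetical helper: return (path, line number) for each line containing model_id."""
    root = Path(root)
    hits = []
    for path in sorted(root.rglob("*")):
        # Skip directories and anything stored under .git.
        if not path.is_file() or ".git" in path.relative_to(root).parts:
            continue
        # Assumption: the ID is stored as literal text; undecodable bytes are ignored.
        text = path.read_text(encoding="utf-8", errors="ignore")
        for number, line in enumerate(text.splitlines(), start=1):
            if model_id in line:
                hits.append((path, number))
    return hits
```

Calling find_model_references with a project directory lists each place to update. A text search like this misses IDs that are assembled at runtime or stored outside the project, such as in deployment environment variables, so check those separately.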

We recommend moving to Claude Sonnet 5.5. The migration guide has a checklist for each model you might be migrating from, and anyone affected will hear from us by email.
