Deprecated · Nov 30, 2026

Claude Sonnet 4.5 is now retired

Requests to Claude Sonnet 4.5 on the Claude API now return an error. Move any app that still calls it to Claude Sonnet 5.5.

Department: Engineering
Account type: API

Claude Sonnet 4.5 is now retired on the Claude API. Calls to claude-sonnet-4-5-20250929 or claude-sonnet-4-5 return an error, so any app that still uses either model ID stops working until you change that ID.
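
To find out whether an app is affected, you can search its files for either ID. Here is a minimal sketch, assuming the IDs appear as literal strings in source or config files. The helpers find_retired_ids and scan and the list of file suffixes are hypothetical, not part of any Claude SDK.

```python
import re
from pathlib import Path

# Matches both retired IDs. The lookahead skips longer strings that continue
# with a letter, digit, underscore, or hyphen.
RETIRED_ID = re.compile(r"claude-sonnet-4-5(?:-20250929)?(?![\w-])")

# Assumption: these file types are where the app stores model IDs.
SUFFIXES = {".py", ".ts", ".js", ".json", ".yaml", ".yml", ".toml"}


def find_retired_ids(text: str) -> list[tuple[int, str]]:
    """Hypothetical helper: return (line number, ID) for each match in text."""
    return [
        (number, match.group(0))
        for number, line in enumerate(text.splitlines(), start=1)
        for match in RETIRED_ID.finditer(line)
    ]


def scan(root: str) -> list[tuple[Path, int, str]]:
    """Hypothetical helper: search every matching file under root."""
    hits = []
    for path in sorted(Path(root).rglob("*")):
        if path.is_file() and path.suffix in SUFFIXES:
            text = path.read_text(encoding="utf-8", errors="ignore")
            hits.extend((path, n, found) for n, found in find_retired_ids(text))
    return hits


sample = 'MODEL = "claude-sonnet-4-5"\nOTHER = "claude-sonnet-5-5"'
print(find_retired_ids(sample))  # [(1, 'claude-sonnet-4-5')]
```

Call scan(".") from a project's root to list each file and line to update. A text search misses IDs that are built at runtime or set through environment variables, so check those separately.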

We recommend Claude Sonnet 5.5. Change the model in your requests to claude-sonnet-5-5, and follow the migration guide for the other changes to make.
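
The model change itself is one field. This is a minimal sketch, assuming your app builds each request body as a dictionary with a "model" key. The upgrade_model helper and the sample request values are hypothetical, and the sketch covers only the ID swap, not the other changes in the migration guide.

```python
RETIRED_IDS = {"claude-sonnet-4-5-20250929", "claude-sonnet-4-5"}
REPLACEMENT_ID = "claude-sonnet-5-5"


def upgrade_model(request: dict) -> dict:
    """Hypothetical helper: return a shallow copy with any retired ID replaced."""
    updated = dict(request)  # copy so the caller's dictionary is not modified
    if updated.get("model") in RETIRED_IDS:
        updated["model"] = REPLACEMENT_ID
    return updated


# Assumption: an illustrative request body; all fields but "model" pass through.
old_request = {
    "model": "claude-sonnet-4-5",
    "max_tokens": 1024,
    "messages": [{"role": "user", "content": "Hello"}],
}

new_request = upgrade_model(old_request)
print(new_request["model"])  # claude-sonnet-5-5
```

Matching only the two retired IDs leaves requests for other models untouched. Keeping the model ID in a single constant or config value also reduces the next migration to fewer edits.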

Amazon Bedrock and Claude Models on Google Cloud (Google managed) set their own schedules, so retirement dates on those platforms can differ.

Earlier updates

Nov 30, 2026
Nov 24, 2026