Deprecated · Nov 24, 2026

Claude Sonnet 4.6 leaves the model selector December 8

Claude Sonnet 4.6 leaves the model selector on Free, Pro, Max, and Ultra plans on December 8. Switch your chats to Claude Sonnet 5.5 before then.

Product: Claude

On December 8, 2026, Claude Sonnet 4.6 leaves the model selector in chat and Claude Cowork on Free, Pro, Max, and Ultra plans, including in Claude Desktop and Claude Mobile. From that day, your Sonnet 4.6 chats start moving to Claude Sonnet 5.5 or your default model as you continue them. Nothing is deleted.

Some chats, tasks, and scheduled tasks won't switch on their own, so pick Sonnet 5.5 in each one before December 8.

Claude Code, Team and Enterprise plans, and the Claude API aren't part of this change.
