Claude Sonnet 5

Our most agentic Sonnet yet comes close to Claude Opus 4.8 at a lower price, and is the default on Free and Pro.

[Chart: agentic search pass rate by cost. Sonnet 5 in some cases matches Opus 4.8.]

Claude Sonnet 5 (claude-sonnet-5) is the most agentic Sonnet model yet, with substantial gains over Sonnet 4.6 in reasoning, tool use, coding, and knowledge work.

Its performance is close to that of Claude Opus 4.8, at a lower price. Introductory pricing is $2 per million input tokens and $10 per million output tokens through August 31.
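
To see what those rates mean per request, here is a minimal sketch, assuming a flat per-token charge with no discounts or other fees. The two prices come from this announcement; the estimate_cost_usd helper and the token counts are hypothetical.

```python
# Introductory prices from the announcement, in USD per million tokens.
INPUT_USD_PER_MILLION = 2.0
OUTPUT_USD_PER_MILLION = 10.0


def estimate_cost_usd(input_tokens: int, output_tokens: int) -> float:
    """Hypothetical helper. Assumes flat pricing with no discounts or fees."""
    input_cost = input_tokens * INPUT_USD_PER_MILLION
    output_cost = output_tokens * OUTPUT_USD_PER_MILLION
    # Prices are per million tokens, so scale the sum down once at the end.
    return (input_cost + output_cost) / 1_000_000


# Hypothetical workload: 50,000 input tokens and 4,000 output tokens.
cost = estimate_cost_usd(50_000, 4_000)
print(f"${cost:.2f}")  # prints $0.14
```

An output token costs five times as much as an input token, so the 4,000 output tokens here account for $0.04 of the $0.14 total.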

It is available on all plans: it is the default model on Free and Pro, and a selectable option on Max, Team, and Enterprise.

If you are migrating from Sonnet 4.6:

  • Sonnet 5 has a 1M token context window and 128K max output tokens.
  • Adaptive thinking is on by default.
  • Manual extended thinking with budget_tokens has been removed; requests that use it return a 400 error.
  • Requests that set temperature, top_p, or top_k to a non-default value return a 400 error.
  • A new tokenizer produces about 30% more tokens for the same text.
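
The migration notes above can be sketched as a small request rewrite. This is a minimal sketch, not an official tool: migrate_request and the sample request are hypothetical. It assumes the request is a plain dictionary with model, max_tokens, and messages keys, that budget_tokens sits under a thinking key, that the old model ID is claude-sonnet-4-6, and that 128K means 128,000.

```python
SAMPLING_KEYS = ("temperature", "top_p", "top_k")
MAX_OUTPUT_TOKENS = 128_000  # assumption: "128K" read as 128,000
TOKEN_GROWTH_PERCENT = 30    # approximate figure for the new tokenizer


def migrate_request(request: dict) -> dict:
    """Hypothetical helper: return a copy of request adjusted for Sonnet 5."""
    # Non-default sampling values return a 400 error, so omit the keys.
    migrated = {k: v for k, v in request.items() if k not in SAMPLING_KEYS}
    migrated["model"] = "claude-sonnet-5"

    # Assumption: budget_tokens is nested under a "thinking" key.
    # Dropping the block leaves adaptive thinking, which is on by default.
    thinking = migrated.get("thinking")
    if isinstance(thinking, dict) and "budget_tokens" in thinking:
        del migrated["thinking"]

    # Assumption: the output cap is named "max_tokens". Raise it by about
    # 30% so the same text still fits, without exceeding the model limit.
    if "max_tokens" in migrated:
        scaled = migrated["max_tokens"] * (100 + TOKEN_GROWTH_PERCENT) // 100
        migrated["max_tokens"] = min(scaled, MAX_OUTPUT_TOKENS)

    return migrated


# Hypothetical Sonnet 4.6 request (the model ID is an assumption).
old_request = {
    "model": "claude-sonnet-4-6",
    "max_tokens": 10_000,
    "top_p": 0.95,
    "thinking": {"type": "enabled", "budget_tokens": 4_000},
    "messages": [{"role": "user", "content": "Summarize this report."}],
}

new_request = migrate_request(old_request)
print(sorted(new_request))        # prints ['max_tokens', 'messages', 'model']
print(new_request["max_tokens"])  # prints 13000
```

Omitting the sampling keys avoids hard-coding their default values. The 30% figure is approximate, so measure token counts on your own prompts before fixing limits or budgets.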
