Dec 21, 2026

Thinking is always on in Claude Sonnet 5.6

Claude Sonnet 5.6 always has thinking on. Before you switch to it, update any requests that skip up-front thinking.

Department: Engineering
Account type: API
[Image: Messages API call to claude-sonnet-5-6, with a comment that thinking is always on]

Thinking can't be turned off on Claude Sonnet 5.6, which is a breaking change from Claude Sonnet 5.5. Requests that set thinking.type to between_tools return a 400 error on Sonnet 5.6.
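One way to find affected requests is to scan your request bodies for that setting. This is a minimal sketch, assuming you keep Messages API request bodies as Python dicts. The uses_between_tools helper, the saved_requests collection, and its entry names are hypothetical, and the bodies are trimmed to the thinking field.

```python
def uses_between_tools(request: dict) -> bool:
    """Hypothetical helper: True if thinking.type is set to between_tools."""
    # Treat a missing or null thinking field as an empty object.
    thinking = request.get("thinking") or {}
    return thinking.get("type") == "between_tools"


# Hypothetical request bodies, trimmed to the field being checked.
saved_requests = {
    "summarize": {"thinking": {"type": "between_tools"}},
    "classify": {"thinking": {"type": "adaptive"}},
    "chat": {},
}

# Names of the requests that would return a 400 error on Sonnet 5.6.
needs_update = [
    name for name, body in saved_requests.items() if uses_between_tools(body)
]
print(needs_update)  # ['summarize']
```

The check runs locally and only looks for this one setting, so it doesn't validate the rest of the request.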

If your app uses between_tools, set thinking.type to adaptive before you switch to Sonnet 5.6. Claude then decides how much to reason before it answers. Thinking is billed as output tokens, so to use fewer of them, choose a lower effort level with output_config.effort.
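The update could look like the sketch below, which rewrites a request body for Sonnet 5.6 without calling the API. The migrate_to_sonnet_5_6 helper and the sample request are hypothetical. The model ID claude-sonnet-5-5 and the effort value "low" are assumptions, so check both against the API reference.

```python
import copy
import json
from typing import Optional


def migrate_to_sonnet_5_6(request: dict, effort: Optional[str] = None) -> dict:
    """Hypothetical helper: return a copy of the request updated for Sonnet 5.6."""
    migrated = copy.deepcopy(request)  # leave the caller's dict unchanged
    migrated["model"] = "claude-sonnet-5-6"

    # between_tools returns a 400 error on Sonnet 5.6, so swap it for adaptive.
    thinking = migrated.get("thinking")
    if thinking and thinking.get("type") == "between_tools":
        thinking["type"] = "adaptive"

    # Optionally set the effort level, keeping other output_config fields.
    if effort is not None:
        migrated.setdefault("output_config", {})["effort"] = effort

    return migrated


# Hypothetical request written for Sonnet 5.5.
old_request = {
    "model": "claude-sonnet-5-5",  # assumption: the Sonnet 5.5 model ID
    "max_tokens": 1024,
    "thinking": {"type": "between_tools"},
    "messages": [{"role": "user", "content": "Summarize this ticket."}],
}

# Assumption: "low" is an accepted effort level.
new_request = migrate_to_sonnet_5_6(old_request, effort="low")
print(json.dumps(new_request, indent=2))
```

The effort argument is optional because only the thinking.type change is needed to avoid the 400 error; lowering effort is a separate choice about token use.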

Earlier updates

Dec 19, 2026

Also shipped this week: December 14–18

Developers can now use the keyboard to select text and open links in Claude Code's fullscreen mode, and they can bring back older messages in VS Code. Admins can set up company sign-in for Claude Code through their LLM gateway.

Dec 18, 2026