Aug 10, 2026

Claude Sonnet 5 introductory pricing is now the standard price

Claude Sonnet 5 stays at $2 per million input tokens and $10 per million output tokens.

Department: Engineering
Account type: API

Claude Sonnet 5 will stay at $2 per million input tokens and $10 per million output tokens. You can keep building on it at the price you have today.
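
To see what these rates mean for a given workload, here is a minimal sketch of the arithmetic. Only the two per-million prices come from this announcement. The function name and token counts are hypothetical, and the sketch assumes every token is billed at the flat listed rate, with no discounts or other charges.

```python
from decimal import Decimal

# Prices from the announcement, in US dollars per million tokens.
INPUT_USD_PER_MILLION = Decimal("2")
OUTPUT_USD_PER_MILLION = Decimal("10")
ONE_MILLION = Decimal(1_000_000)


def estimate_cost_usd(input_tokens: int, output_tokens: int) -> Decimal:
    """Hypothetical helper: estimate cost at the flat listed rates.

    Assumption: no discounts or other charges apply.
    """
    # Multiply each token count by its rate, then scale down from per-million.
    total = (input_tokens * INPUT_USD_PER_MILLION
             + output_tokens * OUTPUT_USD_PER_MILLION)
    return total / ONE_MILLION


# Hypothetical workload: 500,000 input tokens and 100,000 output tokens.
print(f"${estimate_cost_usd(500_000, 100_000):.2f}")  # prints $2.00
```

An output token costs five times as much as an input token, so in this example the 100,000 output tokens cost the same $1 as the 500,000 input tokens.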
