Oct 6, 2026

Claude Startups expands member benefits

Claude Startups members can now get a free year of the Claude Team plan, API credit, partner offers, and office hours.

Account type: Team, API

Claude Startups members can now get four benefits: a free year of the Claude Team plan (up to five Premium seats, for companies new to Team); a one-time $1,000 credit for the first-party Claude API through the Claude Console; up to $45,000 in discounts and credits from partners in the new Claude Startup Stack; and virtual office hours with Anthropic's Applied AI team.

Update, October 13, 2026: Our current cohort is full, and we're not accepting new applications right now.
