Beta · Oct 20, 2026

Set up Claude for a public Slack channel before it joins

Search for any public channel in Claude Tag's admin settings and set it up before Claude joins.

Surface: Slack
Department: IT and admins
Account type: Team, Enterprise

You can now set up Claude for a public Slack channel before it joins. Search for the channel in Claude Tag's admin settings; it appears there even if Claude isn't a member yet. The settings apply once someone adds Claude to the channel in Slack.

In large organizations, plugin, skill, and bundle edits on the admin pages also work while the channel list is still loading.
