Beta · Oct 23, 2026

Claude Tag API is now available to manage Slack settings from code

New endpoints for Claude Enterprise let you read and change Claude Tag settings on channels and workspaces. In beta.

Surface: Slack
Department: IT and admins
Account type: Enterprise

You can now manage Claude Tag from your own systems with the Claude Tag API. Turn Claude on channel by channel from an approval workflow, keep your configuration in version control, or audit what applies in every Slack channel, including where each setting comes from.
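One way to run the version-control workflow is to compare the settings you committed with the settings currently in effect, then apply only the differences. Here is a minimal sketch of that comparison step. The dictionary layout, the channel names, the "enabled" setting, and the Change and plan_changes names are all hypothetical and are not the API's actual response format.

```python
from dataclasses import dataclass


@dataclass(frozen=True)
class Change:
    """Hypothetical record of one setting that differs from the committed config."""
    channel: str
    setting: str
    current: object
    desired: object


def plan_changes(desired, current):
    """Return the changes needed to bring `current` in line with `desired`.

    Assumption: both arguments map a channel name to a dict of settings.
    Channels and settings absent from `desired` are left alone.
    """
    changes = []
    for channel, settings in sorted(desired.items()):
        live = current.get(channel, {})
        for setting, want in sorted(settings.items()):
            have = live.get(setting)  # None when the setting is not present
            if have != want:
                changes.append(Change(channel, setting, have, want))
    return changes


# Hypothetical data: `desired` would come from your repository,
# `current` from a read call to the API.
desired = {"support": {"enabled": True}, "finance": {"enabled": False}}
current = {"support": {"enabled": False}, "finance": {"enabled": False}}

for change in plan_changes(desired, current):
    print(f"{change.channel}: {change.setting} {change.current} -> {change.desired}")
# prints: support: enabled False -> True
```

Keeping the plan separate from the write step gives an approval workflow something concrete to review before any setting changes.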

The /v1/organizations/claude_tag/ endpoints are in beta for Claude Enterprise and use the experimental-claude-tag-2026-10-21 header. To get access, your Primary Owner creates an Admin API key in claude.ai with the read:claude_tag or write:claude_tag scope. The API isn't currently available to Claude Console organizations.
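Here is a minimal sketch of how the path prefix, beta value, and Admin API key might fit together in one request. Only the path prefix and the beta value come from this announcement. The base URL, the header names (x-api-key, anthropic-version, anthropic-beta), and the version value match the request examples in the Claude Tag API docs. The build_request helper and the RESOURCE placeholder are hypothetical.

```python
import json
import urllib.request

# From the announcement.
PATH_PREFIX = "/v1/organizations/claude_tag/"
BETA_VALUE = "experimental-claude-tag-2026-10-21"

# Host and version as used in the Claude Tag API docs.
BASE_URL = "https://api.anthropic.com"
API_VERSION = "2026-10-21"


def build_request(api_key, resource, method="GET", body=None):
    """Hypothetical helper: build, but do not send, a Claude Tag API request."""
    headers = {
        "x-api-key": api_key,              # the Admin API key
        "anthropic-version": API_VERSION,  # the API version
        "anthropic-beta": BETA_VALUE,      # the beta value
    }
    data = None
    if body is not None:
        # Send the body as JSON.
        data = json.dumps(body).encode("utf-8")
        headers["content-type"] = "application/json"
    url = BASE_URL + PATH_PREFIX + resource.lstrip("/")
    return urllib.request.Request(url, data=data, headers=headers, method=method)


# RESOURCE and the key are placeholders, not real values.
request = build_request("placeholder-key", "RESOURCE")
print(request.get_method(), request.full_url)
# prints: GET https://api.anthropic.com/v1/organizations/claude_tag/RESOURCE
```

To send the request, replace RESOURCE with a real endpoint path and pass the result to urllib.request.urlopen. Going by the scope names, an audit job should only need read:claude_tag, while anything that changes settings would need write:claude_tag.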
