Beta · Jun 23, 2026

Claude Tag is now available in beta

Team and Enterprise customers can now tag @Claude in Slack channels and delegate work to it as part of the beta.

Surface: Slack
Account type: Team, Enterprise

Claude Tag brings Claude into Slack as a teammate

Claude Tag, a new way for teams to work with Claude, is now available in beta, starting in Slack. Give Claude access to the channels you choose and connect it to your tools, data, and codebases.

Anyone in those channels can then tag @Claude and delegate a task while they get on with other work. Claude remembers relevant context from the channels it is in and can plan tasks for later.

The beta is open to Team and Enterprise customers. Admins pair Claude Tag with a Slack workspace, grant it access to tools, and set a monthly spend limit. Claude Tag replaces the existing Claude in Slack app, and admins can opt in to migrate within 30 days.
