Beta · Oct 2, 2026

Claude Tag now works in group DMs

You can now add Claude to a Slack group DM and share a task with a few people without creating a channel.

Surface: Slack
Account type: Team, Enterprise
[Image: Group DM with Mila, Theo and Claude. Theo asks @Claude for an offsite agenda and Claude replies with a draft.]

Claude Tag now works in Slack group DMs, so a few people can share a task with Claude without creating a channel. To start, add Claude as one of the people when you create the group DM, then mention @Claude with your request.

Claude reads every top-level message in the group DM and may reply without a mention.
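A top-level message is one posted in the conversation itself rather than as a reply inside a thread. Here is a minimal sketch of that distinction, assuming message objects shaped like Slack's, with ts and thread_ts fields. The helper is_top_level and the sample messages are hypothetical, and the sketch does not describe how Claude Tag itself is built.

```python
def is_top_level(message: dict) -> bool:
    """Hypothetical helper: True unless the message is a reply inside a thread."""
    # Assumption: a thread reply has a thread_ts pointing at its parent's ts,
    # a thread parent has thread_ts equal to its own ts,
    # and an unthreaded message has no thread_ts at all.
    thread_ts = message.get("thread_ts")
    return thread_ts is None or thread_ts == message["ts"]


# Hypothetical group DM history with simplified timestamps.
messages = [
    {"ts": "100.1", "thread_ts": "100.1", "text": "@Claude draft an offsite agenda"},
    {"ts": "100.2", "thread_ts": "100.1", "text": "Add a lunch break"},
    {"ts": "100.3", "text": "Can we start at 10?"},
]

# Keep only the messages posted directly in the conversation.
top_level = [m["text"] for m in messages if is_top_level(m)]
print(top_level)  # ['@Claude draft an offsite agenda', 'Can we start at 10?']
```

The last sample message has no mention but is still top-level, so it is the kind of message Claude reads and may answer.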

Claude's work in a group DM is billed to your organization, not to your seat.

Claude Tag is in beta on Team and Enterprise plans. The docs cover access and settings.
