Claude Tag in Slack is now generally available

Claude Tag in Slack is now generally available on Team and Enterprise plans, so people can tag Claude in a channel it's been added to and hand it work.

Surface: Slack
Account type: Team, Enterprise
[Image: Slack thread in which Mila tags @Claude for a feedback summary, and Claude replies with three top themes]

Claude Tag in Slack is now generally available after its public beta. Once a Claude organization Owner sets it up and Claude has been added to a Slack channel, people in that channel can tag Claude into a problem and hand it work.

Tag @Claude on a request in a thread, and Claude posts a checklist there, keeps it updated, and shares the result in the thread.

Available on Team and Enterprise plans.
