Beta · Sep 24, 2026

Use your own connectors with Claude Tag in channels

Feature: Plugins
Surface: Slack
Account type: Team
Claude Tag can use your own connectors in channels

Claude Tag (beta) can now use your own connectors, like your calendar, your drive, or your accounts in the CRM, for a request you make in a Slack channel. Nobody else can use your connectors.

When one of your requests needs one of your connectors, Claude asks for your permission the first time, then uses the connector in the thread. The feature is rolling out now on Team plans, with Enterprise to follow.
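
The two access rules (only your own requests can use your connectors, and Claude asks the first time) can be modeled with a minimal sketch. This is an illustration, not Claude Tag's implementation or API: `ConnectorGate`, `may_use`, `ask`, and the user and connector names are hypothetical.

```python
from dataclasses import dataclass, field
from typing import Callable


@dataclass
class ConnectorGate:
    """Hypothetical model of personal-connector access in one thread."""

    owners: dict[str, str]  # connector name -> user who owns it
    approved: set[str] = field(default_factory=set)

    def may_use(self, requester: str, connector: str,
                ask: Callable[[str, str], bool]) -> bool:
        # Only the owner's own requests can use a personal connector.
        if self.owners.get(connector) != requester:
            return False
        # Ask the first time, then use the connector in the thread.
        if connector not in self.approved:
            if not ask(requester, connector):
                return False
            self.approved.add(connector)
        return True


prompts: list[tuple[str, str]] = []


def approve(user: str, connector: str) -> bool:
    """Hypothetical prompt that records the question and always says yes."""
    prompts.append((user, connector))
    return True


gate = ConnectorGate(owners={"ana-calendar": "ana"})
first = gate.may_use("ana", "ana-calendar", approve)   # prompts Ana
second = gate.may_use("ana", "ana-calendar", approve)  # no new prompt
other = gate.may_use("ben", "ana-calendar", approve)   # not the owner
print(first, second, other, len(prompts))  # True True False 1
```

The ownership check runs before the approval check, so Ana's approval never opens her calendar to Ben's requests.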

You choose how results are checked: review each response before it posts, or let auto mode post it. Auto mode holds anything its sensitive-content check flags so you can review it first. Anything Claude posts is visible to everyone in the channel. Scheduled routines keep using the connectors an admin attached to the channel.
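
The choice between posting and holding a response can be sketched as a small decision function. `ReviewMode`, `route_response`, and the returned labels are hypothetical names, not product settings, and the result of the sensitive-content check is assumed to arrive as a simple `flagged` boolean.

```python
from enum import Enum


class ReviewMode(Enum):
    """Hypothetical labels for the two ways results are checked."""

    REVIEW_EACH = "review each response"
    AUTO = "auto mode"


def route_response(mode: ReviewMode, flagged: bool) -> str:
    """Decide whether a response posts or waits for the requester.

    Assumption: `flagged` is the sensitive-content check's verdict.
    """
    if mode is ReviewMode.REVIEW_EACH:
        return "hold"  # Every response waits for review.
    # Auto mode holds only flagged responses and posts the rest.
    return "hold" if flagged else "post"


for mode in ReviewMode:
    for flagged in (False, True):
        print(mode.name, flagged, route_response(mode, flagged))
```

In this model, only one of the four combinations posts without review: auto mode with an unflagged response.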
