Dec 7, 2026

Claude Tag now supports read-only GitHub access

Admins on Team and Enterprise plans can now let people in Slack ask Claude about a GitHub repository without letting Claude change it.

Surface: Slack
Department: IT and admins
Account type: Enterprise, Team

Admins can now give Claude Tag read-only access to a GitHub repository. To set it up, choose Read-only for the repository in Organization settings > Claude Tag > Claude's access. People in a support or sales channel, for example, can ask Claude how the code works, but Claude can't push changes or open pull requests unless another grant allows it.
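
The "unless another grant allows it" condition matters when more than one grant covers the same repository. Here is a minimal sketch of one way to picture it, assuming the most permissive grant for a repository wins. That rule is an assumption, and the names (`Access`, `REQUIRED`, `effective_access`, `is_allowed`, the action strings, and the `acme/app` repository) are hypothetical. This is not how Claude Tag is implemented or configured.

```python
from enum import IntEnum


class Access(IntEnum):
    """Hypothetical access levels, ordered from least to most permissive."""
    NONE = 0
    READ_ONLY = 1
    WRITE = 2


# Hypothetical action names mapped to the minimum level each one needs.
REQUIRED = {
    "read_code": Access.READ_ONLY,
    "push": Access.WRITE,
    "open_pull_request": Access.WRITE,
}


def effective_access(grants, repo):
    """Return the highest level granted for repo, or NONE if no grant matches."""
    # Assumption: when grants overlap, the most permissive one wins.
    return max((level for name, level in grants if name == repo), default=Access.NONE)


def is_allowed(grants, repo, action):
    """Check whether the combined grants meet the level the action requires."""
    return effective_access(grants, repo) >= REQUIRED[action]


# A single read-only grant on a hypothetical repository.
read_only = [("acme/app", Access.READ_ONLY)]
print(is_allowed(read_only, "acme/app", "read_code"))  # True
print(is_allowed(read_only, "acme/app", "push"))  # False

# A second grant with write access on the same repository allows the push.
with_write = read_only + [("acme/app", Access.WRITE)]
print(is_allowed(with_write, "acme/app", "push"))  # True
```

Under that assumption, a Read-only setting keeps a repository unchanged only if no other grant gives Claude write access to it, so it may be worth reviewing existing grants when you set it up.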

Available on Team and Enterprise plans. See the docs for more details.
