Beta · Aug 13, 2026

Claude Tag now replies with the channel's context in mind

Claude Tag now reads the whole channel before it decides whether to jump in.

Surface: Slack
Account type: Team, Enterprise

Claude Tag reads the room before it jumps in. Claude used to judge each Slack message on its own; it now draws on context from the entire channel, its memory, and your standing instructions. It's about 30% better at knowing when to respond and when to stay quiet.

The extra context doesn't currently count toward usage or spend limits on any plan.
