Beta · Oct 14, 2026

Claude Tag is now supported in Slack Connect channels

Admins can let Claude answer in channels shared with another organization. It is off by default.

Surface: Slack
Department: IT and admins
Account type: Team, Enterprise

[Image: Claude Tag settings for #vendors, a Slack Connect channel, with the guest menu set to Channel only]

An Owner or Claude Tag admin can now let Claude answer in Slack Connect channels, the channels you share with another organization. The setting is off by default. Access bundles attached to a channel still apply after it becomes a Slack Connect channel.
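
A minimal sketch of how these three rules fit together: who can turn it on, the default, and what happens to access bundles. It is an illustrative model, not Claude Tag's implementation or API. All class, function, role, and bundle names are hypothetical.

```python
from dataclasses import dataclass, field

# Hypothetical identifiers standing in for "Owner" and "Claude Tag admin".
ROLES_THAT_CAN_ENABLE = {"owner", "claude_tag_admin"}


@dataclass
class Channel:
    """Hypothetical model of a channel's Claude Tag settings."""
    name: str
    access_bundles: set = field(default_factory=set)
    is_slack_connect: bool = False
    # It is off by default.
    connect_answers_enabled: bool = False


def share_with_other_org(channel: Channel) -> None:
    # Only the channel type changes; attached bundles are left in place.
    channel.is_slack_connect = True


def enable_connect_answers(channel: Channel, role: str) -> None:
    if role not in ROLES_THAT_CAN_ENABLE:
        raise PermissionError(f"{role} cannot enable Claude in {channel.name}")
    channel.connect_answers_enabled = True


vendors = Channel("#vendors", {"vendor-docs"})  # hypothetical bundle name
share_with_other_org(vendors)
print(vendors.connect_answers_enabled)   # False
enable_connect_answers(vendors, "owner")
print(vendors.connect_answers_enabled)   # True
print(vendors.access_bundles)            # {'vendor-docs'}
```

In this model, sharing a channel never clears its bundles, so whatever was attached before is still in effect when an admin turns Claude on.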

Two more changes arrive in the same release:

  • When a connector action needs your approval, Claude now asks with a private Allow once / Deny card in the thread instead of refusing. Everyone else in the thread sees only that Claude is waiting on you.
  • Claude reads Slack's transcript of a voice clip when Slack has one.
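
The approval card can be sketched as a per-viewer view of one pending action. This is a minimal model of the behavior described above, not the real implementation. The names and display strings are hypothetical.

```python
from dataclasses import dataclass
from typing import Optional


@dataclass
class PendingAction:
    """Hypothetical connector action waiting for approval."""
    description: str
    approver: str
    allowed: Optional[bool] = None  # None until the approver answers


def render_for(action: PendingAction, viewer: str) -> str:
    # The approver gets the private card; display text is hypothetical.
    if viewer == action.approver:
        return f"{action.description} [Allow once] [Deny]"
    # Other viewers see neither the action details nor the buttons.
    return f"Claude is waiting on {action.approver}"


def answer(action: PendingAction, choice: str) -> bool:
    if choice not in ("Allow once", "Deny"):
        raise ValueError(f"unknown choice: {choice}")
    action.allowed = choice == "Allow once"
    return action.allowed


action = PendingAction("Create a ticket", approver="dana")  # hypothetical
print(render_for(action, "dana"))            # Create a ticket [Allow once] [Deny]
print(render_for(action, "lee"))             # Claude is waiting on dana
print(answer(action, "Allow once"))          # True
```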
