Beta
Dec 17, 2026

Claude can now translate conversations out loud

With live translation, now in beta, you and someone who speaks another language can share one phone, and Claude translates out loud for both of you.

Product: Claude
Feature: Voice
Account type: Individual

Claude can now translate out loud between you and someone who speaks another language. Live translation is in beta on iPhone and Android, for Pro, Max, and Ultra plans, in all 50 voice mode languages.

To use live translation, update the Claude app on your phone, start a chat, and ask Claude something like “Help me talk with someone who speaks French.” Let the other person know Claude is translating, and double-check anything important, since Claude can make mistakes.
