Dec 2, 2026

Claude via AWS AI Factories is now available

Enterprises in approved geographies can now run Claude in their own data center, so inputs and outputs stay on premises.

Department: Engineering
Account type: API
[Diagram: Claude inference running in an AWS AI Factory inside your own data center]

Enterprises can now run Claude in their own data center, on a dedicated deployment that AWS builds and operates. You provide the data center space, power, and cooling.

Claude is served through Amazon Bedrock inside the AWS AI Factory. Inference runs entirely on AI infrastructure in your own data center, so inputs and outputs stay on premises.

Claude via AWS AI Factories is available in approved geographies. To ask about running Claude in your own data center, contact your Anthropic account team.
