Beta · Nov 10, 2026

Claude Whiteboards is now available in beta

Brainstorm with your team and Claude on one shared board, then turn it into a doc or a deck, or take it into another tool.

Product: Claude
Feature: Artifacts
[Image: Two sticky notes on a shared whiteboard, one by Theo and one by Claude, with reaction stickers]

Claude Whiteboards is now available in beta, so you can brainstorm with your team and Claude on one shared board. Talk through a messy plan out loud, and Claude can lay it out as a timeline with owners and dates.

In a retro, everyone adds their notes, and Claude can group them by theme and draft each person's action items. To ask Claude about one part of the board, drag a box around it.

When you're done, Claude can turn the board into a doc or a deck, or you can take the board into Lucid, Miro, or Vani by Zoho and carry on there.

Whiteboards is available on all paid plans, on web, desktop, and mobile. It's on by default for Team plans. For Enterprise plans, it's off until an admin turns it on in Organization settings > Artifacts.
