Claude Whiteboards is now generally available

Claude Whiteboards, where your team brainstorms with Claude on a shared board, is now generally available.

Product: Claude
Feature: Artifacts

Claude Whiteboards is now generally available and out of the beta it entered in November. Your team brainstorms with Claude on one shared board, where Claude can map out a plan, group everyone's notes by theme, or turn the board into a doc or deck.

Claude Whiteboards is rolling out to Free, Pro, Max, Ultra, Team, and Enterprise plans. On the Free plan, boards can't be shared by link or invite. On Team plans, the feature is on by default. On Enterprise plans, it turns on by default on January 6 for eligible organizations that haven't chosen a setting. See the Help Center to get started.

Earlier updates

Dec 17, 2026

Dictate with quick write

Quick write, now rolling out in beta, lets you dictate with Claude in other apps on macOS, Windows, and Linux (X11). What you say is typed at your cursor.

[Image: A dictation bar listening below an email draft, with typed words ending at a blue text cursor]

Dec 16, 2026