Nov 23, 2026

Code Mode is now available on cloud providers

You can now try Code Mode, an experimental feature, in Claude Code terminal sessions on Amazon Bedrock, Google Cloud's Agent Platform, Microsoft Foundry, and Claude Platform on AWS.

Department: Engineering
[Image: terminal launching Claude Code with Code Mode on Bedrock, above a short Code Mode script]

If you use Claude Code through Amazon Bedrock, Google Cloud's Agent Platform, Microsoft Foundry, or Claude Platform on AWS, you can now turn on Code Mode in terminal sessions. With Code Mode on, Claude combines related tool calls into one piece of JavaScript, which suits jobs that need many tool calls, like repeating the same edit across files.
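
To get a feel for the idea, here is a minimal sketch of a repeated edit written as one script. The `listFiles`, `readFile`, and `writeFile` helpers, the in-memory files, and the names being swapped are all hypothetical stand-ins, not Code Mode's actual interface or a script Claude produced.

```javascript
// Assumption: an in-memory map stands in for a real project directory.
const files = new Map([
  ["src/a.js", "import { oldName } from './util.js';\noldName();"],
  ["src/b.js", "console.log('nothing to change');"],
  ["src/c.js", "export const run = () => oldName();"],
]);

// Hypothetical tools, for illustration only (not Code Mode's real API).
const listFiles = () => [...files.keys()];
const readFile = (path) => files.get(path);
const writeFile = (path, text) => files.set(path, text);

// Apply the same plain-text replacement to every file in a single script.
function replaceEverywhere(from, to) {
  const changed = [];
  for (const path of listFiles()) {
    const before = readFile(path);
    const after = before.split(from).join(to); // replace every occurrence
    if (after !== before) {
      writeFile(path, after); // only write files whose text changed
      changed.push(path);
    }
  }
  return changed;
}

const changed = replaceEverywhere("oldName", "newName");
console.log(changed.join(", ")); // prints "src/a.js, src/c.js"
```

In this sketch, one list, three reads, and two writes (six calls in all) run inside a single script instead of one at a time.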

To start, update Claude Code to version 2.1.331 or later, check the requirements, and launch it with the Code Mode environment variable set:

CLAUDE_CODE_EXPERIMENTAL_CODE_MODE=1 claude

Code Mode is experimental and stays off until you turn it on.
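
If you script your setup, a small check can confirm the installed version meets the 2.1.331 minimum before you set the variable. This is a sketch that assumes your version text (for example, the output of `claude --version`) contains a major.minor.patch number; the `meetsMinimum` helper is hypothetical.

```javascript
const MINIMUM = "2.1.331"; // minimum version for Code Mode

// Hypothetical helper. Assumption: the text contains a major.minor.patch number.
function meetsMinimum(versionText, minimum = MINIMUM) {
  const match = versionText.match(/(\d+)\.(\d+)\.(\d+)/);
  if (!match) return false; // no recognizable version number
  const have = match.slice(1).map(Number);
  const need = minimum.split(".").map(Number);
  // The first part that differs (major, then minor, then patch) decides.
  for (let i = 0; i < need.length; i++) {
    if (have[i] !== need[i]) return have[i] > need[i];
  }
  return true; // exactly the minimum version
}

console.log(meetsMinimum("2.1.331")); // prints true
console.log(meetsMinimum("2.1.40")); // prints false
```

The parts are compared as numbers because a plain string comparison would rank 2.1.40 above 2.1.331.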
