Nov 30, 2026

Local code reviews in Claude Code now follow REVIEW.md

Local code reviews in Claude Code now follow the review instructions your team keeps in the root REVIEW.md on your repository's default branch.

Department: Engineering
[Image: Claude Code /code-review command beside a REVIEW.md file that caps Nits per review]

Local code reviews in Claude Code now apply the severity guidance, skipped paths, and extra checks your team wrote in the root REVIEW.md on your repository's default branch, so each review checks for what your team cares about. To start one, run /code-review in Claude Code.
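
Here is a minimal sketch of a REVIEW.md covering those three kinds of instruction, assuming the file holds free-form Markdown guidance. The headings, the Nit cap of five, the paths, and the checks are all hypothetical examples, not a required format.

```markdown
<!-- Hypothetical REVIEW.md: headings, paths, numbers, and checks are illustrative assumptions. -->
# Review instructions

## Severity guidance
<!-- Assumed cap; pick a number that suits your team. -->
- Report at most five Nits per review.
- Treat style-only feedback as a Nit.

## Skipped paths
<!-- Hypothetical paths for generated and third-party code. -->
- Skip files under `generated/`.
- Skip files under `vendor/`.

## Extra checks
<!-- Hypothetical team-specific rules. -->
- Flag new API endpoints that have no tests.
- Flag log statements that print user email addresses.
```

Since reviews follow the copy on the default branch, changes to REVIEW.md on a feature branch likely won't apply until they are merged.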

The command works on any plan that includes Claude Code. You'll need Claude Code 2.1.333 or later.
