Code Review is now generally available

Code Review leaves research preview for Team and Enterprise, with reviews about 3x faster and a review level that admins set per repository.

Department: Engineering
Account type: Team, Enterprise

[Image: Code Review settings for one repository, with the Review level menu open]

Code Review has left research preview and is now generally available to Claude Team and Enterprise organizations.

  • Faster: most reviews now finish in 6 to 10 minutes, down from about 20 in research preview.
  • Better findings: Code Review catches more of the bugs that matter, and each finding states the problem, what triggers it, and the fix in a few clear sentences.
  • Tunable: admins choose Quick, Standard (the default), or Deep for each repository.
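
For a rough sense of what those review times mean as a speedup, here is a minimal sketch that divides the preview time by each end of the new range. It assumes the approximate 20-minute preview figure is exact, and the speedup helper is a hypothetical name used only for illustration.

```python
# Assumption: the "about 20" minute preview time is treated as exactly 20.
PREVIEW_MINUTES = 20
FASTEST_MINUTES, SLOWEST_MINUTES = 6, 10  # range for most reviews today


def speedup(before_minutes: float, after_minutes: float) -> float:
    """Hypothetical helper: how many times faster the new duration is."""
    return before_minutes / after_minutes


low = speedup(PREVIEW_MINUTES, SLOWEST_MINUTES)   # 20 / 10
high = speedup(PREVIEW_MINUTES, FASTEST_MINUTES)  # 20 / 6
print(f"{low:.1f}x to {high:.1f}x")  # prints "2.0x to 3.3x"
```

Under that assumption, the 3x figure corresponds to reviews near the faster end of the range.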

To start, an admin enables Code Review in Claude Code settings, installs the GitHub App, and selects repositories. Eligible Claude Enterprise organizations can get at least $10,000 in Code Review credits by claiming them by January 15, 2027. Credits expire 30 days after you claim them. Terms apply.
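
Because the 30-day window starts when you claim, the claim date sets the expiry date. This minimal sketch estimates it, assuming the window counts calendar days and that January 15 itself is still a valid claim date; the offer terms decide the actual rules. The credit_expiry helper is a hypothetical name, not part of any Claude API.

```python
from datetime import date, timedelta

CLAIM_DEADLINE = date(2027, 1, 15)  # assumption: the deadline day is inclusive
CREDIT_WINDOW = timedelta(days=30)  # assumption: calendar days


def credit_expiry(claimed_on: date) -> date:
    """Hypothetical helper: estimate the expiry date for a given claim date."""
    if claimed_on > CLAIM_DEADLINE:
        raise ValueError("claim date is after the deadline")
    return claimed_on + CREDIT_WINDOW


# Claiming on the last allowed day gives the latest estimated expiry.
print(credit_expiry(CLAIM_DEADLINE))  # prints 2027-02-14
```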
