Code Review now has three review levels

Owners can now choose how thorough Code Review is: Quick, Standard, or Deep.

Department: Engineering
Account type: Team, Enterprise
[Image: Code Review admin settings with the Review level menu open: Quick, Standard (default), Deep]

Each level trades thoroughness against speed and cost. Quick is a lighter pass that runs the fastest and costs the least. Standard balances depth, speed, and cost. Deep is the most thorough pass, and it takes the longest and costs the most.

Standard is the default. You can choose a level for each repository in Code Review admin settings.
