Sep 2, 2026

Build shopping and merchant agents from a working blueprint

A blueprint for two kinds of agent: a shopping agent that acts for the customer and a merchant agent that acts for the store.

Department: Engineering
Account type: API
Build commerce agents with Claude

You can now build shopping and merchant agents from a working reference instead of starting from scratch. The blueprint covers a shopping agent that acts for the customer and a merchant agent that acts for the store. It includes a Claude Code plugin and runs on the Claude API, Amazon Bedrock, Google Cloud, and Microsoft Foundry.
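
One way to picture the split between the two agents is that each gets only the tools that fit the party it acts for. Here is a minimal sketch with a per-agent tool allowlist. It is not the blueprint's code and makes no model calls; the `Agent` class, the tool names, and the catalog prices are all hypothetical.

```python
from dataclasses import dataclass
from typing import Any, Callable

# Hypothetical data for illustration only; prices are in cents.
catalog: dict[str, int] = {"mug": 1200, "kettle": 4500}
cart: list[str] = []
staged: dict[str, int] = {}


# Hypothetical tools, not taken from the blueprint.
def get_price(item: str) -> int:
    return catalog[item]


def stage_price(item: str, cents: int) -> None:
    staged[item] = cents


def add_to_cart(item: str) -> None:
    if item not in catalog:
        raise KeyError(item)
    cart.append(item)


def cart_total() -> int:
    return sum(catalog[item] for item in cart)


# Host-side step: a person approves staged changes before they go live.
def approve_staged() -> None:
    catalog.update(staged)
    staged.clear()


@dataclass
class Agent:
    """Hypothetical wrapper: who the agent acts for and what it may call."""

    acts_for: str
    tools: dict[str, Callable[..., Any]]

    def call(self, tool: str, *args: Any) -> Any:
        # Reject any tool that is not on this agent's allowlist.
        if tool not in self.tools:
            raise PermissionError(f"agent for the {self.acts_for} cannot use {tool}")
        return self.tools[tool](*args)


# Both agents read prices, but only the merchant agent stages price
# changes and only the shopping agent touches the cart.
shopping_agent = Agent(
    "customer",
    {"get_price": get_price, "add_to_cart": add_to_cart, "cart_total": cart_total},
)
merchant_agent = Agent("store", {"get_price": get_price, "stage_price": stage_price})

merchant_agent.call("stage_price", "mug", 1000)
approve_staged()
shopping_agent.call("add_to_cart", "mug")
total = shopping_agent.call("cart_total")
print(total)  # prints 1000
```

Because the allowlist is checked in code, a request from the shopping agent to change a price raises an error no matter what triggered it.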

Retailers running shopping agents on Claude have seen carts up to 35% larger and shoppers 60% more likely to complete a purchase. A companion guide walks through the architecture, techniques for managing latency and cost, and how to evaluate an agent.
