Beta · Sep 14, 2026

Your app can now decide when a conversation gets summarized

Department: Engineering
Account type: API

Your application can now decide when a conversation gets summarized, instead of waiting until the conversation hits a limit. Send the top-level compaction parameter, and the API returns a signed compaction block that summarizes the messages you sent. On later requests, send that block first, in place of the messages it summarizes.
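
Here is a minimal sketch of those two request bodies, with no network calls. The top-level compaction field and the block-goes-first ordering come from this update. The helper names are hypothetical, the value of compaction is left to the caller because its schema isn't given here, and the block is wrapped in a message with the role in BLOCK_ROLE.

```python
from typing import Any

Message = dict[str, Any]

# The block is sent as the content of a message with this role.
BLOCK_ROLE = "assistant"


def build_compaction_request(
    model: str, max_tokens: int, messages: list[Message], compaction: Any
) -> dict[str, Any]:
    """Hypothetical helper: build a body that asks the API to summarize messages."""
    return {
        "model": model,
        "max_tokens": max_tokens,
        "messages": list(messages),
        # Top-level parameter; its schema is supplied by the caller.
        "compaction": compaction,
    }


def build_followup_request(
    model: str, max_tokens: int, block: dict[str, Any], new_messages: list[Message]
) -> dict[str, Any]:
    """Hypothetical helper: build a later body that starts from the summary."""
    # The block goes first and stands in for the messages it summarizes.
    summary = {"role": BLOCK_ROLE, "content": [block]}
    return {
        "model": model,
        "max_tokens": max_tokens,
        "messages": [summary, *new_messages],
    }
```

The sketch passes the block through untouched.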

The compaction request can run in the background, and you can keep recent turns word for word after the summary. On-demand compaction is in beta for select models on the Claude API; enable it with the compact-2026-09-04 header.
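
One way to combine background compaction with verbatim recent turns is sketched below. It runs the request on a worker thread in your own app, and the header value is sent under the anthropic-beta header name. The function names, keep_recent, and the compact callable (your code that sends the request and returns the block) are hypothetical.

```python
from concurrent.futures import Executor, Future, ThreadPoolExecutor
from typing import Any, Callable

Message = dict[str, Any]
Block = dict[str, Any]

# The beta value is sent under this header name.
BETA_HEADERS = {"anthropic-beta": "compact-2026-09-04"}
# The block is sent as the content of a message with this role.
BLOCK_ROLE = "assistant"


def start_compaction(
    pool: Executor,
    compact: Callable[[list[Message], dict[str, str]], Block],
    history: list[Message],
    keep_recent: int,
) -> tuple[Future, int]:
    """Hypothetical helper: compact all but the last keep_recent messages."""
    cut = len(history) - keep_recent
    if cut <= 0:
        raise ValueError("nothing old enough to compact")
    # Slicing copies the list, so later appends don't change what is summarized.
    return pool.submit(compact, history[:cut], BETA_HEADERS), cut


def apply_compaction(history: list[Message], future: Future, cut: int) -> list[Message]:
    """Hypothetical helper: replace the summarized prefix with the block."""
    block = future.result()  # Waits if the request is still running.
    # Everything from cut onward stays word for word, including newer turns.
    return [{"role": BLOCK_ROLE, "content": [block]}, *history[cut:]]


if __name__ == "__main__":
    def fake_compact(messages: list[Message], headers: dict[str, str]) -> Block:
        """Stand-in for the real API call; the returned shape is made up."""
        return {"summarized": len(messages)}

    roles = ("user", "assistant")
    history = [{"role": roles[i % 2], "content": f"turn {i}"} for i in range(6)]
    with ThreadPoolExecutor(max_workers=1) as pool:
        future, cut = start_compaction(pool, fake_compact, history, keep_recent=2)
        history.append({"role": "user", "content": "turn 6"})  # Arrives meanwhile.
        history = apply_compaction(history, future, cut)
    print(history)
```

Recording the cut index when the request starts means turns that arrive while it runs land after the summary instead of being dropped. This holds as long as the history is only appended to in the meantime.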
