Over 100 Claude Compliance API integrations

IT and security teams on Claude Enterprise and the Claude Platform can now send Claude data to over 100 security and compliance tools.

Account type: Enterprise, API

You can now send Claude data to over 100 security and compliance tools you already use. The tools cover data loss prevention (DLP), secure access service edge (SASE), data security, security information and event management (SIEM) and security operations, identity, eDiscovery, AI security posture management, and AI observability and telemetry.

On Claude Enterprise, once your organization's Primary Owner turns on the Claude Compliance API and you connect a tool, Claude can make conversation content and activity events available to that tool. The Claude Platform makes only activity events available.
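
The availability rules above can be sketched as a small function, which may help when working out what a connected tool could receive. This is a minimal sketch, not part of the Claude Compliance API: the names `Account` and `available_data` are hypothetical.

```python
from enum import Enum


class Account(Enum):
    """Hypothetical labels for the two account types."""
    ENTERPRISE = "Claude Enterprise"
    PLATFORM = "Claude Platform"


def available_data(account: Account) -> set:
    """Hypothetical helper: return the data types a tool could receive."""
    if account is Account.ENTERPRISE:
        # The Primary Owner must turn on the Compliance API first,
        # and a tool must be connected.
        return {"conversation content", "activity events"}

    # Claude Platform: activity events only.
    return {"activity events"}


print(sorted(available_data(Account.ENTERPRISE)))
print(sorted(available_data(Account.PLATFORM)))
```

In this sketch, conversation content appears only on the Claude Enterprise path, so a tool that needs to inspect conversations would not get that data from a Claude Platform account.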
