Beta · Sep 18, 2026

Compliance teams can now get transcripts of Claude in Chrome sessions

The Compliance API's local session endpoints now also return transcripts of Claude in Chrome sessions, in beta for Claude Enterprise organizations.

Product: Claude
Department: Security, Legal
Account type: Enterprise

The work people do with Claude in the browser can now be part of the same compliance review as their work in Cowork and Claude Code.

The Compliance API's local session endpoints return transcripts of Claude in Chrome sessions, in beta for Claude Enterprise organizations. To retrieve them, use your existing Compliance Access Key with the read:compliance_user_data scope.
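As a minimal sketch, a review script might authenticate with that key, fetch session records, and group them by product so browser sessions sit alongside Cowork and Claude Code sessions. This update does not give endpoint paths or response fields, so the URL is left as a parameter. Claude in Chrome sessions have the product_surface value claude_in_chrome; the other values in the sample records are placeholders, and the function names are the example's own.

```python
import json
import urllib.request
from collections import defaultdict


def build_request(endpoint_url, access_key):
    """Build (but do not send) an authenticated GET request.

    The key needs the read:compliance_user_data scope.
    """
    # Refuse to send a credential over an unencrypted connection.
    if not endpoint_url.startswith("https://"):
        raise ValueError("endpoint_url must use https")
    return urllib.request.Request(
        endpoint_url,
        headers={
            "x-api-key": access_key,
            "anthropic-version": "2026-10-21",
            "Accept": "application/json",
        },
        method="GET",
    )


def fetch_json(endpoint_url, access_key, opener=urllib.request.urlopen):
    """Send the request and decode the JSON body."""
    request = build_request(endpoint_url, access_key)
    with opener(request, timeout=30) as response:
        return json.load(response)


def group_by_product(sessions, field="product_surface"):
    """Group session records by their product_surface value."""
    groups = defaultdict(list)
    for session in sessions:
        # Keep records that lack the field instead of silently dropping them.
        groups[session.get(field, "unknown")].append(session)
    return dict(groups)


# Sample records, used so the example runs without a network call.
# Values in angle brackets are placeholders.
sample_sessions = [
    {"id": "a", "product_surface": "claude_in_chrome"},
    {"id": "b", "product_surface": "<Claude Code value>"},
    {"id": "c", "product_surface": "claude_in_chrome"},
    {"id": "d", "product_surface": "<Cowork value>"},
]
grouped = group_by_product(sample_sessions)
for product, records in sorted(grouped.items()):
    print(product, len(records))
```

Records without the expected field go into an "unknown" group, so a schema mismatch stays visible to reviewers rather than leaving sessions out of the review. Pagination and retries are omitted.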
