Beta · Nov 3, 2026

The Compliance API returns Claude Tag sessions

Transcripts of Claude Tag sessions started in Slack, with the key and scope you already use. In beta.

Surface: Slack
Department: Security, Legal
Account type: Enterprise

Work that people hand to Claude in Slack can be part of the same compliance review as their chats and Cowork sessions. In beta for Claude Enterprise organizations, the Compliance API's remote session endpoints return transcripts of Claude Tag sessions started in Slack, including sessions on a self-hosted runner pool.

Use your existing Compliance Access Key with the read:compliance_user_data scope. There is nothing else to turn on.
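A minimal sketch of what reusing the key could look like: it builds a request but does not send it. The endpoint URL and key are placeholders, build_session_list_request is a hypothetical helper, and both the GET method and the x-api-key header are assumptions, so check them against the Compliance API reference.

```python
from urllib.request import Request


def build_session_list_request(endpoint_url: str, access_key: str) -> Request:
    """Hypothetical helper: build (but do not send) a session list request."""
    # Assumption: the key travels in an "x-api-key" header on a GET request.
    # Assumption: the read:compliance_user_data scope is attached to the key
    # itself, so the request carries no separate scope parameter.
    return Request(endpoint_url, headers={"x-api-key": access_key}, method="GET")


# Placeholder values: neither the URL nor the key is real.
request = build_session_list_request(
    "https://example.invalid/remote-sessions",
    "placeholder-compliance-access-key",
)
print(request.get_method(), request.full_url)
```

Passing the URL in as an argument keeps the sketch independent of the real endpoint path.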

Sessions started by a mention belong to Claude's agent rather than a person, so a list filtered by user_ids[] leaves them out.
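The effect of that filter can be sketched with a small local model rather than a real API call. Session, its fields, list_sessions, and the sample records are all hypothetical. The sketch also assumes that an agent-owned session has no user ID and that an unfiltered list includes it.

```python
from dataclasses import dataclass
from typing import Iterable, List, Optional


@dataclass(frozen=True)
class Session:
    """Hypothetical record, not the API's response schema."""
    session_id: str
    # Assumption: None stands for a session owned by Claude's agent.
    user_id: Optional[str]


def list_sessions(
    sessions: Iterable[Session], user_ids: Optional[Iterable[str]] = None
) -> List[Session]:
    """Hypothetical local model of listing with an optional user_ids[] filter."""
    if user_ids is None:
        # Assumption: with no filter, every session is returned.
        return list(sessions)
    wanted = set(user_ids)
    # Agent-owned sessions match no person's ID, so the filter drops them.
    return [s for s in sessions if s.user_id in wanted]


# Made-up sample records.
sample = [
    Session("s1", user_id="user_a"),  # belongs to a person
    Session("s2", user_id=None),      # started by a mention
]

filtered = [s.session_id for s in list_sessions(sample, user_ids=["user_a"])]
unfiltered = [s.session_id for s in list_sessions(sample)]
print(filtered)    # ['s1']
print(unfiltered)  # ['s1', 's2']
```

Under these assumptions, a review that needs mention-started sessions would list without user_ids[], since even a filter naming every person would miss them.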

Earlier updates

Nov 3, 2026

Plugins auto-connect at Claude login

In beta, on eligible plans, plugins an admin sets up now connect automatically when members with a matching email log in to Claude, with no sign-in page or re-authorization. This works only if the plugin's MCP server accepts Claude as a trusted issuer.
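The conditions for auto-connect can be read as a single check, sketched here for illustration only. LoginContext, its fields, and auto_connects are hypothetical names, and the sketch assumes that all four conditions must hold. How a plan or an email is judged to qualify is left as a plain yes/no input.

```python
from dataclasses import dataclass


@dataclass(frozen=True)
class LoginContext:
    """Hypothetical summary of one member's login and one plugin."""
    admin_set_up_plugin: bool
    plan_is_eligible: bool
    email_matches: bool
    server_trusts_claude_as_issuer: bool


def auto_connects(ctx: LoginContext) -> bool:
    """Hypothetical check. Assumption: every condition is required."""
    return (
        ctx.admin_set_up_plugin
        and ctx.plan_is_eligible
        and ctx.email_matches
        and ctx.server_trusts_claude_as_issuer
    )


# All four conditions hold.
print(auto_connects(LoginContext(True, True, True, True)))   # True
# The MCP server does not accept Claude as a trusted issuer.
print(auto_connects(LoginContext(True, True, True, False)))  # False
```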

Nov 2, 2026
Oct 30, 2026