Beta · Aug 3, 2026

Compliance teams can now get transcripts of Cowork sessions started on web or mobile

Claude Enterprise organizations can retrieve transcripts of Cowork sessions started on web or mobile. In beta.

Product: Claude
Surface: Web, Mobile
Department: Security, Legal
Account type: Enterprise

Cowork sessions that start on claude.ai web or mobile are now available through the Compliance API, so you can include them in your audit process. Transcript retrieval is in beta for Claude Enterprise organizations.

GET /v1/compliance/apps/sessions/remote lists sessions, and GET /v1/compliance/apps/sessions/remote/{session_id}/messages returns the transcript for one session. Your existing Compliance Access Key works, as long as it has the read:compliance_user_data scope.
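
Here is a minimal sketch of calling both endpoints from Python. Only the two paths come from this update. The requests go to the Claude API host (https://api.anthropic.com), carry the access key in the x-api-key header, and send the required anthropic-version header. The helper names are hypothetical.

```python
import json
import urllib.parse
import urllib.request

BASE_URL = "https://api.anthropic.com"
AUTH_HEADER = "x-api-key"
API_VERSION = "2026-10-21"

SESSIONS_PATH = "/v1/compliance/apps/sessions/remote"


def build_request(path, access_key):
    """Hypothetical helper: build a GET request that carries the access key."""
    return urllib.request.Request(
        BASE_URL + path,
        headers={AUTH_HEADER: access_key, "anthropic-version": API_VERSION},
        method="GET",
    )


def list_sessions_request(access_key):
    """Hypothetical helper: request for the session list endpoint."""
    return build_request(SESSIONS_PATH, access_key)


def transcript_request(session_id, access_key):
    """Hypothetical helper: request for one session's transcript."""
    # Percent-encode the ID so it stays a single path segment.
    safe_id = urllib.parse.quote(session_id, safe="")
    return build_request(f"{SESSIONS_PATH}/{safe_id}/messages", access_key)


def fetch_json(request):
    """Hypothetical helper: send the request and parse the JSON body."""
    with urllib.request.urlopen(request, timeout=30) as response:
        return json.load(response)
```

To use it, call fetch_json(list_sessions_request(key)), pick a session ID from the result, then call fetch_json(transcript_request(session_id, key)). The sketch returns each parsed body as is and does not handle pagination, because this update does not describe response fields or query parameters.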
