Beta · Aug 11, 2026

Compliance teams can now get transcripts of sessions on people's own machines

The Compliance API now returns transcripts of Cowork and Claude Code sessions that run on your users' machines. In beta.

Surface: Desktop
Department: Security, Legal
Account type: Enterprise, API

Cowork and Claude Code sessions on users' machines can now be part of your audit process, with some exceptions. The Compliance API returns transcripts of those sessions, in beta for Enterprise organizations.

With your existing Compliance Access Key, you can list sessions across the organization, fetch one session's metadata, or pull its transcript.
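
One way an audit job might chain those three operations is sketched here. The Compliance API lists local sessions at GET /v1/compliance/apps/sessions/local, returns one session's metadata at /{session_id} under that path, and returns its transcript at /{session_id}/messages, so pass https://api.anthropic.com/v1/compliance/apps/sessions/local as sessions_url. Both function names are hypothetical.

```python
import json
import urllib.parse
import urllib.request


def http_get_json(url, headers):
    """Hypothetical helper: send a GET request and decode the JSON body."""
    request = urllib.request.Request(url, headers=headers)
    with urllib.request.urlopen(request, timeout=30) as response:
        return json.load(response)


def collect_transcripts(sessions_url, access_key, get_json=http_get_json):
    """Hypothetical helper: list sessions, then fetch metadata and transcript for each."""
    # Send the Compliance Access Key and the API version.
    headers = {"x-api-key": access_key, "anthropic-version": "2026-10-21"}

    # The listing holds one page of results in a "data" array.
    # Only one listing request is made; pagination is not handled.
    listing = get_json(sessions_url, headers)

    records = []
    for session in listing["data"]:
        # Percent-encode the ID so it is safe to use as a single path segment.
        session_id = urllib.parse.quote(session["id"], safe="")
        # The messages endpoint is paginated too; only its first page is fetched.
        session_url = f"{sessions_url}/{session_id}"
        records.append({
            "id": session["id"],
            "metadata": get_json(session_url, headers),
            "transcript": get_json(f"{session_url}/messages", headers),
        })
    return records
```

Passing get_json as a parameter lets you substitute a stub in tests, or your own HTTP client with retries, without changing the collection logic.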

Separately, Claude API responses carry an anthropic-workspace-id header naming the workspace the request resolved to.
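
A minimal sketch of reading that header, for example to confirm a request landed in the workspace you expected. Only the header name comes from this update; the function names and the sample workspace value are hypothetical.

```python
WORKSPACE_HEADER = "anthropic-workspace-id"


def resolved_workspace(headers):
    """Hypothetical helper: return the workspace header value, or None if absent."""
    # HTTP header names are case-insensitive, so compare them in lowercase.
    for name, value in headers.items():
        if name.lower() == WORKSPACE_HEADER:
            return value
    return None


def is_expected_workspace(headers, expected_id):
    """Hypothetical helper: True when the header value equals expected_id."""
    return resolved_workspace(headers) == expected_id


# Placeholder value: not a real workspace ID or ID format.
sample_headers = {"Anthropic-Workspace-Id": "example-workspace"}
print(is_expected_workspace(sample_headers, "example-workspace"))  # prints True
```

The helpers only need an object with an items() method, so a plain dict or the headers attribute of a urllib response both work.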
