Compliance API transcripts of Microsoft 365 sessions are now generally available

The Compliance API's local session endpoints are now generally available for Claude for Microsoft 365 sessions in Excel, PowerPoint, Word, and Outlook.

Product: Claude
Department: Security, Legal
Account type: Enterprise

The Compliance API's local session endpoints are now generally available for Claude for Microsoft 365 sessions in Excel, PowerPoint, Word, and Outlook. You can build retention and review workflows for these sessions alongside those for Cowork and Claude Code.

To look up a name from the ID on an activity, use a Compliance Access Key with the read:compliance_user_data scope.
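
A minimal sketch of how that lookup might fit into a review workflow follows. Only the read:compliance_user_data scope comes from this update. The actor object, its user_actor type and its user_id field come from the Compliance API's activity reference. The add_names helper, the name field, and the fetch_name callback are hypothetical stand-ins, not part of the Compliance API. The sketch assumes you supply fetch_name as a wrapper around the real request and that you already know which scopes your key was granted.

```python
from typing import Callable, Collection, Dict, Iterable, List

# Scope the Compliance Access Key needs for name lookups.
REQUIRED_SCOPE = "read:compliance_user_data"


def add_names(
    activities: Iterable[dict],
    key_scopes: Collection[str],
    fetch_name: Callable[[str], str],
) -> List[dict]:
    """Hypothetical helper: return copies of activities with a name attached.

    Assumption: fetch_name wraps the real API request and authenticates
    with the Compliance Access Key described by key_scopes.
    """
    # Fail before making any lookups if the key lacks the scope.
    if REQUIRED_SCOPE not in key_scopes:
        raise PermissionError(f"key is missing scope {REQUIRED_SCOPE}")

    names: Dict[str, str] = {}  # Cache so each ID is looked up only once.
    enriched: List[dict] = []
    for activity in activities:
        actor = activity["actor"]
        # Pass through other actor types, such as api_actor, without a name.
        if actor.get("type") != "user_actor":
            enriched.append({**activity})
            continue
        user_id = actor["user_id"]
        if user_id not in names:
            names[user_id] = fetch_name(user_id)
        # Copy the record so the original activity is left unmodified.
        enriched.append({**activity, "name": names[user_id]})
    return enriched
```

Caching by ID avoids repeated requests when the same ID appears on many activities, and copying each record leaves the retained originals unchanged.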
