Introducing integrations with 28 security and compliance tools

New Compliance API integrations let IT and security teams govern Claude like the rest of their stack.

Product: Claude
Account type: Enterprise, API

We're introducing 28 integrations, some in preview or coming soon, that connect Claude to the security and compliance tools your team already runs. They span categories such as data loss prevention (DLP), security information and event management (SIEM), identity, and eDiscovery.

All of them are built on the Claude Compliance API, which gives you programmatic access to two kinds of data: conversation content from Claude Enterprise (chats, uploaded files, and projects), and activity events across Claude Enterprise and the Claude Platform (logins, admin actions, and configuration changes).
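
To picture how those two kinds of data might map onto your tools, here is a minimal sketch that routes each record to a tool category. It does not call the Compliance API. The types (`ConversationContent`, `ActivityEvent`), their fields and values, the `destinations` function, and the routing rules are all hypothetical, and the actual schema and integrations may differ.

```python
from dataclasses import dataclass
from typing import List, Union


# Hypothetical type: conversation content from Claude Enterprise.
@dataclass(frozen=True)
class ConversationContent:
    kind: str  # assumed values: "chat", "file", "project"


# Hypothetical type: an activity event from either product.
@dataclass(frozen=True)
class ActivityEvent:
    kind: str    # assumed values: "login", "admin_action", "config_change"
    source: str  # assumed values: "enterprise", "platform"


def destinations(record: Union[ConversationContent, ActivityEvent]) -> List[str]:
    """Return the tool categories to notify (assumed routing policy)."""
    if isinstance(record, ConversationContent):
        # Content goes to tools that inspect or retain what users shared.
        return ["dlp", "ediscovery"]
    if record.kind == "login":
        # Logins go to both security monitoring and identity tools.
        return ["siem", "identity"]
    # All other activity events go to security monitoring only.
    return ["siem"]


print(destinations(ConversationContent("file")))         # ['dlp', 'ediscovery']
print(destinations(ActivityEvent("login", "platform")))  # ['siem', 'identity']
```

Keeping the two record types separate is one way to send conversation content only to the tools that need to read it, while activity events go to monitoring tools.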
