Compliance API is now self-serve

Admins of eligible standalone Claude API and Claude Platform on AWS organizations can now turn on the Compliance API in Claude Console.

Account type: API
[Image: Claude Console Compliance page with the Compliance API switch turned on by an admin]

If you're an admin of an eligible standalone Claude API or Claude Platform on AWS organization, you can now turn on the Compliance API yourself in Claude Console, without sending a request to your Anthropic account team. It's generally available. The change takes effect right away and also turns on audit logging.

To start, turn on the Compliance API from the Compliance page in Claude Console. Then, on the Claude API, create a new Admin API key, because only keys created after the Compliance API is on can read the Activity Feed. Reading chats, files, and projects requires a Claude Enterprise organization.
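If you want to check a key before relying on it, these rules can be sketched as a small local check. This is a minimal sketch that makes no API calls. The function name, its parameters, the resource labels, and the sample dates are all hypothetical, and it assumes you already know when the Compliance API was turned on and when the key was created.

```python
from datetime import datetime, timezone
from typing import List, Optional

# Hypothetical labels for illustration, not API identifiers.
ACTIVITY_FEED = "activity_feed"
ENTERPRISE_ONLY = {"chats", "files", "projects"}


def access_blockers(
    resource: str,
    enabled_at: Optional[datetime],
    key_created_at: datetime,
    is_enterprise: bool,
) -> List[str]:
    """Hypothetical helper: list the stated rules that would block a read."""
    blockers = []
    if enabled_at is None:
        # None stands for "the Compliance API has not been turned on".
        blockers.append("Compliance API is off")
    elif resource == ACTIVITY_FEED and key_created_at <= enabled_at:
        # Assumption: a key created at the exact same instant is not "after".
        blockers.append("key was created before the Compliance API was on")
    if resource in ENTERPRISE_ONLY and not is_enterprise:
        blockers.append("needs a Claude Enterprise organization")
    return blockers


# Made-up timestamps for the example.
enabled = datetime(2026, 8, 10, 9, 0, tzinfo=timezone.utc)
old_key = datetime(2026, 8, 1, 9, 0, tzinfo=timezone.utc)
new_key = datetime(2026, 8, 10, 9, 5, tzinfo=timezone.utc)

print(access_blockers(ACTIVITY_FEED, enabled, old_key, is_enterprise=False))
print(access_blockers(ACTIVITY_FEED, enabled, new_key, is_enterprise=False))
print(access_blockers("chats", enabled, new_key, is_enterprise=False))
```

In this example, the older key is blocked from the Activity Feed, the newer key is not, and neither key gets past the Enterprise requirement for chats. An empty list only means that none of these rules applies; other requirements may still exist.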
