Beta | Dec 9, 2026

Compliance API now shows Microsoft Purview sensitivity labels in beta

In beta, eligible Claude Enterprise organizations can now get the Microsoft Purview sensitivity labels of uploaded files through the Compliance API.

Product: Claude
Account type: Enterprise
[Image: Compliance API JSON with the purview_sensitivity_labels field highlighted, holding a label ID]

The Compliance API now shows the Microsoft Purview sensitivity labels of Word, Excel, PowerPoint, and PDF files that members upload to a chat or project. There's nothing to turn on, and because labels come from each uploaded file itself, there's nothing to set up in Purview.

For example, when someone adds a spreadsheet labeled Confidential to a project, the upload event for that spreadsheet in the Activity Feed can include that label's ID. The file metadata and chat messages endpoints can also return labels for files in chats.
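
Here's a minimal sketch of how you might turn the label IDs on upload events into readable names. Each entry in the labels list of purview_sensitivity_labels has a label_id, the label's GUID, and you maintain your own ID-to-name lookup. The sample events, label IDs, and labeled_uploads helper are all hypothetical.

```python
import json

# Hypothetical upload events, trimmed to the fields this sketch reads.
SAMPLE_EVENTS = json.loads("""
[
  {"purview_sensitivity_labels": {"labels": [{"label_id": "example-label-id-1"}]}},
  {},
  {"purview_sensitivity_labels": {"labels": [{"label_id": "example-label-id-2"}]}}
]
""")

# Hypothetical lookup you maintain yourself, mapping label IDs to names.
LABEL_NAMES = {"example-label-id-1": "Confidential"}


def labeled_uploads(events, label_names):
    """Hypothetical helper: return a label name per label ID."""
    results = []
    for event in events:
        # Treat a missing or null field as "no labels reported".
        field = event.get("purview_sensitivity_labels") or {}
        for entry in field.get("labels") or []:
            label_id = entry["label_id"]
            # Fall back to the raw ID when the lookup has no name for it.
            label = label_names.get(label_id, label_id)
            results.append(label)
    return results


for label in labeled_uploads(SAMPLE_EVENTS, LABEL_NAMES):
    print(label)
# Confidential
# example-label-id-2
```

Because an event can include a label ID but may not, the sketch skips events without the field instead of failing. It also keeps unrecognized IDs in the output, so a label missing from your lookup stays visible.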
