Compliance API session transcripts are now out of beta

The Compliance API session endpoints are now generally available for Cowork and Claude Code sessions.

Department: Security, Legal
Account type: Enterprise

The Compliance API session endpoints are now generally available for Cowork and Claude Code sessions, so audit and governance teams can build on them as a stable part of their process.

In beta for Enterprise organizations, the local session endpoints also return transcripts of Claude Science sessions and of Claude for Microsoft 365 sessions in Excel, PowerPoint, Word, and Outlook. To retrieve them, use your existing Compliance Access Key with the read:compliance_user_data scope.
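
A minimal sketch of how an audit job might prepare a session metadata request and keep generally available sources separate from beta ones. The scope name and the split between generally available and beta products come from this note. The URL and the product labels come from the Compliance API reference. The environment variable and all function names are hypothetical placeholders. The code builds the request but does not send it.

```python
import os
import urllib.request
from urllib.parse import quote

# Local session endpoint; GET with a session ID returns that session's metadata.
BASE_URL = "https://api.anthropic.com/v1/compliance/apps/sessions/local"

# Scope named in the release note.
REQUIRED_SCOPE = "read:compliance_user_data"

# product_surface values; the GA/beta grouping follows the release note.
GA_PRODUCTS = {"cowork", "claude_code"}
BETA_PRODUCTS = {
    "claude_science",
    "office_agents/excel",
    "office_agents/powerpoint",
    "office_agents/word",
    "office_agents/outlook",
}


def release_stage(product: str) -> str:
    """Return "ga" or "beta" for a known product label (hypothetical helper)."""
    if product in GA_PRODUCTS:
        return "ga"
    if product in BETA_PRODUCTS:
        return "beta"
    raise ValueError(f"unknown product: {product}")


def build_session_request(
    session_id: str, access_key: str, scopes: set[str]
) -> urllib.request.Request:
    """Build, but do not send, a GET request for one session (hypothetical helper)."""
    # The caller passes in the scopes its key was granted.
    if REQUIRED_SCOPE not in scopes:
        raise PermissionError(f"key is missing the {REQUIRED_SCOPE} scope")
    # Percent-encode the ID so it stays a single path segment.
    url = f"{BASE_URL}/{quote(session_id, safe='')}"
    # The key is passed in an x-api-key header.
    headers = {"x-api-key": access_key, "anthropic-version": "2026-10-21"}
    return urllib.request.Request(url, headers=headers, method="GET")


if __name__ == "__main__":
    # Hypothetical variable name; the fallback is a dummy value.
    key = os.environ.get("COMPLIANCE_ACCESS_KEY", "example-key")
    request = build_session_request("session-123", key, {REQUIRED_SCOPE})
    print(request.get_method(), request.full_url)
    print(release_stage("office_agents/excel"))  # prints "beta"
```

Tagging each session with its release stage lets a pipeline depend on Cowork and Claude Code data while handling the beta sources more defensively.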
