Beta · Sep 2, 2026

Background mode for computer use

In beta on Pro and Max plans, Claude can now use apps on your Mac in the background in Claude Cowork and Claude Code.

Surface: Desktop
Account type: Individual
[Image: Claude Desktop computer use settings with Background chosen over Full control]

In Claude Cowork and Claude Code, Claude can now use apps on your Mac in the background. It clicks, types, and opens apps while you keep working in another window.

Previously, computer use took over your screen, mouse, and keyboard. That mode is now called Full control mode. Background mode is for tasks that don't have a connector, such as working in an internal dashboard or a legacy portal.

Background mode is in beta on Pro and Max plans, in the Claude Desktop app on macOS. If you already use computer use on macOS 15 or later, you've been moved to Background mode. Otherwise, turn it on in Settings > General > Computer use.
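
These availability rules can be read as a short decision procedure. Here is a minimal sketch, assuming that plan, operating system, macOS version, and prior use of computer use are the only inputs that matter. The names (Setup, background_mode_status, the field names, and the returned strings) are hypothetical and are not part of any Claude API or setting.

```python
from dataclasses import dataclass

BETA_PLANS = {"pro", "max"}  # plans named in this update
AUTO_MOVE_MIN_MACOS = 15     # existing users on macOS 15 or later were moved over


@dataclass(frozen=True)
class Setup:
    """Hypothetical description of a Claude Desktop user's setup."""
    plan: str                        # e.g. "pro" or "max"
    desktop_os: str                  # e.g. "macos"
    os_major: int                    # major OS version, e.g. 15
    already_uses_computer_use: bool


def background_mode_status(setup: Setup) -> str:
    """Hypothetical helper: summarize what the rules mean for one setup."""
    # The beta covers Pro and Max plans in the Desktop app on macOS.
    if setup.plan not in BETA_PLANS or setup.desktop_os != "macos":
        return "not in beta"
    # Existing computer use users on macOS 15 or later were already moved.
    if setup.already_uses_computer_use and setup.os_major >= AUTO_MOVE_MIN_MACOS:
        return "already moved"
    # Assumption: "otherwise" covers every remaining Pro or Max user on macOS.
    return "turn on in Settings > General > Computer use"


print(background_mode_status(Setup("pro", "macos", 15, True)))
# already moved
print(background_mode_status(Setup("max", "macos", 15, False)))
# turn on in Settings > General > Computer use
```

The sketch takes "otherwise" literally, so setups on macOS versions before 15 also fall through to the Settings path. The update mentions macOS 15 only as the condition for being moved automatically.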
