Beta · Nov 20, 2026

Computer use in beta for Team and Enterprise

Computer use is rolling out gradually in beta to Team and Enterprise plans, and it stays off until an Owner or Primary Owner turns it on for the organization.

Product: Claude
Surface: Desktop
Department: IT and admins
Account type: Team, Enterprise

Team and Enterprise organizations can now turn on computer use, which lets Claude take screenshots and work in the apps each member approves in Claude Desktop on Mac or Windows. Computer use is in beta and rolling out gradually.

On these plans, computer use works in the new Claude experience, where "Chat and Cowork unified" is turned on. It doesn't work in tasks started with the separate "Cowork" option, and at launch it didn't work in Claude Code.

There's no sandbox between Claude and a member's apps, and what's on screen could lead Claude to take unintended actions. Through approved apps, Claude can open, change, or delete files outside connected folders. Folder limits and the Read only setting don't apply to those actions.

Computer use is off by default. Owners and Primary Owners can turn it on or off, or change the App access lists that block or allow apps. The lists have gaps. Turning computer use off or changing the lists can take about an hour or longer to take effect, and until then Claude keeps the access it had.

Computer use isn't available to some organizations, including those with the HIPAA-ready configuration, Zero Data Retention for Claude Code, customer-managed encryption keys, or FERPA or K-12 settings.

Update, December 10: Computer use now also works in Claude Code, in the Code tab of Claude Desktop on Mac and Windows and in the terminal on Mac. See the Help Center for more details.
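
The availability conditions above, including the December 10 update, can be collected into one check. This is a rough sketch with hypothetical names and labels, not a real Claude API or setting keys. Because the rollout is gradual and the list of excluded configurations isn't exhaustive, a True result only means computer use isn't ruled out by the conditions listed here.

```python
# All identifiers and string labels below are hypothetical.
ELIGIBLE_PLANS = {"team", "enterprise"}

# Configurations named as excluded; the real list may include others.
EXCLUDED_CONFIGS = {
    "hipaa_ready",
    "zero_data_retention_claude_code",
    "customer_managed_keys",
    "ferpa",
    "k12",
}

# (surface, operating system) pairs where computer use works.
# The separate "Cowork" option is intentionally absent.
SUPPORTED_SURFACES = {
    ("chat_cowork_unified", "mac"),
    ("chat_cowork_unified", "windows"),
    ("desktop_code_tab", "mac"),      # added December 10
    ("desktop_code_tab", "windows"),  # added December 10
    ("terminal", "mac"),              # added December 10
}


def not_ruled_out(plan, org_configs, enabled_by_owner, surface, os_name):
    """Return True if none of the listed conditions blocks computer use."""
    return (
        plan in ELIGIBLE_PLANS
        and enabled_by_owner
        and EXCLUDED_CONFIGS.isdisjoint(org_configs)
        and (surface, os_name) in SUPPORTED_SURFACES
    )


print(not_ruled_out("team", set(), True, "terminal", "mac"))      # True
print(not_ruled_out("team", set(), True, "terminal", "windows"))  # False
```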
