Computer use tool is now generally available

The computer use tool is now out of beta, with a new toolset version.

Department: Engineering
Account type: API

The computer use tool is now out of beta as computer_toolset_20260801. Batch actions let a click, a typing action, and a screenshot come back in one turn, so your agent makes fewer round trips for the same work. Zoom is on by default, and you can configure each member of the toolset through configs.
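
To see where the round-trip saving comes from, here is a minimal sketch of a client-side loop that runs several actions from one turn in order. It makes no API calls. The Action class, run_turn, the stub handlers, the result fields, and the stop-on-first-failure policy are all hypothetical names and assumptions for illustration, not the toolset's actual schema or behavior.

```python
from dataclasses import dataclass, field


@dataclass
class Action:
    """Hypothetical action shape; the real schema may differ."""
    kind: str
    args: dict = field(default_factory=dict)


def run_turn(actions, handlers):
    """Run one turn's actions in order and collect one result per action run."""
    results = []
    for action in actions:
        try:
            output = handlers[action.kind](**action.args)
        except Exception as exc:
            # Assumption: stop at the first failure, since later actions
            # usually depend on the screen state left by earlier ones.
            results.append({"kind": action.kind, "ok": False, "error": str(exc)})
            break
        results.append({"kind": action.kind, "ok": True, "output": output})
    return results


# Hypothetical stub handlers standing in for real mouse, keyboard, and screen code.
handlers = {
    "click": lambda x, y: f"clicked {x},{y}",
    "type": lambda text: f"typed {text}",
    "screenshot": lambda: "<image>",
}

actions = [
    Action("click", {"x": 120, "y": 48}),
    Action("type", {"text": "hello"}),
    Action("screenshot"),
]

# One action per turn versus all three actions in a single turn.
unbatched = [run_turn([action], handlers) for action in actions]
batched = [run_turn(actions, handlers)]
print(len(unbatched), len(batched))  # prints: 3 1
```

The same three actions run in both cases; only the number of turns changes, from three to one.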

Earlier beta versions remain available for existing integrations, but upgrading to the new toolset changes both the request shape and tool handling. On the Claude API, the new toolset is supported with Claude Fable 5, Claude Mythos 5, Claude Opus 5, Claude Sonnet 5, and Claude Opus 4.8.
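
Because upgrading is not a drop-in change, one option is to gate it behind an explicit opt-in plus a model check. The sketch below assumes a hypothetical select_toolset helper and a hypothetical placeholder for your existing beta version, and it uses the model display names from this announcement, which are not API model IDs.

```python
NEW_TOOLSET = "computer_toolset_20260801"

# Display names from the announcement; map these to API model IDs yourself.
SUPPORTED_MODELS = frozenset({
    "Claude Fable 5",
    "Claude Mythos 5",
    "Claude Opus 5",
    "Claude Sonnet 5",
    "Claude Opus 4.8",
})


def select_toolset(model, current_version, migrated):
    """Hypothetical helper: pick the tool version an integration should use.

    `migrated` means the caller's request building and tool handling have
    already been updated for the new toolset.
    """
    if migrated and model in SUPPORTED_MODELS:
        return NEW_TOOLSET
    # Otherwise stay on the beta version the integration already uses.
    return current_version


# "existing-beta-version" is a hypothetical placeholder, not a real identifier.
print(select_toolset("Claude Opus 5", "existing-beta-version", migrated=True))
# prints: computer_toolset_20260801
print(select_toolset("Claude Opus 5", "existing-beta-version", migrated=False))
# prints: existing-beta-version
```

The separate migrated flag keeps a model change from silently switching an integration to a request shape its code does not yet handle.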
