Beta | Dec 4, 2026

Computer use in Claude Code is now in beta on Team and Enterprise

In Claude Code, you can now direct Claude to click and type in desktop apps you approve, in a beta rolling out on Team and Enterprise plans.

Surface: Desktop, CLI
Department: IT and admins
Account type: Team, Enterprise

On Team and Enterprise plans, computer use in Claude Code now lets you direct Claude to click and type in desktop apps you approve. It works from the Code tab in Claude Desktop on Mac and Windows, or from the terminal on Mac.

Computer use is in beta and rolling out gradually to eligible Team and Enterprise organizations. It's off by default; your organization's Owners and Primary Owners can turn it on in Organization settings > Capabilities. If computer use is already on for your organization, you don't need to turn on anything else for Claude Code.
