You can now connect more than one Gmail, Google Calendar, or Google Drive account, so you can search all your inboxes or find a time that works across your calendars in a single chat.
To start, open Gmail, Google Calendar, or Google Drive in Customize and choose Add another account. Multiple accounts work on claude.ai, the desktop app, and the iOS and Android apps.
Multiple accounts are in beta on Free, Pro, and Max plans.
The Rust SDK for the Claude API is now available in public beta, so you can build with Claude in Rust using typed requests and responses.
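
As a rough illustration of what typed requests and responses offer, here is a minimal sketch using the Rust SDK (the `anthropic` crate) and the Tokio runtime. It sends one request to the Claude API.

```rust
use anthropic::{
    Client,
    types::messages::{ContentBlock, MessageCreateParams, MessageParam, Model},
};

#[tokio::main]
async fn main() -> anthropic::Result<()> {
    let client = Client::from_env()?;

    // The request is a typed value, built with chained calls.
    let params = MessageCreateParams::builder()
        .model(Model::ClaudeOpus5_6)
        .max_tokens(1024)
        .messages([MessageParam::user("Hello, Claude")])
        .build();
    let message = client.messages().create(params).await?;

    // A response holds a list of blocks of different kinds.
    for block in &message.content {
        match block {
            ContentBlock::Text(block) => println!("[text] {}", block.text),
            ContentBlock::ToolUse(block) => println!("[tool_use] {}", block.name.as_str()),
            _ => {}
        }
    }
    Ok(())
}
```

Because each block is a ContentBlock variant, the match handles text and tool-use blocks by type, and the wildcard arm skips the other kinds. A misspelled variant or field causes a compile error, which raw JSON handling would only reveal at run time.
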
Claude for PowerPoint now builds several slides at once, so you can get a full deck back sooner.
Claude Enterprise admins can now review the security controls for Claude in Excel, Word, PowerPoint, and Outlook in the security center.
MCP tunnels are now generally available on Claude Enterprise, so you can connect Claude to Model Context Protocol (MCP) servers inside your private network.
Claude for Word now lists its edits to a counterparty's markup as tracked changes in one place, so you can accept or reject each one.
In Claude Desktop on third-party (3P), you can now send files to managed Model Context Protocol (MCP) servers that use HTTP and save the files they return.
Design and Slides, which let you create designs and slide decks with Claude, are now generally available in Claude Desktop on third-party (3P).
You can now have a voice conversation with Claude in Claude Code on web and desktop, in beta on Pro, Max, Ultra, and Team plans.
