Beta · Jun 8, 2026

See how your connector performs across Claude

Published connectors get a dashboard for adoption, errors, and latency, and you can submit connectors to the directory in-app.

Product: Claude
Feature: Plugins
Department: Engineering
Account type: Team, Enterprise
[Image: Connector Metrics panel showing active users, error rate, and latency by Claude product]

If you publish a connector in the directory, you now get a dashboard that shows how it performs across Claude products:

  • Adoption: active users, total tool calls, and directory rank over time.
  • Health: a health score, error rates, and latency, with per-tool error breakdowns.
  • Usage by product: tool calls in Claude, Claude Code, Cowork, and more.
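
As a rough illustration of what these numbers measure, here is a minimal sketch that derives similar metrics from a list of tool calls. The ToolCall record, its fields, the summarize helper, and the formulas (distinct users, errors divided by calls, median latency) are all hypothetical assumptions, not the dashboard's actual definitions. The health score and directory rank are left out because their formulas aren't described here.

```python
from collections import Counter
from dataclasses import dataclass
from statistics import median


@dataclass(frozen=True)
class ToolCall:
    """Hypothetical record of one tool call (not a Claude API type)."""
    user: str
    tool: str
    product: str
    latency_ms: float
    ok: bool


def summarize(calls):
    """Aggregate calls using assumed metric definitions."""
    if not calls:
        raise ValueError("no tool calls to summarize")
    calls_per_tool = Counter(c.tool for c in calls)
    errors_per_tool = Counter(c.tool for c in calls if not c.ok)
    return {
        # Adoption: assumes "active" means at least one call in the list.
        "active_users": len({c.user for c in calls}),
        "total_calls": len(calls),
        # Health: assumes error rate is failed calls over all calls.
        "error_rate": sum(errors_per_tool.values()) / len(calls),
        "median_latency_ms": median(c.latency_ms for c in calls),
        # Counter returns 0 for tools that never failed.
        "error_rate_by_tool": {
            tool: errors_per_tool[tool] / count
            for tool, count in calls_per_tool.items()
        },
        # Usage by product: number of calls from each product.
        "calls_by_product": dict(Counter(c.product for c in calls)),
    }


# Made-up sample data, for illustration only.
sample = [
    ToolCall("u1", "search", "Claude", 120.0, True),
    ToolCall("u2", "search", "Claude Code", 80.0, True),
    ToolCall("u1", "fetch", "Cowork", 300.0, False),
    ToolCall("u3", "fetch", "Claude", 200.0, True),
]
print(summarize(sample))
```

In the sample data, the overall error rate is 25%, but every failure comes from the fetch tool. That kind of concentration is what a per-tool breakdown can reveal.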

You can also submit connectors to the directory from inside Claude. The dashboard is in public beta, on the Submissions page. You need Admin or Owner access on a Team or Enterprise plan, and Enterprise Owners can delegate access with a custom role.
