Claude Console gets new navigation

The Claude Console sidebar now groups pages into sections, with search, docs, and your credit balance in a new top bar.

Department: Engineering
Account type: API
[Image: New Claude Console sidebar with the Messages panel open and Playground selected]

Claude Console pages are now grouped into sidebar sections, such as Messages and Agents, instead of appearing in one long scrolling list. Each section opens its own short menu, and some sections have a new overview page. A few pages have been renamed or merged.

The new navigation is live for every Claude Console organization, both self-serve and sales-managed, so there is nothing to turn on. Open the Claude Console to see it.
