You can now create personal and service account keys in the Console

Account type: API
[Image: Claude Console API keys page with a service account key and a personal key]

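You can now create personal keys and service account keys in the Claude Console. A personal key acts as you and a service account key acts as its service account, each with the same permissions as that account. Because every key is tied to an account, admins can track usage per account. A personal key stops working when you leave the organization, and a service account key stops working when its service account is archived.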
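
The ownership rules above can be pictured with a minimal sketch. It is a toy model, not how the Console is implemented: `Account`, `ApiKey`, `authorize`, the `active` flag, and the permission and account names are all hypothetical.

```python
from collections import Counter
from dataclasses import dataclass


@dataclass
class Account:
    """Hypothetical model of a user or a service account."""
    name: str
    permissions: frozenset
    active: bool = True  # False once the user leaves or the service account is archived


@dataclass
class ApiKey:
    """Hypothetical key: it holds no permissions of its own, only an owner."""
    label: str
    owner: Account


def authorize(key: ApiKey, permission: str, usage: Counter) -> bool:
    """Allow a call only if the owner is active and holds the permission."""
    if not key.owner.active or permission not in key.owner.permissions:
        return False
    usage[key.owner.name] += 1  # usage is tracked per account
    return True


usage = Counter()
ci_bot = Account("ci-bot", frozenset({"messages"}))  # hypothetical service account
key = ApiKey("deploy", ci_bot)

before = authorize(key, "messages", usage)  # True
ci_bot.active = False                       # archive the service account
after = authorize(key, "messages", usage)   # False
```

In this sketch the key only points at its owner, so deactivating the account disables every key it owns without touching the keys themselves.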

A key can either be scoped to a single workspace or work on admin endpoints and across every workspace its account can reach. Workspace API keys remain supported as a legacy option.
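
The two scoping options can be sketched roughly as follows. All names here (`ScopedKey`, `can_use_workspace`, `can_use_admin_endpoints`, and the workspace names) are hypothetical. The sketch also assumes that a workspace-scoped key cannot call admin endpoints and that admin access still requires the account itself to have it.

```python
from dataclasses import dataclass
from typing import Optional


@dataclass(frozen=True)
class ScopedKey:
    """Hypothetical model of a personal or service account key."""
    account_workspaces: frozenset    # workspaces the owning account can reach
    account_is_admin: bool           # whether the owning account has admin access
    workspace: Optional[str] = None  # None means not scoped to one workspace


def can_use_workspace(key: ScopedKey, workspace: str) -> bool:
    """A key never reaches further than its account does."""
    if workspace not in key.account_workspaces:
        return False
    return key.workspace is None or key.workspace == workspace


def can_use_admin_endpoints(key: ScopedKey) -> bool:
    # Assumption: only unscoped keys of accounts with admin access qualify.
    return key.workspace is None and key.account_is_admin


reachable = frozenset({"staging", "production"})  # hypothetical workspaces
scoped = ScopedKey(reachable, account_is_admin=True, workspace="staging")
unscoped = ScopedKey(reachable, account_is_admin=True)

print(can_use_workspace(scoped, "production"))    # False
print(can_use_workspace(unscoped, "production"))  # True
print(can_use_admin_endpoints(scoped))            # False
print(can_use_admin_endpoints(unscoped))          # True
```

Under these assumptions, scoping only narrows what the account can already do, so a workspace-scoped key is the smaller grant when a job needs just one workspace.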
