Control mobile app access for your organization

Owners on Team and Enterprise plans can restrict or block access to their organization from the Claude mobile apps.

Product: Claude
Surface: Mobile
Department: IT and admins

[Image: Organization settings with the Mobile app restriction menu set to Block unmanaged apps]

Owners on Team and Enterprise plans can now control whether members can reach their organization from the Claude mobile apps. The Mobile app restriction setting has three options: No restriction; Block unmanaged apps, which allows only Claude for Intune (iOS, on Enterprise plans that have set it up); and Block all mobile apps. On Enterprise plans, you can also set the restriction for each custom role.
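
The three options can be sketched as a small decision function. This is a minimal illustration, not Claude's implementation or API: the names `Restriction`, `MobileApp`, `setting_allows`, and `intune_set_up` are hypothetical. It assumes the restriction that applies to a member (organization-wide or from a custom role) has already been determined and is passed in.

```python
from enum import Enum


# All names here are hypothetical and only illustrate the three options.
class Restriction(Enum):
    NONE = "No restriction"
    BLOCK_UNMANAGED = "Block unmanaged apps"
    BLOCK_ALL = "Block all mobile apps"


class MobileApp(Enum):
    STANDARD = "Claude mobile app"
    INTUNE_IOS = "Claude for Intune (iOS)"


def setting_allows(restriction: Restriction, app: MobileApp, intune_set_up: bool) -> bool:
    """Return True if this setting lets the given mobile app through.

    Assumption: `restriction` is already the one that applies to the member.
    `intune_set_up` is True only for an Enterprise plan that has set up Intune.
    """
    if restriction is Restriction.NONE:
        return True  # The setting blocks nothing.
    if restriction is Restriction.BLOCK_UNMANAGED:
        # Only Claude for Intune passes, and only once it has been set up.
        return app is MobileApp.INTUNE_IOS and intune_set_up
    return False  # Block all mobile apps.


# Print the outcome for every option and app, with Intune set up.
for option in Restriction:
    for app in MobileApp:
        print(option.value, "|", app.value, "|", setting_allows(option, app, True))
```

Read this way, choosing Block unmanaged apps without Claude for Intune set up would leave no mobile app allowed, the same outcome as Block all mobile apps.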

Organizations start at No restriction by default. The exception is organizations that enable HIPAA for the first time on or after December 2, which start at Block all mobile apps. The setting doesn't affect Claude Desktop or Claude on the web (including in a phone's browser), and push notifications may still arrive.
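
The starting value depends only on when HIPAA was first enabled. Here is a minimal sketch of that rule, not Claude's implementation: the function `initial_restriction` and its parameters are hypothetical, and the year 2026 on the December 2 cutoff is an assumption.

```python
from datetime import date
from typing import Optional


# Hypothetical helper that illustrates the default rule.
def initial_restriction(hipaa_first_enabled: Optional[date], cutoff: date) -> str:
    """Return the option an organization starts at.

    `hipaa_first_enabled` is None if HIPAA has never been enabled.
    """
    # The cutoff day itself counts, so the comparison is inclusive.
    if hipaa_first_enabled is not None and hipaa_first_enabled >= cutoff:
        return "Block all mobile apps"
    return "No restriction"


CUTOFF = date(2026, 12, 2)  # Assumption: the year is 2026.

print(initial_restriction(None, CUTOFF))               # No restriction
print(initial_restriction(date(2026, 12, 1), CUTOFF))  # No restriction
print(initial_restriction(date(2026, 12, 2), CUTOFF))  # Block all mobile apps
```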
