Claude Cowork and chat are now one Claude

Everything Cowork does is rolling out to any conversation, starting on Pro, Max, and Ultra plans.

Product: Claude
Account type: Individual
[Image: A Claude sidebar tooltip reads "Chat and Cowork unified" beside a chat where Claude made a slide deck.]

Everything Cowork does is now available from any conversation. Ask a quick question or hand Claude a bigger task, like a report, a spreadsheet, or a presentation, without choosing a mode first. Your chats, Cowork tasks, projects, connectors, and skills carry over, and there's nothing to turn on.

The update is rolling out to Pro, Max, and Ultra plans on web, desktop, and mobile over the coming weeks. Team and Free plans will follow, and Enterprise admins will hear from us at least 30 days before anything changes for their organization.
