Claude Cowork now makes standard artifacts

Artifacts you make in Claude Cowork now work like any other artifact in Claude, and they're generally available.

Product: Claude
Feature: Artifacts
[Image: Cowork sidebar beside a turn that made a standard artifact, "Return label request"]

Claude Cowork now makes the same standard artifacts you get elsewhere in Claude, which first launched in Claude Code.

Live artifacts made before August 19 stay in the Artifacts view and keep working. Organizations with customer-managed encryption keys, zero data retention, or a HIPAA-ready configuration continue to use live artifacts rather than standard artifacts.
