Claude gets its own browser in Cowork

Cowork now has a built-in browser, so Claude can check pages and fill forms without borrowing your Chrome browser.

Product: Claude
Surface: Desktop

Cowork now has its own browser, so Claude can handle the web part of a task without borrowing your Chrome browser.

When a task needs a website, a browser opens in the side panel and Claude navigates, reads, clicks, and types, whether the job is filling in a form or pulling numbers from a dashboard. Your sign-ins are shared across Cowork sessions, so you only log in once.

The browser is in the desktop app and is rolling out to Pro, Max, Ultra, and Team plans. On Enterprise, admins turn it on for their organization. Pick which browser Claude uses under Settings > Cowork in the desktop app.
