Beta · Nov 2, 2026

Claude Cowork now supports EDR sensors

In beta, admins can now run their EDR sensor inside the virtual machine where Claude Cowork runs code on the user's computer.

Product: Claude
Surface: Desktop
Account type: Team, Enterprise, API

You can now run your endpoint detection and response (EDR) sensor inside the virtual machine where Claude Cowork runs code. The computer's own sensor can't see into that virtual machine. The sensor inside the virtual machine reports the activity it detects to the tools your security team already uses, but it doesn't block that activity.

The beta covers local Cowork sessions in Claude Desktop on macOS and Windows. It is available on Team and Enterprise plans and through Amazon Bedrock, Google Cloud, or Microsoft Foundry. Nothing is installed until IT deploys a supported vendor's sensor through mobile device management (MDM).
