Beta · Jul 7, 2026

Claude Cowork is now available on web and mobile

Cowork sessions now run remotely, in beta, so work continues when you close your laptop. Max plans get access first.

Product: Claude
Surface: Web, Mobile
Account type: Individual
Image: Claude.ai in a browser set to Cowork, beside a phone showing the Cowork task list

Claude Cowork now runs on web and mobile as well as desktop. Sessions run remotely, in beta. Each session and its files are saved to your Claude account, so you can pick them up on any device.

Close your laptop and the work carries on. Scheduled tasks run even when none of your devices is online.

Chat and Cowork now share a home too: your projects and artifacts from both are in one place.

We're rolling this out over several weeks, starting with the Max plan. More plans will follow.
