New connectors for Blender, Adobe, Ableton, and other creative tools

Claude now works alongside Ableton, Adobe, Affinity, Autodesk Fusion, Blender, Resolume, SketchUp, and Splice.

Product: Claude
Feature: Plugins
Department: Design
[Image: Claude's connector directory with Blender connected and Adobe ready to add]

You can now connect Claude to the software you already make things in. The new connectors cover Ableton, Adobe for creativity, Affinity by Canva, Autodesk Fusion, Blender, Resolume Arena and Wire, SketchUp, and Splice.

What each connector does depends on the tool. For example:

  • Blender: use natural language to work with its Python API and documentation, through a connector built by the Blender developers.
  • Adobe for creativity: access more than 50 tools across Creative Cloud apps, including Photoshop, Premiere, and Express.
  • Autodesk Fusion: create and modify 3D models in conversation (requires a Fusion subscription).
  • Splice: search its catalog of royalty-free samples without leaving Claude.

Earlier updates

Apr 23, 2026