Grant admin permissions without making someone an Owner

Custom roles on Enterprise plans can now give members access to specific admin areas, like billing or privacy.

Product: Claude
Department: IT and admins
Account type: Enterprise
[Image: A custom role's Admin permissions tab, with Billing set to "Can view" and Analytics set to "No access"]

You can now give someone access to an admin area such as billing or privacy without making them an Owner.

Custom roles on Enterprise plans include admin permissions for specific administrative areas, so fewer people need the keys to everything, and work doesn't have to wait on the few who hold them. Edit roles in Organization settings > Roles.