Control connector access with custom roles

Enterprise admins can decide which connectors, and which tools on each connector, each custom role can use.

Product: Claude
Department: IT and admins
Account type: Enterprise

[Image: A custom role's Connectors tab with Asana tools set to allowed or blocked]

You can now roll out a connector to the team that needs it, and limit it to the tools you're comfortable with.

Custom roles on Enterprise plans cover connectors. In Organization settings > Roles, you choose which connectors are available to each role and which individual tools on those connectors its members can use.
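
One way to picture these settings is as a two-level check: first the connector, then the tool. The following is a minimal sketch of that idea, not Claude's implementation or API. The CustomRole class, the can_use method, the role name, and the Asana tool names are all hypothetical.

```python
from dataclasses import dataclass, field


@dataclass
class CustomRole:
    """Hypothetical model of one role's connector settings."""

    name: str
    # Maps connector name -> {tool name -> True if allowed, False if blocked}.
    connectors: dict[str, dict[str, bool]] = field(default_factory=dict)

    def can_use(self, connector: str, tool: str) -> bool:
        tools = self.connectors.get(connector)
        if tools is None:
            # Level 1: the connector is not available to this role.
            return False
        # Level 2: the tool must be allowed.
        return tools[tool]


# Hypothetical role and tool names, for illustration only.
project_managers = CustomRole(
    name="Project managers",
    connectors={"Asana": {"search_tasks": True, "delete_task": False}},
)
# A role that has not been given any connectors.
contractors = CustomRole(name="Contractors")

print(project_managers.can_use("Asana", "search_tasks"))  # True
print(project_managers.can_use("Asana", "delete_task"))   # False
print(contractors.can_use("Asana", "search_tasks"))       # False
```

In this sketch, giving a role a connector doesn't grant all of its tools, so one team can get Asana with only the tools you allow while another role doesn't get it at all.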
