Beta · Oct 20, 2026

Give a custom role an Owner's admin permissions

Owner access gives full admin permissions while the role still governs models, connectors, and features. In beta.

Product: Claude
Department: IT and admins
Account type: Enterprise

[Image: A custom role's Admin permissions tab with Owner access set to Can manage]

You can now give someone an Owner's admin permissions and still govern which models, connectors, and features they use. Custom roles don't apply to Owners, so until now you had to choose one or the other.

Turn on Owner access on a role's Permissions tab in Organization settings > Roles. People in that role's groups then get full admin access, still subject to the role's other limits.

Owner access is in beta on Claude Enterprise and doesn't cover what only the Primary Owner can do. It applies only to members whose role is set to Custom, so add an existing Owner to the group before you change their role; that way the group's Owner access is already in place when the change takes effect.
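
These rules can be sketched as a toy model that shows why the order matters. It is an illustration, not a Claude API: every class, function, and model name is hypothetical.

```python
from dataclasses import dataclass
from typing import Optional


@dataclass
class CustomRole:  # hypothetical
    owner_access: bool
    models: set


@dataclass
class Member:  # hypothetical
    role: str  # "Primary Owner", "Owner", or "Custom"
    # The custom role of the group this member has joined, if any.
    group_role: Optional[CustomRole] = None


def has_full_admin(member: Member) -> bool:
    """Full admin access, ignoring actions only the Primary Owner can take."""
    if member.role in ("Primary Owner", "Owner"):
        return True
    # Owner access gives a Custom member in the role's groups full admin access.
    return member.group_role is not None and member.group_role.owner_access


def allowed_models(member: Member) -> Optional[set]:
    """Owners skip custom roles; Custom members get their role's models."""
    if member.role != "Custom" or member.group_role is None:
        return None  # no custom role to read models from
    return set(member.group_role.models)


# Hypothetical model name, for illustration only.
limited_admin = CustomRole(owner_access=True, models={"model-a"})

# Recommended order: join the group first, then change the role.
safe = Member(role="Owner")
safe.group_role = limited_admin
safe.role = "Custom"
print(has_full_admin(safe), allowed_models(safe))  # True {'model-a'}

# Reversed order: the role changes while the member has no group yet.
gap = Member(role="Owner")
gap.role = "Custom"
print(has_full_admin(gap))  # False
```

In this model, the reversed order leaves the member without full admin access until someone adds them to the group.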

Anyone who manages Identity & Access can turn on Owner access, including for their own role, so grant that permission only to people you trust with it.
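
One way to review that risk is to list the roles that could grant themselves Owner access. This is a minimal sketch, assuming you have written your roles down by hand; the role names, field names, and helper function are hypothetical and do not come from a Claude export or API.

```python
# Hypothetical, hand-written role inventory.
roles = [
    {"name": "Helpdesk", "manages_identity": True, "owner_access": False},
    {"name": "Platform admins", "manages_identity": True, "owner_access": True},
    {"name": "Analysts", "manages_identity": False, "owner_access": False},
]


def can_self_grant(role_list: list) -> list:
    """Names of roles that lack Owner access but could turn it on (hypothetical helper)."""
    return [
        role["name"]
        for role in role_list
        if role["manages_identity"] and not role["owner_access"]
    ]


print(can_self_grant(roles))  # ['Helpdesk']
```

A role on that list is one setting away from full admin access, so it is worth reviewing as if it already had it.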
