Customer-managed encryption keys for Claude Enterprise

Eligible Claude Enterprise organizations can now encrypt certain new Claude data at rest with a key they hold in their own cloud account.

Account type: Enterprise

[Image: Data and privacy settings showing an AWS encryption key, "Marchfell primary key", marked Connected]

Eligible Claude Enterprise organizations can now encrypt certain new Claude data at rest, such as chats, projects, and files, with a key in their own cloud account instead of a key Anthropic manages. You can revoke the key; the CMEK docs explain what revocation covers.

Customer-managed encryption keys (CMEK) are generally available on claude.ai and in Claude Code in the terminal. Ask your Anthropic account team for access. Once Anthropic enables CMEK, your Owner or Primary Owner connects a key. Only content stored after the key is connected is encrypted with it.
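
The timing rule can be pictured with a minimal sketch. It is an illustration only, not an Anthropic API or Anthropic's implementation. The function name and the dates are hypothetical. It applies to content that CMEK covers, such as chats, projects, and files.

```python
from datetime import datetime, timezone
from typing import Optional


def uses_customer_key(
    stored_at: datetime,
    key_connected_at: Optional[datetime],
) -> bool:
    """Hypothetical helper: is this covered content encrypted at rest with your key?"""
    if key_connected_at is None:
        # No customer key has been connected yet.
        return False
    # Only content stored after the connection uses your key.
    return stored_at > key_connected_at


# Hypothetical timestamps, for illustration only.
connected = datetime(2030, 1, 10, tzinfo=timezone.utc)
earlier = datetime(2030, 1, 5, tzinfo=timezone.utc)
later = datetime(2030, 1, 20, tzinfo=timezone.utc)

print(uses_customer_key(earlier, connected))  # False
print(uses_customer_key(later, connected))  # True
```

In this model, what matters is when the content was stored relative to when the key was connected, not when Anthropic enabled CMEK.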
