Customer-managed encryption keys are now available on the Claude Platform

Customer-managed encryption keys (CMEK) are now generally available, so eligible Claude Platform organizations can encrypt certain stored data with a key they control.

Account type: API
[Image: Claude Console Data retention page listing a customer-managed AWS encryption key]

Organizations on the Claude Platform can now encrypt certain data at rest with a key they own in their cloud key management service (KMS), either AWS KMS or Google Cloud KMS.

You rotate and revoke the key in your KMS, and your KMS can log key operations. The CMEK docs explain what revoking a key covers.
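
Because rotation and revocation happen in your KMS, you perform them with your cloud provider's tools. Here is a minimal rotation sketch for AWS KMS, assuming a boto3 KMS client and a symmetric customer-managed key. The helper name is hypothetical. Check the CMEK docs for what revoking a key covers.

```python
from typing import Any


def enable_rotation(kms: Any, key_id: str) -> None:
    """Hypothetical helper: turn on automatic rotation for a KMS key."""
    # key_id is a key ID or key ARN; this call does not accept an alias.
    kms.enable_key_rotation(KeyId=key_id)
```

To use it, pass `boto3.client("kms")` as `kms`. AWS KMS records this call in AWS CloudTrail.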

CMEK covers the Claude API and the Claude Console. To get started, ask your Anthropic account team for access. Once you have it, an admin attaches a key to each workspace in the Claude Console or through the Admin API. Workspaces without a key aren't affected.
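
Since keys are attached per workspace, it can help to review a rollout plan before attaching anything. This minimal sketch runs locally and makes no Admin API calls. The workspace names, key identifiers, and function names are hypothetical, and keys are written as AWS KMS key ARNs or Google Cloud KMS resource names, the formats used when registering a key with the Admin API.

```python
import re
from typing import Dict, Mapping, Optional

# Keys are identified in each cloud provider's native format.
AWS_KEY_ARN = re.compile(r"arn:aws[a-z-]*:kms:[a-z0-9-]+:\d{12}:key/[A-Za-z0-9-]+")
GCP_KEY_NAME = re.compile(
    r"projects/[^/]+/locations/[^/]+/keyRings/[^/]+/cryptoKeys/[^/]+"
)


def key_provider(key: str) -> str:
    """Hypothetical helper: name the KMS that a key identifier belongs to."""
    if AWS_KEY_ARN.fullmatch(key):
        return "AWS KMS"
    if GCP_KEY_NAME.fullmatch(key):
        return "Google Cloud KMS"
    raise ValueError(f"unrecognized key identifier: {key}")


def review_plan(plan: Mapping[str, Optional[str]]) -> Dict[str, str]:
    """Hypothetical helper: map each workspace to its KMS, or to 'no key'."""
    return {
        workspace: "no key" if key is None else key_provider(key)
        for workspace, key in plan.items()
    }


# Hypothetical workspaces and placeholder key identifiers.
plan = {
    "production": "arn:aws:kms:us-east-1:111122223333:key/1234abcd-12ab-34cd-56ef-1234567890ab",
    "analytics": "projects/example/locations/us/keyRings/ring/cryptoKeys/key",
    "sandbox": None,
}

for workspace, provider in review_plan(plan).items():
    print(f"{workspace}: {provider}")
```

Any workspace reported as "no key" would be left out of CMEK, so the review makes those gaps visible before rollout.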
