Cyber Verification Program now takes constrained product applications

The Cyber Verification Program (CVP) is accepting constrained product applications for Defense Access. Data retention is required.

Feature: Safeguards
Department: Security
Account type: Enterprise, API

Organizations can now apply through the Cyber Verification Program (CVP) to offer certain types of cyber products on Claude. Applications are open for constrained products. With a constrained product, customers use something you built for defensive security work, but they can’t direct the model or see its raw output. CVP is accepting these applications for Defense Access, and data retention is required for constrained products. Applications for unconstrained products aren’t available yet.

You can apply in the Verification Portal once your organization is approved for a CVP tier. Each service or product you offer needs its own approval.
