Dec 4, 2026

Enterprise organizations can now delete Claude Tag sessions

Enterprise organizations can now delete Claude Tag sessions automatically after a set period of inactivity, or one at a time through a beta Compliance API endpoint.

Product: Claude Tag
Department: IT and admins
Account type: Enterprise
[Image: two code cards, one listing a Claude Tag session and one showing a Compliance API DELETE request for it]

Enterprise organizations can now delete Claude Tag sessions, along with their transcripts, so they keep only what they need. Set Retention period for Claude Tag sessions in Organization settings > Data and privacy, and sessions that stay inactive longer than that period can be deleted automatically.
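
To estimate which sessions a given retention period might affect, the rule can be sketched as a simple date comparison. This is a minimal illustration, not how the setting is implemented: the function name, session IDs, timestamps, and 30-day period are hypothetical.

```python
from datetime import datetime, timedelta, timezone


def is_past_retention(last_activity: datetime, retention: timedelta, now: datetime) -> bool:
    """Hypothetical helper: True if a session has been inactive longer than the period."""
    # Strict comparison, because the rule is "longer than" the period.
    return now - last_activity > retention


now = datetime(2026, 12, 4, tzinfo=timezone.utc)
retention = timedelta(days=30)  # hypothetical retention period

# Hypothetical session IDs mapped to their last activity time.
sessions = {
    "session-a": datetime(2026, 10, 1, tzinfo=timezone.utc),   # inactive 64 days
    "session-b": datetime(2026, 11, 20, tzinfo=timezone.utc),  # inactive 14 days
}

expired = [sid for sid, last in sessions.items() if is_past_retention(last, retention, now)]
print(expired)  # ['session-a']
```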

To delete a single session started in Slack, send a DELETE request with its ID to the beta Compliance API endpoint.

Deleting a Claude Tag session stops any work still running in it and discards any output that isn't saved yet. You can't restore a deleted session.
