Beta · Dec 21, 2026

Introducing Claude 3D Builds, now in beta

Describe an object you want to make, and Claude designs a 3D model you can refine, test, and build.

Product: Claude
Account type: Individual

[Image: A 3D editor window showing a winged unicorn toy model on wheels with gears, on a gray background]

  • Design it: Start with a description, photo, sketch, or CAD file. Ask Claude for changes, or adjust the model yourself.
  • Try it: See how your design behaves in a simulation, or run a stress test for an early estimate of where a part might bend or break. Because it's only an estimate, also test anything that holds weight or affects safety in real life.
  • Build it: Get parts and step-by-step instructions. Export STL or 3MF files for 3D printing, or a STEP file for other CAD software. Claude can also help you build with other materials, for example by providing printable templates.
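
If you want a rough cross-check on a stress test result, a textbook beam formula can help for simple shapes. Here's a minimal sketch, assuming a solid rectangular part fixed at one end with a load on the other (a cantilever). The function name, dimensions, load, and stiffness value are all hypothetical.

```python
def cantilever_estimate(force_n, length_mm, width_mm, height_mm, modulus_mpa):
    """Hypothetical helper: return (peak stress in MPa, tip deflection in mm).

    Assumes a solid, uniform rectangular beam fixed at one end,
    a point load at the free end, and small elastic bending.
    """
    # Second moment of area of a rectangular cross-section, in mm^4.
    inertia = width_mm * height_mm**3 / 12
    # The bending moment peaks at the fixed end, so stress peaks there too.
    moment = force_n * length_mm
    stress = moment * (height_mm / 2) / inertia
    # Euler-Bernoulli deflection at the free end.
    deflection = force_n * length_mm**3 / (3 * modulus_mpa * inertia)
    return stress, deflection


# Assumed values: 10 N load, 60 x 10 x 6 mm part, 3000 MPa stiffness.
stress, deflection = cantilever_estimate(10, 60, 10, 6, 3000)
print(f"{stress:.1f} MPa, {deflection:.2f} mm")  # prints "10.0 MPa, 1.33 mm"
```

In this simple model, doubling the part's height cuts peak stress to a quarter and deflection to an eighth. It ignores infill and layer direction, which affect real printed parts.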

To start, ask Claude to use 3D Builds in a chat. You can also open Your library or Artifacts in the sidebar, select +, and choose 3D Builds.

Claude 3D Builds is available in beta on Pro, Max, and Ultra plans, on the web, in the desktop app, and on iOS and Android. Read our Help Center article to learn more.

Earlier updates

Dec 19, 2026

Also shipped this week: December 14–18

Developers can now use the keyboard to select text and open links in Claude Code's fullscreen mode, and they can bring back older messages in VS Code. Admins can set up company sign-in for Claude Code through their LLM gateway.
