Design and Slides are now generally available in Claude Desktop on 3P

Design and Slides, for making designs and slide decks with Claude, are now generally available in Claude Desktop on third-party (3P).

Product: Claude
Feature: Design
Surface: Desktop
Department: IT and admins
[Image: A slide open for editing, its serif heading selected under a formatting bar, on a lavender ground]

Design and Slides are now generally available in Claude Desktop on third-party (3P). Your users can ask Claude for a slide deck or a design, such as a wireframe, and edit the result right in the artifact.

To make them available to your organization's users, an admin goes to Organization settings > Desktop 3P > Capabilities in the Enterprise Admin Console, turns on Artifacts, and then turns on Design, Slides, or both.

You can also give Claude a design system so your designs and decks follow your brand. A design system is a folder of your brand's colors, type, logos, and rules. Admins can share one with your organization as a plugin, and users can add their own in Settings > Design systems.
