Beta · Nov 19, 2026

Design and Slides in beta on Claude Desktop with a third-party provider

In this beta, organizations that run Claude Desktop version 4.16336.0 or later through a third-party provider can ask Claude for a design or slide deck and then edit it.

Product: Claude
Feature: Design
Surface: Desktop
Department: Design
Account type: API

You can now ask Claude for a design, such as a wireframe, or a slide deck in Claude Desktop and edit the result directly in the artifact. This works when Claude Desktop runs through a provider you configure, such as Amazon Bedrock, Google Cloud, Microsoft Foundry, or a compatible gateway you operate.

To start one, open the Artifacts page or type /design or /slides. Claude can also choose either type on its own.

On Claude Desktop version 5.11492.0 or later, Claude can follow a design system you add on your computer or one an admin publishes as a plugin.

Designs and decks can't be shared with other users inside Claude, but designs export to HTML, PDF, and PNG, and decks export to PowerPoint, PDF, and HTML.

Design and Slides are off by default. To enable them for your organization, an admin turns on Artifacts first, then Design, Slides, or both.
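
The version and admin requirements above can be sketched as a small availability check. This is a minimal sketch, not Claude Desktop's own logic: OrgSettings, its fields, and the function names are hypothetical, and it assumes that versions compare numerically part by part and that a third-party provider is already configured. The two version numbers come from this update.

```python
from dataclasses import dataclass

# Minimum versions stated in this update.
MIN_DESIGN_AND_SLIDES = (4, 16336, 0)
MIN_DESIGN_SYSTEM = (5, 11492, 0)


@dataclass(frozen=True)
class OrgSettings:
    """Hypothetical stand-in for the admin toggles, not a real API."""

    artifacts: bool  # An admin turns this on before Design or Slides.
    design: bool = False  # Off by default.
    slides: bool = False  # Off by default.


def parse_version(text: str) -> tuple:
    """Turn '4.16336.0' into (4, 16336, 0); assumes numeric dotted parts."""
    return tuple(int(part) for part in text.split("."))


def available_types(version: str, settings: OrgSettings) -> list:
    """Hypothetical helper: list the artifact types a user could request."""
    # Both types need a recent enough app and Artifacts turned on first.
    if parse_version(version) < MIN_DESIGN_AND_SLIDES or not settings.artifacts:
        return []
    toggles = (("design", settings.design), ("slides", settings.slides))
    return [name for name, enabled in toggles if enabled]


def can_follow_design_system(version: str, settings: OrgSettings) -> bool:
    """Hypothetical helper: needs the later version and one enabled type."""
    is_recent = parse_version(version) >= MIN_DESIGN_SYSTEM
    return is_recent and bool(available_types(version, settings))


org = OrgSettings(artifacts=True, design=True)
print(available_types("4.16336.0", org))  # ['design']
print(can_follow_design_system("4.16336.0", org))  # False
```

The sketch compares versions as tuples of integers because a plain string comparison would rank a version like 4.9000.0 above 4.16336.0.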
