Beta · Sep 16, 2026

Ask for designs, decks, and docs in any conversation

[Image: A chat asks for a holiday window sign; the Claude Design file opens on a canvas beside it.]

Ask for a design, a deck, or a document in any conversation, or from the Artifacts tab, and edit it with Claude or directly.

Claude Design now works inside your conversations. Claude Slides lets you start a presentation from a slide template instead of a blank page. Claude Docs lets you write a document with Claude and your team, then keep it up to date as things change.

Artifacts are available on every plan, including Free. The Design, Slides, and Docs templates are in beta on paid plans: they are on by default for Pro, Max, Ultra, and Team, and off for Enterprise until an Owner turns each one on.
