Sep 17, 2026

Built-in browser now available in Claude Desktop on third-party (3P)

Admins can now turn on a built-in browser for Cowork and Code sessions in Claude Desktop on third-party (3P).

Product: Claude
Surface: Desktop
Department: IT and admins
[Image: Claude Desktop managed-settings.json code card turning on the built-in browser]

With the built-in browser, people can direct Claude to read pages, click, type, and fill in forms on the sites they work in.

To start, set builtinBrowserEnabled to true in your managed configuration and restart Claude Desktop, or turn it on from the Enterprise Admin Console if you manage the app there.
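
As a minimal sketch of the managed-configuration route, the script below adds the setting to existing JSON text and leaves other keys in place. It assumes the configuration is plain JSON (such as a managed-settings.json file) and that builtinBrowserEnabled is a top-level key. The helper enable_builtin_browser is hypothetical and not part of Claude Desktop.

```python
import json


def enable_builtin_browser(config_text: str) -> str:
    """Hypothetical helper: return config_text with the built-in browser turned on."""
    # Treat blank input as an empty configuration object.
    settings = json.loads(config_text) if config_text.strip() else {}
    # Assumption: builtinBrowserEnabled is a top-level key in plain JSON.
    settings["builtinBrowserEnabled"] = True
    return json.dumps(settings, indent=2)


print(enable_builtin_browser("{}"))
# {
#   "builtinBrowserEnabled": true
# }
```

Parsing and re-serializing the JSON, rather than overwriting the file, preserves any settings you already manage. Restart Claude Desktop after deploying the updated configuration.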

The built-in browser is available in Claude Desktop on third-party (3P), which sends model inference through a provider your organization configures.

The built-in browser is off by default. Once it's on, it adds a Browser pane where people sign in to sites. After a person approves a site, they can work with Claude on that site's pages as the pages appear to that person, including pages behind their sign-in.

Admins can choose which sites Claude may open.
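
One way to picture how these controls might fit together is as three conditions that all need to hold. The sketch below is a mental model only, not Claude Desktop's actual logic. The admin's choice depends on `builtinBrowserDefaultDomainPolicy`: unset or `allow` lets Claude open every site except the entries in `builtinBrowserBlockedDomains`, and `block` lets Claude open only the entries in `builtinBrowserAllowedDomains`, except the blocked ones. The sketch uses plain hostnames and leaves out entries such as `*.wiki.example.com`, Anthropic's site safety check, and loopback addresses. The function, its parameters, and the example hostnames are hypothetical.

```python
def claude_may_open(
    site: str,
    browser_enabled: bool,
    default_policy: str,
    admin_allowed: set[str],
    admin_blocked: set[str],
    user_approved: set[str],
) -> bool:
    """Hypothetical model of the three controls; not the product's implementation."""
    if not browser_enabled:
        # The built-in browser is off by default, so no site can be opened.
        return False
    # Blocked sites stay blocked under either policy value.
    if site in admin_blocked:
        return False
    # With the "block" policy, only the allowed sites can be opened.
    if default_policy == "block" and site not in admin_allowed:
        return False
    # The person also has to approve the site.
    return site in user_approved


# Hypothetical hostnames for illustration.
allowed = {"wiki.example.com", "crm.example.com"}
blocked = set()
approved = {"wiki.example.com"}

print(claude_may_open("wiki.example.com", True, "block", allowed, blocked, approved))  # True
print(claude_may_open("crm.example.com", True, "block", allowed, blocked, approved))  # False
```

In this model, a site the admin allows stays closed until the person approves it, and a person's approval does not override the admin's choice.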
