Dec 16, 2026

You can now send and save files with managed MCP servers

In Claude Desktop on third-party (3P), you can now send files to the HTTP servers among your managed Model Context Protocol (MCP) servers and save the files they return.

Product: Claude
Surface: Desktop
Department: IT and admins
[Image: Diagram of Claude Desktop sending one file to a managed MCP server and saving the file it returns]

In Claude Desktop on third-party (3P), you can now have Claude send a session's files to the HTTP servers listed in managedMcpServers and save the files those servers send back. File transfers are not available in SSH or WSL sessions.

Sending and saving files are each off by default: mcpFileUploadsEnabled turns on sending, and mcpFileDownloadsEnabled turns on saving. Each setting applies to all of those servers at once, so turn on either setting only if admins trust every one of them.
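The rules above can be modeled in a minimal sketch that shows which servers a setting affects. It is an illustration, not Claude Desktop's implementation or configuration format. Only the two setting names come from this update; the boolean types, the FileTransferSettings class, the allowed_transfers helper, the server names, and the transport and session strings are all hypothetical.

```python
from dataclasses import dataclass


@dataclass(frozen=True)
class FileTransferSettings:
    """Hypothetical container; treating the settings as booleans is an assumption."""
    mcpFileUploadsEnabled: bool = False    # sending is off by default
    mcpFileDownloadsEnabled: bool = False  # saving is off by default


# Session types without file transfers (the string values are hypothetical).
UNSUPPORTED_SESSIONS = {"ssh", "wsl"}


def allowed_transfers(settings, managed_servers, session_type):
    """Hypothetical helper: map each server name to (can_send, can_save)."""
    result = {}
    for name, transport in managed_servers.items():
        # Only HTTP servers qualify, and never in an SSH or WSL session.
        eligible = transport == "http" and session_type not in UNSUPPORTED_SESSIONS
        # The same two settings are applied to every eligible server.
        result[name] = (
            eligible and settings.mcpFileUploadsEnabled,
            eligible and settings.mcpFileDownloadsEnabled,
        )
    return result


# Hypothetical stand-in for managedMcpServers: server name -> transport.
servers = {"reports": "http", "tickets": "http", "local-tools": "stdio"}
uploads_only = FileTransferSettings(mcpFileUploadsEnabled=True)
print(allowed_transfers(uploads_only, servers, "local"))
# {'reports': (True, False), 'tickets': (True, False), 'local-tools': (False, False)}
```

In this sketch, turning on sending for the sake of "reports" also turns it on for "tickets", which is why every HTTP server in the list needs to be trusted first.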

File transfers with managed MCP servers are available in Claude Desktop version 19.28495.1 and later.
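To check installed versions against that minimum, a minimal sketch could look like the following, assuming versions are dot-separated integers ordered part by part. The helper names and the sample version 19.9999.0 are hypothetical.

```python
MIN_VERSION = "19.28495.1"  # minimum version stated in this update


def parse_version(version):
    # Assumption: every part of the version string is an integer.
    return tuple(int(part) for part in version.split("."))


def supports_file_transfers(version):
    """Hypothetical helper: True if version is MIN_VERSION or later."""
    return parse_version(version) >= parse_version(MIN_VERSION)


print(supports_file_transfers("19.28495.1"))  # True
print(supports_file_transfers("19.9999.0"))   # False (hypothetical version)
```

Comparing the parts as numbers matters here: a plain string comparison would rank 19.9999.0 above 19.28495.1.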
