Sep 10, 2026

Auto-delete idle sessions in Claude Desktop on third-party (3P)

Admins of Claude Desktop on third-party (3P) can now choose how many days idle sessions stay on people's devices before they're deleted.

Product: Claude
Surface: Desktop
Department: IT and admins

[Image: Claude Desktop managed-settings.json code card with chat, Cowork, and Code retention days]

You can now automatically and permanently delete idle chat, Cowork, and Code sessions from people's devices, along with the files the app stored for those sessions, after a number of days you choose.
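
To make the timing concrete, here is a minimal sketch of the rule. The function name, dates, and 30-day value are hypothetical; this models the behavior and is not the app's implementation.

```python
from datetime import datetime, timedelta, timezone


def is_past_retention(last_active: datetime, retention_days: int, now: datetime) -> bool:
    """Hypothetical helper: return True if a session has been idle for the full period."""
    return now - last_active >= timedelta(days=retention_days)


# Hypothetical dates and a hypothetical 30-day retention period.
now = datetime(2026, 9, 10, tzinfo=timezone.utc)
stale = is_past_retention(datetime(2026, 8, 1, tzinfo=timezone.utc), 30, now)   # idle 40 days
recent = is_past_retention(datetime(2026, 9, 1, tzinfo=timezone.utc), 30, now)  # idle 9 days
print(stale, recent)  # prints: True False
```

With these values, the session idle for 40 days would be deleted and the one idle for 9 days would stay on the device.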

To start, set chatSessionRetentionDays, coworkSessionRetentionDays, or codeSessionRetentionDays to a number of days. Each setting controls one kind of session. If you leave a setting unset, sessions of that kind are kept.
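
As an illustration, the sketch below prints a JSON fragment that sets retention for chat and Cowork sessions and leaves Code sessions unset. In the JSON form of the configuration (for example, for non-MDM users or Bootstrap), the settings are integer values named chatDays, coworkDays, and codeDays under sessionRetention; the 30- and 90-day values are hypothetical.

```python
import json

# In the JSON form, the retention periods are integer values under "sessionRetention".
# The day counts are hypothetical examples.
settings = {
    "sessionRetention": {
        "chatDays": 30,    # delete chat sessions after 30 idle days
        "coworkDays": 90,  # delete Cowork sessions after 90 idle days
        # codeDays is left unset, so Code sessions are kept.
    }
}

# Serialize to indented JSON and print it for review.
settings_json = json.dumps(settings, indent=2)
print(settings_json)
```

The sketch prints the fragment rather than writing a file, so you can merge the keys into your existing settings without overwriting them. Because deletion is permanent, it is worth double-checking each value before you roll it out.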

Session retention is available now for organizations that run Claude Desktop on third-party (3P), a setup that sends model inference through a provider the organization configures.

See the docs for more details.
