Owners can now set the most-used Claude Desktop settings from Organization settings, with no device management push, and limit which workspace folders people can use with Claude.
Managing Desktop settings is in beta on Claude Enterprise.
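
One way to picture the workspace folder limit is as a path containment check. This is a minimal sketch: the setting is a list of allowed root folders, and subfolders of an allowed root are also allowed. The function name and the example paths are hypothetical and do not describe how Claude Desktop enforces the setting.

```python
from pathlib import Path

# Hypothetical allowed roots, for illustration only.
ALLOWED_ROOTS = ["/srv/projects", "/srv/shared/docs"]


def is_folder_allowed(folder, allowed_roots):
    """Hypothetical check: True if folder is an allowed root or is inside one."""
    # resolve() collapses ".." and follows symlinks, so neither can escape a root.
    candidate = Path(folder).resolve()
    for root in allowed_roots:
        resolved_root = Path(root).resolve()
        # Subfolders of an allowed root are allowed too.
        if candidate == resolved_root or resolved_root in candidate.parents:
            return True
    return False


print(is_folder_allowed("/srv/projects/alpha", ALLOWED_ROOTS))       # True
print(is_folder_allowed("/srv/projects/../secrets", ALLOWED_ROOTS))  # False
print(is_folder_allowed("/srv/projects-old", ALLOWED_ROOTS))         # False
```

Comparing whole path components instead of string prefixes is what keeps /srv/projects-old from matching /srv/projects.
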
Set the most-used Desktop settings with no device management push. In beta.
Refuse requests to covered services when they come from an address that is not on your list. This limits where a leaked API key can be used. In beta.
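
The address rule can be sketched as a membership test. This is a minimal sketch, assuming the list holds IP addresses or CIDR ranges. The function name and list format are hypothetical, and the ranges come from the blocks reserved for documentation.

```python
from ipaddress import ip_address, ip_network

# Assumption: entries are single IP addresses or CIDR ranges (hypothetical format).
ALLOWLIST = [
    ip_network(entry)
    for entry in ("203.0.113.0/24", "198.51.100.7", "2001:db8::/32")
]


def is_request_allowed(source, allowlist):
    """Hypothetical check: True if the source address falls in a listed range."""
    try:
        address = ip_address(source)
    except ValueError:
        # Refuse anything that does not parse as an IP address.
        return False
    # An IPv4 address never matches an IPv6 range, and vice versa.
    return any(address in network for network in allowlist)


print(is_request_allowed("203.0.113.42", ALLOWLIST))  # True
print(is_request_allowed("192.0.2.10", ALLOWLIST))    # False
```

The check looks only at the source address, so in this model a request from an unlisted address is refused even when it carries a valid key.
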
A new Admin API endpoint ends a member's sessions and revokes their trusted devices without removing the member from your organization. In beta.
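
A small in-memory model can show what changes and what stays. This is a minimal sketch of the described effect, not a call to the Admin API. The Member class, its fields, the end_access function, and the sample values are all hypothetical.

```python
from dataclasses import dataclass, field


@dataclass
class Member:
    """Hypothetical record of one member's sign-in state."""
    email: str
    sessions: set = field(default_factory=set)
    trusted_devices: set = field(default_factory=set)


def end_access(organization, email):
    """Hypothetical helper: clear sessions and trusted devices, keep membership."""
    member = organization[email]
    member.sessions.clear()
    member.trusted_devices.clear()
    # The entry is not deleted from `organization`, so membership is unchanged.


# Hypothetical organization, keyed by member email.
org = {"ana@example.com": Member("ana@example.com", {"s1", "s2"}, {"laptop"})}
end_access(org, "ana@example.com")

print("ana@example.com" in org)                     # True
print(len(org["ana@example.com"].sessions))         # 0
print(len(org["ana@example.com"].trusted_devices))  # 0
```
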
Centralized management at admin.claude.com runs single sign-on, SCIM, domains, and groups from the parent organization. In beta.
A new page in Organization settings shows each control's current value, the recommended value where there is one, and where to change it. In beta.
Connect your bank and card accounts and ask about your money in your own words. Read-only, on Pro, Max, and Ultra in the US.

There are now over 25 partner agents and products, and eligible enterprise customers can apply committed spend toward them.
Get transcripts of Claude Tag sessions started in Slack, with the key and scope you already use. In beta.
On eligible plans, plugins an admin sets up now connect automatically when members with a matching email log in to Claude, with no sign-in page or re-authorization. The plugin's MCP server must accept Claude as a trusted issuer. In beta.
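
The conditions for an automatic connection can be sketched as a single check in which all of them must hold. This is a minimal sketch. The class and the field names are hypothetical, and the issuer URL is a placeholder.

```python
from dataclasses import dataclass

# Placeholder for your issuer URL.
CLAUDE_ISSUER = "https://issuer.example.com"


@dataclass(frozen=True)
class Plugin:
    """Hypothetical view of a plugin and its MCP server."""
    set_up_by_admin: bool
    trusted_issuers: frozenset  # issuers the MCP server accepts


def connects_automatically(plugin, plan_is_eligible, email_matches):
    """Hypothetical check: True only when every condition is met."""
    return (
        plan_is_eligible
        and plugin.set_up_by_admin
        and email_matches
        and CLAUDE_ISSUER in plugin.trusted_issuers
    )


plugin = Plugin(True, frozenset({CLAUDE_ISSUER}))
print(connects_automatically(plugin, True, True))   # True
print(connects_automatically(plugin, True, False))  # False
```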