Beta · Sep 8, 2026

Enterprise Admin Console now manages Claude Desktop on third-party clouds

Admins of Claude Desktop on third-party clouds can now manage it from the Enterprise Admin Console, an optional web console in beta.

Product: Claude
Surface: Desktop
Department: IT and admins
Account type: API

[Image: Admin settings for Claude Desktop: Bedrock as inference provider, sign-in required]

With this beta, admins can manage Claude Desktop on third-party clouds from the Enterprise Admin Console without pushing an MDM profile or running a bootstrap server. In the console, you set the inference method, MCP servers, plugins, users, and role-based access. The console is optional, and MDM profiles and bootstrap servers still work.

Each person's app gets its settings when they sign in, and model requests keep going to your inference provider on Amazon Bedrock, Google Cloud, or Microsoft Foundry.
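
A minimal sketch of that split, where settings come from the console at sign-in and model requests go to your own provider. Every class, field, function, and value here is hypothetical and is not the console's real schema or API.

```python
from dataclasses import dataclass
from enum import Enum


class Provider(Enum):
    """The three supported clouds; the string values are hypothetical."""
    BEDROCK = "amazon-bedrock"
    GOOGLE_CLOUD = "google-cloud"
    FOUNDRY = "microsoft-foundry"


@dataclass(frozen=True)
class AppSettings:
    """Hypothetical settings that one person's app receives at sign-in."""
    provider: Provider
    mcp_servers: tuple[str, ...]
    plugins: tuple[str, ...]


@dataclass
class AdminConsole:
    """Hypothetical stand-in for what an admin configures in the console."""
    provider: Provider
    mcp_servers: tuple[str, ...]
    plugins: tuple[str, ...]

    def sign_in(self, user: str) -> AppSettings:
        return AppSettings(self.provider, self.mcp_servers, self.plugins)


def route_model_request(settings: AppSettings, prompt: str) -> tuple[Provider, str]:
    # The destination comes from the delivered settings alone;
    # the console object is never consulted for a model request.
    return settings.provider, prompt


# Hypothetical organization.
console = AdminConsole(
    provider=Provider.BEDROCK,
    mcp_servers=("example-mcp",),
    plugins=("example-plugin",),
)
settings = console.sign_in("dana@example.com")
destination, prompt = route_model_request(settings, "Summarize this file")
print(destination.value)  # prints "amazon-bedrock"
```

In this sketch the routing function takes only the delivered settings, so the console picks the provider without being on the path of the model request.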

The console is for organizations that run Claude Desktop on third-party clouds, and it becomes available once Anthropic sets up an organization for their deployment. To get started, ask your Anthropic representative, then sign in at claude.ai/admin-settings.
