Claude Desktop's browser now lets you allow a site to reach your local network

The built-in browser asks for your permission the first time a site tries to reach your computer or network, and keeps your answer in a per-site setting.

Product: Claude
Surface: Desktop

Claude Desktop's built-in browser now lets you allow a site to reach your local network. The first time an HTTPS site tries to reach an app on your computer or a device on your network, you decide whether to allow it. Your choice is saved in the per-site Local network access setting in the browser's menu.
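
The ask-once behavior can be pictured with a minimal sketch. This is an illustrative model, not Claude Desktop's code: the class, its methods, and the example URL are hypothetical.

```python
from typing import Callable, Dict


class LocalNetworkAccess:
    """Hypothetical model of a per-site Local network access setting."""

    def __init__(self, ask_user: Callable[[str], bool]) -> None:
        self._ask_user = ask_user            # stands in for the permission prompt
        self._choices: Dict[str, bool] = {}  # site -> saved allow/deny choice

    def may_reach_local(self, site: str) -> bool:
        """Ask on the site's first attempt, then reuse the saved choice."""
        if site not in self._choices:
            self._choices[site] = self._ask_user(site)
        return self._choices[site]


prompts = []


def always_allow(site: str) -> bool:
    prompts.append(site)  # record each prompt so we can count them
    return True


access = LocalNetworkAccess(always_allow)
access.may_reach_local("https://app.example.com")  # first attempt: prompts
access.may_reach_local("https://app.example.com")  # same site: no prompt
print(prompts)  # ['https://app.example.com']
```

In this model the choice is keyed by site, so two attempts from the same site trigger only one prompt.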

Admins on third-party deployments can use builtinBrowserBlockedDomains to block access to devices on the network, but not to local apps.
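
A rough sketch of that distinction follows. builtinBrowserBlockedDomains can block devices, though not local apps. The helper functions and the example hostnames are hypothetical.

```python
import ipaddress
from typing import Iterable

# Both entries are hypothetical.
policy = {"builtinBrowserBlockedDomains": ["printer.example.com", "localhost"]}


def is_local_app(host: str) -> bool:
    """Hypothetical helper: true for localhost and other loopback addresses."""
    if host.lower() == "localhost":
        return True
    try:
        return ipaddress.ip_address(host).is_loopback
    except ValueError:
        return False  # not an IP literal, so not treated as loopback


def blocked_by_admin(host: str, blocked_domains: Iterable[str]) -> bool:
    """Hypothetical helper: the blocklist covers devices but not local apps."""
    if is_local_app(host):
        return False
    host = host.lower()
    for domain in blocked_domains:
        if host == domain.lower():
            return True
    return False


blocked = policy["builtinBrowserBlockedDomains"]
print(blocked_by_admin("printer.example.com", blocked))  # True
print(blocked_by_admin("localhost", blocked))            # False
```

In this model, listing localhost has no effect because the list can block devices but not local apps.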
