Dec 10, 2026

SharePoint lists and OneNote now in Claude Desktop on third-party (3P)

For organizations that route Claude Desktop through their own inference provider, the built-in Microsoft 365 connector now works with SharePoint lists and HTML pages, OneNote, and sharing links, within the limits set by the connector's permission settings.

Product: Claude
Feature: Plugins
Surface: Desktop
Department: IT and admins

You can now work with SharePoint lists and HTML pages, OneNote, and sharing links through the built-in Microsoft 365 connector, and find a coworker's contact details in people search. These additions are available in Claude Desktop on third-party (3P), which sends model inference through a provider your organization configures.

Your admin uses the connector's scope setting to choose which of these features you can use. By default, you're asked to confirm before a SharePoint list or page is changed or published.

To turn on OneNote, admins first make sure every computer in the organization has version 19.9903.0 of the Claude desktop app, then add the new OneNote permissions to the connector's scope setting. See the docs for more details.
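
An admin could run that version check with something like the sketch below. It assumes you can export a computer-to-version inventory from your own device management tooling, that versions are purely numeric and dot-separated, and that releases newer than 19.9903.0 also qualify. The helper names, computer names, and sample versions are hypothetical.

```python
REQUIRED_VERSION = "19.9903.0"


def parse_version(version: str) -> tuple:
    """Turn "19.9903.0" into (19, 9903, 0); assumes every part is numeric."""
    return tuple(int(part) for part in version.split("."))


def computers_to_update(inventory: dict) -> list:
    """Return the sorted names of computers running an older app version."""
    required = parse_version(REQUIRED_VERSION)
    # Assumption: versions newer than the required one are also acceptable.
    return sorted(name for name, version in inventory.items()
                  if parse_version(version) < required)


# Hypothetical inventory mapping computer names to installed app versions.
inventory = {
    "laptop-a": "19.9903.0",
    "laptop-b": "19.9800.2",
    "laptop-c": "19.10000.0",
}
print(computers_to_update(inventory))  # ['laptop-b']
```

Comparing numeric tuples rather than strings matters here, because "19.10000.0" sorts before "19.9903.0" as text even though it is the higher version. Once the list comes back empty, every computer in the inventory meets the version requirement.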
