Dec 10, 2026

Memory controls for Claude Desktop on third-party (3P)

If your organization sends Claude Desktop's inference through a provider it configures, admins can now turn off Claude's memory outside Code.

Product: Claude
Surface: Desktop
Department: IT and admins

Admins can now turn off Claude's memory outside Code by adding mcp__memory to disabledBuiltinTools.
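
Here is a minimal sketch of that change for admins who script their configuration. It takes the settings as a dict that holds disabledBuiltinTools, a list whose entries are plain tool names or objects with a tool attribute. The helper name disable_memory is hypothetical.

```python
import json


# Hypothetical helper, not part of Claude Desktop.
def disable_memory(config: dict) -> dict:
    """Return a copy of config with mcp__memory in disabledBuiltinTools."""
    tools = list(config.get("disabledBuiltinTools", []))
    # An entry is a plain tool name or an object with a tool attribute.
    names = [e["tool"] if isinstance(e, dict) else e for e in tools]
    # Append only when missing, so existing entries and their order are kept.
    if "mcp__memory" not in names:
        tools.append("mcp__memory")
    return {**config, "disabledBuiltinTools": tools}


print(json.dumps(disable_memory({})))
# prints {"disabledBuiltinTools": ["mcp__memory"]}
```

Running the helper twice gives the same result as running it once, so it won't add a duplicate entry.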

If you already have mcp__memory in disabledBuiltinTools to block an MCP server named memory, that entry now turns off Claude's memory outside Code too.
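
One way to spot this case is to list the configurations that already contain the entry. This sketch takes each configuration as a dict that holds disabledBuiltinTools, a list whose entries are plain tool names or objects with a tool attribute. The helper name find_existing_entries, the team names, and example_tool are hypothetical.

```python
# Hypothetical helper, not part of Claude Desktop.
def find_existing_entries(configs: dict) -> list:
    """Return the sorted names of configs that already list mcp__memory."""
    # An entry is a plain tool name or an object with a tool attribute.
    return sorted(
        name
        for name, config in configs.items()
        if any(
            (e["tool"] if isinstance(e, dict) else e) == "mcp__memory"
            for e in config.get("disabledBuiltinTools", [])
        )
    )


# Hypothetical sample data.
configs = {
    "team-a": {"disabledBuiltinTools": ["mcp__memory"]},
    "team-b": {"disabledBuiltinTools": ["example_tool"]},
    "team-c": {},
}

print(find_existing_entries(configs))
# prints ['team-a']
```

The check shows only where the entry exists, not why it was added, so each match still needs a review.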

The mcp__memory entry works in version 19.9903.0 and later of Claude Desktop on third-party (3P).
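
To check an installed version against that minimum, a sketch like this one may help. It assumes version strings are plain dot-separated integers with three parts and no suffixes. The helper name supports_memory_entry and the sample versions other than 19.9903.0 are hypothetical.

```python
MIN_VERSION = (19, 9903, 0)


# Hypothetical helper, not part of Claude Desktop.
def supports_memory_entry(version: str) -> bool:
    """Return True if version is 19.9903.0 or later."""
    # Assumption: version has three dot-separated integer parts, no suffixes.
    parts = tuple(int(part) for part in version.split("."))
    # Tuples compare element by element, from left to right.
    return parts >= MIN_VERSION


print(supports_memory_entry("19.9903.0"))   # prints True
print(supports_memory_entry("19.9902.5"))   # prints False (hypothetical version)
print(supports_memory_entry("19.10000.0"))  # prints True (hypothetical version)
```

The parts are compared as integers because a plain string comparison would sort "19.10000.0" before "19.9903.0".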
