Dec 10, 2026

Claude Desktop adds new AWS and Google Cloud providers

Organizations that run Claude Desktop on third-party (3P) can now choose Claude Platform on AWS or Claude Models on Google Cloud (Anthropic managed) as their inference provider.

Product: Claude
Surface: Desktop
Department: IT and admins

You can now choose Claude Platform on AWS or Claude Models on Google Cloud (Anthropic managed) as your inference provider. To start, set inferenceProvider to anthropicAws for Claude Platform on AWS, or to anthropicGoogleCloud for Claude Models on Google Cloud.
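
Here is a minimal sketch of how an admin script might generate that setting. Only the key inferenceProvider and its two values come from this update. The provider_setting helper and the short labels "aws" and "gcp" are the example's own names for illustration, and a real configuration will likely need other provider-specific settings.

```python
# Hypothetical short labels mapped to the values named in this update.
PROVIDERS = {
    "aws": "anthropicAws",          # Claude Platform on AWS
    "gcp": "anthropicGoogleCloud",  # Claude Models on Google Cloud
}


def provider_setting(cloud: str) -> dict:
    """Hypothetical helper: return the setting as a key and value."""
    if cloud not in PROVIDERS:
        raise ValueError(f"unknown provider label: {cloud!r}")
    return {"inferenceProvider": PROVIDERS[cloud]}


print(provider_setting("aws"))
# {'inferenceProvider': 'anthropicAws'}
```

Rejecting unknown labels catches a typo before the setting is deployed.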

Both providers are available starting in Claude Desktop version 19.9903.0. They apply to organizations that run Claude Desktop on third-party (3P), a setup that routes model inference through a provider you configure. See the docs for more details.
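
Before a rollout, you may want to confirm that installed versions meet that minimum. This rough sketch assumes version strings are always dot-separated integers like 19.9903.0. The supports_new_providers helper and the sample version 19.9902.0 are hypothetical.

```python
# Minimum version stated in this update.
MIN_VERSION = (19, 9903, 0)


def supports_new_providers(version: str) -> bool:
    """Hypothetical helper: True if version is at or above the minimum.

    Assumption: version contains only dot-separated integers.
    """
    parts = tuple(int(part) for part in version.split("."))
    # Tuples compare element by element, so each part is compared numerically.
    return parts >= MIN_VERSION


print(supports_new_providers("19.9903.0"))  # True
print(supports_new_providers("19.9902.0"))  # False (hypothetical version)
```

Comparing integers rather than raw strings avoids misordering versions whose parts have different numbers of digits.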
