Beta | Dec 17, 2026

Dictate with quick write

Quick write, now rolling out in beta, lets you dictate with Claude into other apps on macOS, Windows, and Linux (X11). What you say is typed where your cursor is.

Product: Claude
Feature: Voice
Surface: Desktop
Account type: Individual
[Image: A dictation bar listening below an email draft, with typed words ending at a blue text cursor]

In Claude Desktop for macOS, Windows, and Linux (X11), you can now dictate with Claude into other apps on your computer. Quick write is rolling out in beta on Free, Pro, Max, and Ultra plans.

To start, open Claude Desktop, go to Settings > Desktop app, and turn on Dictate anywhere under Quick write. On macOS, allow Accessibility and Microphone access when asked. On a computer with a Claude device policy, quick write stays off until an admin turns it on.

Then hold Right Command on macOS, or Right Ctrl on Windows and Linux, and say what you want to write the way you'd normally talk. By default, quick write cleans up what you say, so you can correct yourself as you go. To get your exact words instead, turn off Clean up dictation. The text is typed where your cursor is, so you can dictate a long email right in the draft.
