Deprecated · Dec 11, 2026

Dispatch in Claude Cowork is now retired

Dispatch in Claude Cowork is now retired, but you can still save your Dispatch data from the Claude Desktop app for a limited time.

Product: Claude
Surface: Desktop

Dispatch in Claude Cowork is now retired for everyone. Claude Cowork can now run in the cloud, so you can start and check on tasks from web, desktop, or mobile without Dispatch. You can no longer send Dispatch messages, and scheduled tasks created in Dispatch no longer run on your computer.

To keep working from your phone, use Cowork in the cloud or Projects (beta) on eligible plans.

Your Dispatch memory and chats don't transfer automatically. Where your organization allows it, you can download your Dispatch memory, chats, and task list on any plan, or copy them to a private project on Pro, Max, and Ultra plans.

To save your data, open Settings > Desktop app on the computer you used with Dispatch. The download and copy options remain available for at least 30 days from the date your retirement notice appeared.
