Dec 2, 2026

People you share Claude Docs with can now export them

People at any access level, including people outside your organization, can now export most Claude Docs you share with them.

Product: Claude
Feature: Artifacts

People you share docs with in Claude Docs can now export most of those docs, so viewers, commenters, editors, and people you invite from outside your organization can all save a copy. To export a doc, click Export and pick Word, PDF, Markdown, HTML, plain text, or Google Docs.

Claude Docs is available on Free, Pro, Max, Ultra, Team, and Enterprise plans. See the Help Center for more details.
