Claude Docs, Slides, and Design are now out of beta

All three are now on every plan, including Free, and standalone Claude Design folds into Claude by December 14.

[Image: Claude sidebar on a Free plan beside a chat with Docs, Slides, and Design files]

Claude Docs, Claude Slides, and Claude Design are now out of beta and available on every plan, including Free.

Artifacts now support customer-managed encryption keys. Admins can choose which artifact templates their organization uses, and you can share artifacts with people outside your organization if your admin allows it. On Enterprise plans, Docs, Slides, and Design turn on by default on October 15.

Claude Design has also moved into Claude. The standalone site at claude.ai/design stays up until December 14, 2026.
