Deprecated · Nov 23, 2026

Earlier Claude Security version retires

The earlier version of Claude Security is retired, and most Enterprise projects have moved automatically to the latest version.

Department: Security
Account type: Enterprise

The earlier version of Claude Security is retired, so you can no longer open it or start scans there. Most projects in Claude Enterprise organizations have moved automatically to the latest version, which is in public beta and scans repositories as code changes. Some projects weren't moved, including ones you had archived.

Findings are copied with their status, but scan history and schedules aren't. Members with the View all projects permission can now see moved projects that were previously private. If a project arrives paused, its owner can click Resume scans, which turns on continuous monitoring. Projects that had a schedule turned on normally start continuous monitoring by themselves. Either way, monitoring is charged at token cost.
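
If you have many moved projects to review, the visibility and monitoring rules above can be written as a small checklist. This is a minimal sketch, assuming you fill in each record yourself. MovedProject, its fields, and follow_ups are hypothetical names, not part of the Claude Security API.

```python
from dataclasses import dataclass


@dataclass
class MovedProject:
    """Hypothetical record filled in by hand; not a Claude Security API object."""
    name: str
    was_private: bool      # private in the earlier version
    had_schedule_on: bool  # had a scan schedule turned on before the move
    arrived_paused: bool   # shows as paused in the latest version


def follow_ups(project: MovedProject) -> list[str]:
    """Return what to check for one moved project (hypothetical helper)."""
    notes = []
    if project.was_private:
        notes.append("now visible to members with View all projects")
    if project.arrived_paused:
        # Resuming is the owner's choice and starts billable monitoring.
        notes.append("owner can click Resume scans (token cost)")
    elif project.had_schedule_on:
        # These projects normally start monitoring without any action.
        notes.append("monitoring has likely started (token cost)")
    return notes


if __name__ == "__main__":
    example = MovedProject("example-repo", True, True, False)  # made-up values
    for note in follow_ups(example):
        print(f"{example.name}: {note}")
```

The sketch checks the paused state first, on the assumption that a paused project isn't being monitored even if it used to have a schedule.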

Webhooks other than Slack get a new signing secret and signature format. Update any receiver that checks signatures; otherwise, messages to it are dropped. Organization-wide webhooks aren't copied, so an organization owner needs to create them again on the Webhooks page. Moved projects and findings have new IDs in the API. If a project hasn't moved, contact your account team.
