Explore the Anthropic Economic Index from inside Claude

A new connector lets anyone ask Claude how AI is being used across occupations, tasks, and places.

Product: Claude
Feature: Plugins
Image: In a chat using the Anthropic Economic Index, Claude answers that tasks from computer and math work lead in usage.

You can now explore the Anthropic Economic Index by asking Claude questions like which occupations use AI the most or what kinds of tasks teachers use Claude for.

The index measures how AI is actually being used in the economy, and the connector lets you query that data in plain language, without downloading a dataset or writing analysis code.

Find the connector in claude.ai. The full datasets stay freely available on our website.
