Highlight part of a draft and Claude edits it right there

Drafts open beside your chat. Mark the part you want changed, type the change, and Claude edits that spot.

Product: Claude
Feature: Artifacts
[Image: A draft in the side panel with one passage tinted and a one-line edit bar typed above it]

When Claude writes a draft in chat or Cowork, such as a report, a plan, or a brief, the draft opens next to the conversation. Select the passage you want to change and describe the edit. Claude changes that spot and leaves the parts you liked alone.

You don't have to switch apps or describe which paragraph you mean.
