Jun 2, 2026

Claude Enterprise per-seat activation credits

Eligible new Claude Code and Claude Cowork users on usage-based Claude Enterprise plans now get $1,000 in usage credits each.

Account type: Enterprise

Each eligible user on a usage-based Claude Enterprise plan now gets $1,000 in usage credits when they send their first Claude Code or Claude Cowork message, provided they haven't used either product on a Claude Enterprise plan before.

The credits cover only that user's Claude Code and Cowork usage, and they're applied before metered billing. The promotion runs from June 2 to July 2, 2026, for up to 10,000 seats per organization.
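
The eligibility rules above can be read as a single check on a user's message. This is a minimal sketch, not the actual billing logic: the function, parameter names, and product identifiers are hypothetical, and it assumes both promotion dates are inclusive and that the seat cap counts seats that have already received credits.

```python
from datetime import date

PROMO_START = date(2026, 6, 2)
PROMO_END = date(2026, 7, 2)  # Assumption: July 2 itself is included.
SEAT_CAP = 10_000  # Assumption: counts seats already credited per organization.
# Hypothetical identifiers for the two covered products.
COVERED_PRODUCTS = {"claude_code", "claude_cowork"}


def qualifies_for_credits(
    usage_based_enterprise: bool,
    product: str,
    sent_on: date,
    used_either_before: bool,
    seats_credited: int,
) -> bool:
    """Hypothetical check: does this message trigger the $1,000 grant?"""
    return (
        usage_based_enterprise
        and product in COVERED_PRODUCTS
        # Prior use of either product on an Enterprise plan disqualifies.
        and not used_either_before
        and PROMO_START <= sent_on <= PROMO_END
        and seats_credited < SEAT_CAP
    )


# A new user's first Cowork message, sent during the promotion.
print(qualifies_for_credits(True, "claude_cowork", date(2026, 6, 10), False, 250))  # True
```

Under this reading, a user who previously used Claude Code on a Claude Enterprise plan doesn't qualify by sending a first Cowork message.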

Organizations are enrolled automatically, with no admin setup. The credits expire 90 days after they're issued; once they're used up, usage is billed as normal.
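
To see how a charge might split between credits and metered billing, here is a minimal sketch, not the actual billing logic. The function, parameter names, product identifiers, and charge amounts are hypothetical. It assumes credits stop applying on the 90th day after issue, that any unused balance is forfeited at expiry, and that a charge larger than the remaining balance is split between the two.

```python
from datetime import date, timedelta

GRANT_CENTS = 100_000  # $1,000, in cents to avoid floating-point rounding.
CREDIT_LIFETIME = timedelta(days=90)
# Hypothetical identifiers for the two covered products.
COVERED_PRODUCTS = {"claude_code", "claude_cowork"}


def split_charge(
    balance: int, charge: int, product: str, issued_on: date, used_on: date
) -> tuple[int, int, int]:
    """Hypothetical split: return (from_credits, metered, new_balance) in cents."""
    if used_on >= issued_on + CREDIT_LIFETIME:
        # Assumption: expired credits are forfeited and the charge is metered.
        return 0, charge, 0
    if product not in COVERED_PRODUCTS:
        # Other usage is metered and leaves the credit balance untouched.
        return 0, charge, balance
    # Credits apply first. Assumption: any remainder goes to metered billing.
    from_credits = min(balance, charge)
    return from_credits, charge - from_credits, balance - from_credits


issued = date(2026, 6, 2)
first = split_charge(GRANT_CENTS, 70_000, "claude_code", issued, date(2026, 6, 20))
second = split_charge(first[2], 50_000, "claude_cowork", issued, date(2026, 7, 15))
print(first)   # (70000, 0, 30000)
print(second)  # (30000, 20000, 0)
```

In this example, credits fully cover $700 of usage, then cover $300 of a further $500, leaving $200 for metered billing. The 90-day clock starts when the credits are issued, so they can stay usable after the promotion ends on July 2.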

Terms apply.
