Beta · Nov 20, 2026

Enterprise Admin Console adds Claude Code and Claude for Excel, PowerPoint, Word, and Outlook

Admins who manage Claude Desktop from the Enterprise Admin Console can now manage Claude Code and Claude for Excel, PowerPoint, Word, and Outlook there, in beta.

Surface: Desktop
Department: IT and admins
Account type: API

Admins can now turn on sign-in for Claude Code and for the Claude for Microsoft 365 add-ins (Excel, PowerPoint, Word, and Outlook) in the same console they use for Claude Desktop.

Developers sign in to the organization from Claude Code in the terminal or VS Code, and Claude Code applies the console settings as managed settings. While developers are signed in, Remote Control, cloud sessions, voice mode, and connectors from their claude.ai account aren't available.

Admins also manage add-in settings in the console. Organization sign-in from Claude Code or an add-in stays off until an admin turns it on. Console setup for these products is in beta and is available to organizations that Anthropic has set up on the Enterprise Admin Console.

The console can't require developers to sign in from Claude Code. If a computer already has any Claude Code managed settings, Claude Code on that computer ignores the console unless those settings name your organization.

You can require sign-in by placing a settings file on a developer's computer, but that file stops Claude Desktop from working on the same computer.
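
To help predict whether a given computer will pick up console settings, the Claude Code rules above can be sketched as a small check. This is a minimal model, not Anthropic's implementation: `Computer`, `console_settings_apply`, their fields and parameters, and the organization names are all hypothetical. It also assumes that console settings reach Claude Code only while the developer is signed in to the organization.

```python
from dataclasses import dataclass
from typing import Optional


@dataclass
class Computer:
    """Hypothetical view of a developer's computer (not a real API)."""
    has_managed_settings: bool = False  # any existing Claude Code managed setting
    named_org: Optional[str] = None     # organization those settings name, if any


def console_settings_apply(console_org: str, sign_in_enabled: bool,
                           developer_signed_in: bool, computer: Computer) -> bool:
    """Hypothetical helper: True if Claude Code would use the console settings."""
    # Organization sign-in is off until an admin turns it on.
    if not sign_in_enabled:
        return False
    # Assumption: console settings apply only while the developer is signed in.
    if not developer_signed_in:
        return False
    # Existing managed settings win unless they name the console's organization.
    if computer.has_managed_settings and computer.named_org != console_org:
        return False
    return True


# "example-org" is a hypothetical organization name.
locked_down = Computer(has_managed_settings=True)
print(console_settings_apply("example-org", True, True, locked_down))  # False
```

The last check is the easiest to miss: a managed setting that has nothing to do with sign-in is still enough for Claude Code to ignore the console, so it's worth auditing existing managed settings before a rollout.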

Add-in settings apply only to members who sign in to your organization. Members can still change the add-in's connection or log in with another paid account. For example, if a member logs in with a personal plan, prompts and document content go to Anthropic. The add-in doesn't support Bedrock Mantle or custom Bedrock base URLs.
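
These add-in rules can be sketched in code to show which sessions the console governs. This is a rough model under stated assumptions, not the add-in's actual logic: `Login`, `review_addin_session`, its parameters, and the message strings are hypothetical, and it covers only the cases described above.

```python
from enum import Enum, auto
from typing import List, Optional


class Login(Enum):
    """Hypothetical categories for how a member is logged in to the add-in."""
    ORGANIZATION = auto()
    OTHER_PAID_ACCOUNT = auto()
    PERSONAL_PLAN = auto()


def review_addin_session(login: Login, bedrock_mantle: bool = False,
                         bedrock_base_url: Optional[str] = None) -> List[str]:
    """Hypothetical helper: list what an admin should know about a session."""
    notes = []
    # Console settings cover only members signed in to the organization.
    if login is not Login.ORGANIZATION:
        notes.append("console settings do not apply")
    # With a personal plan, prompts and document content go to Anthropic.
    if login is Login.PERSONAL_PLAN:
        notes.append("prompts and document content go to Anthropic")
    # Neither of these Bedrock options is supported by the add-in.
    if bedrock_mantle:
        notes.append("Bedrock Mantle is not supported")
    if bedrock_base_url is not None:  # assumption: any value here is a custom URL
        notes.append("custom Bedrock base URLs are not supported")
    return notes


for note in review_addin_session(Login.PERSONAL_PLAN):
    print(note)
```

The sketch returns notes rather than blocking anything because the member, not the console, chooses which account the add-in uses.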
