Sep 1, 2026

Enterprise Frontier Safeguards announced

Eligible enterprises can now request access to Enterprise Frontier Safeguards, which starts rolling out later this fall and will store data in cloud infrastructure they control.

Department: Security
Account type: Enterprise, API

Eligible customers can now request access to Enterprise Frontier Safeguards (EFS). When it's ready, EFS will combine the privacy of zero data retention with safeguards for detecting misuse, and it will store data in cloud infrastructure you control.

Until EFS is ready, eligible customers get zero data retention on Claude Fable 5 and Claude Fable 5.1. To start, request access with the form in the announcement.
