Beta | Dec 17, 2026

Offer zero data retention with Enterprise Frontier Safeguards to your eligible customers

Companies building products on Claude can now offer their eligible customers zero data retention with Enterprise Frontier Safeguards, now in beta.

Department: Security
Account type: API

Companies building products on Claude can now offer their eligible customers zero data retention (ZDR) with Enterprise Frontier Safeguards (EFS), available today in beta. Your customers can access our most capable models in your products with ZDR, along with automated safety monitoring that helps detect sophisticated misuse.

EFS is now in beta on the Claude Platform, Claude Platform on AWS, Amazon Bedrock, and Claude on Google Cloud. Support for Microsoft Foundry is coming soon.

Companies eligible to offer ZDR with EFS will be notified with instructions for getting started. Read the developer docs to learn how to set it up.

Earlier updates

Dec 17, 2026

Dictate with quick write

Quick write, now rolling out in beta, lets you dictate with Claude in other apps on macOS, Windows, and Linux (X11). What you say is typed at your cursor.

[Image: A dictation bar listening below an email draft, with typed words ending at a blue text cursor]

Dec 16, 2026