Beta | Nov 23, 2026

Enterprise Frontier Safeguards (EFS) is now in public beta

EFS detects sophisticated misuse while remaining compatible with zero data retention (ZDR): neither Anthropic nor any cloud provider retains enterprises' data.

Department: Security
Account type: API
[Figure: Diagram comparing legacy ZDR with EFS ZDR, which adds automated safety monitoring across requests]

Customers who rely on legacy ZDR are protected by Claude's classifiers: our real-time safeguards that screen individual requests to assess whether they might cause harm. But sophisticated attacks generally unfold across multiple requests, and any single request might look harmless in isolation.

To catch attacks like these, we use a second defensive layer, known as automated safety monitoring. This layer looks for patterns of misuse across many requests. Through EFS, Anthropic can provide automated safety monitoring without storing any customer data. Instead, our automated safety monitoring system analyzes data stored entirely on infrastructure controlled by our customers.
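A toy sketch can show why looking across requests catches what per-request screening misses. This is not how Anthropic's classifiers or monitoring work: the integer risk scores, the thresholds, the sliding-window sum, and both function names are hypothetical, chosen only to illustrate the idea.

```python
from collections import deque


def flag_single(scores: list[int], threshold: int) -> list[int]:
    """Return indices of requests whose own score reaches the threshold."""
    return [i for i, score in enumerate(scores) if score >= threshold]


def flag_windowed(scores: list[int], window: int, threshold: int) -> list[int]:
    """Return indices where the sum of the last `window` scores reaches the threshold."""
    recent: deque[int] = deque(maxlen=window)  # oldest score drops out automatically
    flagged = []
    for i, score in enumerate(scores):
        recent.append(score)
        if sum(recent) >= threshold:
            flagged.append(i)
    return flagged


# Hypothetical 0-100 risk scores for six consecutive requests.
scores = [10, 40, 50, 45, 55, 5]
print(flag_single(scores, threshold=80))               # []
print(flag_windowed(scores, window=3, threshold=140))  # [4]
```

No single request reaches the per-request threshold, but the run of 50, 45, and 55 sums to 150 and trips the windowed check. A windowed check needs access to earlier requests, so those requests have to be stored somewhere; under EFS, that is storage you control.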

When automated safety monitoring finds a risk, it creates a Safety Case for you to review. You can read these cases from your cloud storage or through an API, and integrate them with security information and event management systems. Safety Cases do not include inputs or outputs.
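As a minimal sketch of such an integration, the code below turns Safety Cases into one JSON line each for a security information and event management (SIEM) system. A Safety Case file is JSON written to `review-cases/<id>.json`, and the code forwards three of its fields (`id`, `created_at`, `policy_categories`); the function name and source label are hypothetical. Fetching the case files from your storage is left out.

```python
import json

# Fields from the Safety Case file format.
FORWARDED_FIELDS = ("id", "created_at", "policy_categories")


def new_siem_lines(raw_cases: list[str], seen: set[str]) -> list[str]:
    """Return one JSON line per unseen case and record its ID in `seen`."""
    lines = []
    for raw in raw_cases:
        case = json.loads(raw)  # each case file is a JSON object
        if case["id"] in seen:
            continue  # already forwarded on an earlier poll
        seen.add(case["id"])
        event = {"source": "efs-safety-case"}  # hypothetical source label
        event.update({k: case[k] for k in FORWARDED_FIELDS if k in case})
        lines.append(json.dumps(event, sort_keys=True))
    return lines


seen_ids: set[str] = set()
batch = ['{"id": "rvc_01Hq3Zt8KpWv5NcR2yLbXs7D", "policy_categories": ["cyber"]}']
print(new_siem_lines(batch, seen_ids))
print(new_siem_lines(batch, seen_ids))  # []
```

Tracking seen IDs keeps repeated polls from raising duplicate alerts, and the allowlist means only fields you have reviewed reach the SIEM.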

With EFS, you bring your own storage for inputs and outputs. Neither Anthropic nor your cloud provider keeps a copy of your data once it is delivered to storage you control. This gives you the following guarantees:

  • Zero data retention. Neither Anthropic nor your cloud provider retains your data: their copies of inputs and outputs are deleted promptly after the data is written to your own storage. You configure your own access policies and audit logging, and encrypt safety data with your own keys.
  • No operator human review. Neither Anthropic's personnel nor your cloud provider's personnel access your inputs and outputs. Only automated safety monitoring can access this data.
  • We never train on your data. Inputs and outputs are used only for automated safety monitoring, never for model or classifier training.
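To make "your own access policies" and "your own keys" concrete, here is a sketch, assuming Amazon S3 and AWS KMS, that builds two general-purpose bucket guardrails. It is not an EFS setup policy: it omits the Allow statements EFS would need, since those aren't described here. The function name, bucket name, and key ARN are hypothetical placeholders.

```python
import json

KMS_KEY_CONDITION = "s3:x-amz-server-side-encryption-aws-kms-key-id"


def bucket_guardrails(bucket: str, kms_key_arn: str) -> dict:
    """Build an S3 bucket policy containing only Deny statements."""
    bucket_arn = f"arn:aws:s3:::{bucket}"
    return {
        "Version": "2012-10-17",
        "Statement": [
            {
                # Reject any request that is not made over TLS.
                "Sid": "DenyInsecureTransport",
                "Effect": "Deny",
                "Principal": "*",
                "Action": "s3:*",
                "Resource": [bucket_arn, f"{bucket_arn}/*"],
                "Condition": {"Bool": {"aws:SecureTransport": "false"}},
            },
            {
                # Reject uploads that name a KMS key other than yours.
                # The Null check limits this to requests where the key is present.
                "Sid": "DenyOtherKmsKeys",
                "Effect": "Deny",
                "Principal": "*",
                "Action": "s3:PutObject",
                "Resource": f"{bucket_arn}/*",
                "Condition": {
                    "StringNotEquals": {KMS_KEY_CONDITION: kms_key_arn},
                    "Null": {KMS_KEY_CONDITION: "false"},
                },
            },
        ],
    }


# Placeholder bucket name and key ARN.
policy = bucket_guardrails(
    "example-efs-bucket", "arn:aws:kms:us-east-1:111122223333:key/EXAMPLE"
)
print(json.dumps(policy, indent=2))
```

The second statement does not force KMS encryption on its own, so it would likely be paired with default bucket encryption set to the same key. An explicit Deny overrides any Allow, so it is worth checking that statements like these don't block EFS from writing to the bucket.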

These guarantees apply once EFS is live with your own bucket. On the Claude Platform, a new bucket usually takes effect within 10 minutes, but it can take longer; until it does, data might go to Anthropic-managed storage. On Amazon Bedrock, EFS is live only once you connect your own Amazon S3 bucket. Until then, Bedrock stores copies of your prompts and responses in AWS-managed storage.
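Because activation can take longer than 10 minutes, a fixed wait doesn't guarantee that your bucket is in use. One cautious approach, sketched here, is to poll for confirmation and hold sensitive traffic until it arrives. How to confirm activation isn't described here, so `is_live` is a hypothetical check you would supply, and `wait_until_live` and its timings are illustrative.

```python
import time
from typing import Callable


def wait_until_live(
    is_live: Callable[[], bool], timeout_s: float, poll_s: float
) -> bool:
    """Poll `is_live` until it returns True; return False if the timeout expires."""
    deadline = time.monotonic() + timeout_s
    while True:
        if is_live():  # hypothetical check supplied by the caller
            return True
        remaining = deadline - time.monotonic()
        if remaining <= 0:
            return False  # not confirmed: the caller should keep holding traffic
        time.sleep(min(poll_s, remaining))


# Stand-in check that succeeds on the third poll.
answers = iter([False, False, True])
print(wait_until_live(lambda: next(answers), timeout_s=5.0, poll_s=0.01))  # True
```

Treating a timeout as "not live" fails closed: sensitive requests stay on hold instead of possibly landing in storage you don't control.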

On the Claude Platform, EFS covers Messages API requests but not data stored by other features, such as code execution containers and Files API uploads. The Batch API and Claude Managed Agents aren't supported.

EFS is in public beta for eligible enterprise customers on the Claude Platform, Claude Platform on AWS, Amazon Bedrock, and Claude on Google Cloud, for your organization's internal use only. Support for EFS in Microsoft Foundry is coming soon. Organizations with HIPAA readiness turned on aren't eligible for EFS.
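The coverage and availability rules above can be sketched as a preflight check for a workload. The `preflight` function and the string labels are hypothetical, not official identifiers, and the check encodes only the rules stated in this update.

```python
# Hypothetical labels for the platforms listed as available in the beta.
AVAILABLE_PLATFORMS = {
    "claude_platform",
    "claude_platform_on_aws",
    "amazon_bedrock",
    "claude_on_google_cloud",
}

# Hypothetical labels for features with stated limits on the Claude Platform.
CLAUDE_PLATFORM_LIMITS = {
    "code_execution_containers": "stored data is not covered",
    "files_api_uploads": "stored data is not covered",
    "batch_api": "not supported",
    "managed_agents": "not supported",
}


def preflight(
    platform: str, internal_use_only: bool, hipaa_readiness: bool, features: list[str]
) -> list[str]:
    """Return the stated rules that this workload conflicts with."""
    issues = []
    if platform not in AVAILABLE_PLATFORMS:
        issues.append(f"{platform}: EFS is not available")
    if not internal_use_only:
        issues.append("EFS is for internal use only")
    if hipaa_readiness:
        issues.append("HIPAA readiness is turned on")
    if platform == "claude_platform":
        # Feature limits are only stated for the Claude Platform.
        issues.extend(
            f"{name}: {CLAUDE_PLATFORM_LIMITS[name]}"
            for name in features
            if name in CLAUDE_PLATFORM_LIMITS
        )
    return issues


print(preflight("claude_platform", True, False, ["messages_api", "batch_api"]))
# ['batch_api: not supported']
```

An empty result only means that none of these rules applies. It does not confirm that your organization is eligible.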

For storage, you can use Amazon S3 or Google Cloud Storage in your own account, depending on where you use Claude. Your cloud provider bills you for that storage as usual, including reads, writes, and key operations (plus any applicable network transfer).
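For budgeting, these charges can be sketched as a rough monthly estimate. The symbols are assumptions introduced for illustration: S is the average volume stored, R, W, and K are the counts of reads, writes, and key operations, T is the volume of billable network transfer, and each p is your provider's unit price for that item. The sketch assumes flat pricing, so it ignores tiers, free allowances, and any fixed per-key fees.

```latex
% Assumes flat unit prices; all symbols are illustrative.
C_{\text{month}} \approx S\,p_{\text{storage}} + R\,p_{\text{read}} + W\,p_{\text{write}} + K\,p_{\text{key}} + T\,p_{\text{transfer}}
```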
