Beta | Jun 18, 2026

Give teams access to connectors automatically through your identity provider

Admins authorize a connector once, and teams get access on first login through their identity provider (IdP) groups. Okta is the first supported provider.

Product: Claude
Department: IT and admins
Account type: Team, Enterprise
[Image: connector details with managed authorization on, over its setup step showing Okta connected]

Admins can now provision Model Context Protocol (MCP) connectors for the whole organization through their identity provider, starting with Okta. As an admin, you authorize a connector once. Teams then get access through their existing IdP groups and roles, and the connector is already in place the first time they open Claude.

You can also require that a connector connect only through the IdP, which keeps personal accounts out of work tools.

Enterprise-managed authorization is in beta on Team and Enterprise plans, and you need to apply for access.
