Enterprise-managed authorization for connectors is now generally available

Central authorization for MCP connectors leaves beta and adds support for Datadog, Notion, and Slack.

Product: Claude
Department: IT and admins
Account type: Team, Enterprise

Enterprise-managed authorization is generally available

Admins can now provision MCP connectors through their identity provider, and the capability is generally available. People get connector access automatically on first login, and IT controls that access in the identity system it already runs, starting with Okta.

Enterprise-managed authorization now supports Datadog, Notion, and Slack, alongside Asana, Atlassian, Canva, Figma, Granola, Linear, and Supabase.
