Beta · Nov 5, 2026

The security center is now available in beta for Claude Enterprise

A new page in Organization settings shows each control's current value, the recommended value where there is one, and where to change it. In beta.

Product: Claude
Account type: Enterprise

The security center compares your Claude settings with our recommendations

The security center, a new page in Organization settings, is now available in beta for Claude Enterprise. It shows Claude's security settings for chat, Cowork, and Claude Code on one page and compares them with Anthropic's configuration best practices.

For each control, you see the current value, the recommended value where there is one, and a link to the setting.
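
As a rough illustration of that comparison, here is a minimal sketch, assuming each control reduces to a current value and an optional recommended value. The `Control` record, its field names, the status labels, and the sample controls are all hypothetical and are not Anthropic's data model.

```python
from dataclasses import dataclass
from typing import Optional


# Hypothetical record: the field names are assumptions, not Anthropic's schema.
@dataclass(frozen=True)
class Control:
    name: str
    current: str
    recommended: Optional[str]  # None when the control has no recommended value


def compare(control: Control) -> str:
    """Return a hypothetical status label for one control."""
    if control.recommended is None:
        return "no recommendation"
    return "matches" if control.current == control.recommended else "differs"


# Hypothetical sample controls, one for each possible status.
controls = [
    Control("example-control-a", current="on", recommended="on"),
    Control("example-control-b", current="off", recommended="on"),
    Control("example-control-c", current="on", recommended=None),
]

for control in controls:
    print(f"{control.name}: {compare(control)}")
```

In this sketch, a control with no recommended value gets its own status, so it is not counted as either a match or a difference.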

Owners and the Primary Owner can open the page. They can work through a review together, using attestations to record each control's state and accept risks in one place. They can also download the page as a report for auditors.
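
One way to picture such a review is the minimal sketch below, assuming an attestation pairs a control with its recorded state and a flag for an accepted risk. The `Attestation` record, the `summarize` helper, and the sample values are hypothetical and do not describe how the security center stores attestations or formats its report.

```python
from dataclasses import dataclass


# Hypothetical record: the field names are assumptions, not Anthropic's schema.
@dataclass(frozen=True)
class Attestation:
    control: str
    state: str
    risk_accepted: bool


def summarize(controls: list[str], attestations: list[Attestation]) -> dict[str, list[str]]:
    """List controls with no attestation yet and controls with an accepted risk."""
    attested = {a.control for a in attestations}
    return {
        "pending": [c for c in controls if c not in attested],
        "risk_accepted": [a.control for a in attestations if a.risk_accepted],
    }


# Hypothetical sample review: two of three controls have been attested.
controls = ["example-control-a", "example-control-b", "example-control-c"]
attestations = [
    Attestation("example-control-a", state="on", risk_accepted=False),
    Attestation("example-control-b", state="off", risk_accepted=True),
]

summary = summarize(controls, attestations)
print(summary)
```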

Organizations with the Compliance API can read the same results through the API. The security center is guidance, not a certification or a guarantee of compliance with any law or standard.

Earlier updates

Nov 5, 2026
Nov 4, 2026
Nov 3, 2026

Plugins auto-connect at Claude login

In beta, on eligible plans, plugins an admin sets up now connect automatically when members with a matching email log in to Claude, with no sign-in page and no need to re-authorize. This applies if the plugin's MCP server accepts Claude as a trusted issuer.
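
The conditions above can be sketched as a single check, assuming all four must hold and that each is already known as a yes or no. The `auto_connects` function and its parameter names are hypothetical, and how an email is matched is left out because the update does not specify it.

```python
# Hypothetical helper: the function and parameter names are assumptions.
def auto_connects(
    *,
    eligible_plan: bool,
    set_up_by_admin: bool,
    email_matches: bool,
    server_trusts_claude_as_issuer: bool,
) -> bool:
    """Return True only when every stated condition holds at login."""
    return (
        eligible_plan
        and set_up_by_admin
        and email_matches
        and server_trusts_claude_as_issuer
    )


# The MCP server does not accept Claude as a trusted issuer, so this is False.
result = auto_connects(
    eligible_plan=True,
    set_up_by_admin=True,
    email_matches=True,
    server_trusts_claude_as_issuer=False,
)
print(result)
```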

Nov 2, 2026