More visibility and control over Claude spend for admins

Enterprise admins get usage and cost by group and user, new Claude Code value and usage tabs, and spend alerts.

Account type: Enterprise
[Image: Admin Notifications, Updates tab, showing "Approaching spend limit" at 90% with Dismiss and Manage options]

New analytics and cost controls are now available for Claude Enterprise:

  • Usage and cost by group and user. The analytics dashboard shows cost alongside the output it paid for, such as artifacts created, files edited, and skills and connectors used. You can filter by your SCIM groups.
  • Claude Code value and usage tabs. The value tab estimates productivity lift, cost per commit, and annual value.
  • Questions in plain language. Ask, for example, which teams doubled their usage this month, and get charts you can export.
  • Spend alerts. Admins are notified at 75% and 90% of an organization spend limit. Users are notified in the app at 75% and 95%, and can request an increase without leaving Claude.
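
To see how the two sets of alert thresholds differ in practice, here is a minimal sketch of which alert thresholds a given rise in spend would cross. Only the percentages come from the list above. The function name and dollar amounts are hypothetical.

```python
# Thresholds, as a percentage of the relevant spend limit.
ADMIN_THRESHOLDS = (75, 90)  # organization spend limit
USER_THRESHOLDS = (75, 95)   # in-app user notifications


def new_alerts(previous_spend, current_spend, limit, thresholds):
    """Hypothetical helper: return the thresholds crossed between two readings.

    This helper counts a threshold as crossed when spend goes from below
    it to at or above it.
    """
    if limit <= 0:
        raise ValueError("limit must be positive")
    # Cross-multiply instead of dividing so integer amounts compare exactly.
    return [
        pct for pct in thresholds
        if previous_spend * 100 < pct * limit <= current_spend * 100
    ]


# Hypothetical amounts: both cases move from 70% to 92% of the limit.
print(new_alerts(7_000, 9_200, 10_000, ADMIN_THRESHOLDS))  # [75, 90]
print(new_alerts(140, 184, 200, USER_THRESHOLDS))          # [75]
```

At 92% of the limit, spend has crossed both admin thresholds but only the first user threshold.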

The same data is available through the Analytics API, and the Admin API lets you script spend limits across many groups.
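
One way such a script could be structured is to compare current limits with desired limits and update only the groups that differ. The sketch below makes no real API calls: set_limit is a hypothetical stand-in for whichever Admin API request updates a group's limit, and the group names, amounts, and helper functions are made up for illustration.

```python
from typing import Callable


def plan_changes(current: dict[str, int], desired: dict[str, int]) -> dict[str, int]:
    """Hypothetical helper: return only the groups whose limit should change.

    Groups missing from `desired` are left untouched.
    """
    return {
        group: limit
        for group, limit in desired.items()
        if current.get(group) != limit
    }


def apply_changes(
    changes: dict[str, int],
    set_limit: Callable[[str, int], None],  # hypothetical stand-in for an Admin API call
    dry_run: bool = True,
) -> None:
    """Print each planned change, and apply it unless this is a dry run."""
    for group, limit in sorted(changes.items()):
        print(f"{'would set' if dry_run else 'setting'} {group} to {limit}")
        if not dry_run:
            set_limit(group, limit)


# Hypothetical groups and limits; a local dict plays the role of the server.
current = {"engineering": 5_000, "design": 1_000, "support": 800}
desired = {"engineering": 6_000, "design": 1_000, "sales": 1_200}

changes = plan_changes(current, desired)  # {'engineering': 6000, 'sales': 1200}
apply_changes(changes, current.__setitem__)                 # preview only
apply_changes(changes, current.__setitem__, dry_run=False)  # updates the local dict
```

Defaulting to a dry run lets you review the plan before any limit changes, and sending only the differences means a second run after a successful one has nothing left to do.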
