Beta · Dec 14, 2026

Tune code review with /eval-builder

/eval-builder, now in beta in Claude Code, shows which of your past bugs /code-review would have caught, so you can tune its rules.

Department: Engineering
[Image: Claude Code terminal after running /eval-builder, with the Recall line reading 3 of 4 findings caught]

You can now run /eval-builder to measure how well /code-review performs on your own code, for example after a bug slips through review.

To start, run /eval-builder at your repository root. It helps you build a test set from old pull requests that introduced bugs you later fixed. It then runs /code-review on each pull request as it was at merge time and reports which of those bugs /code-review would have caught.
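
The short sketch here illustrates how to read a result like "3 of 4 findings caught": count the known bugs that the review caught, out of all known bugs in the test set. Each bug is one finding, and a bug counts as caught when more than half of its pull request's reviews give it a severity of important. The sketch is not /eval-builder's own code. EvalCase, count_caught, the pull request names, and the bug labels are all hypothetical.

```python
from dataclasses import dataclass


@dataclass(frozen=True)
class EvalCase:
    """Hypothetical test-set entry: one old pull request."""
    pull_request: str
    known_bugs: frozenset  # bugs this pull request introduced, fixed later
    flagged: frozenset     # findings more than half of the reviews gave a severity of important


def count_caught(cases):
    """Return (caught, total): known bugs caught, out of all known bugs."""
    # A bug counts as caught when it appears in both sets for the same case.
    caught = sum(len(c.known_bugs & c.flagged) for c in cases)
    total = sum(len(c.known_bugs) for c in cases)
    return caught, total


# Made-up cases for illustration only.
cases = [
    EvalCase("pr-a", frozenset({"null-deref"}), frozenset({"null-deref", "other-issue"})),
    EvalCase("pr-b", frozenset({"off-by-one", "race"}), frozenset({"off-by-one"})),
    EvalCase("pr-c", frozenset({"leak"}), frozenset({"leak"})),
]

caught, total = count_caught(cases)
print(f"{caught} of {total} findings caught")  # prints "3 of 4 findings caught"
```

Under this definition, extra findings such as "other-issue" do not change the count, because only the known bugs are scored.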

You can then add a rule to REVIEW.md for the bugs /code-review missed and rerun the eval to see whether the rule helped.
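
One way to judge whether a rule helped is to compare the two runs bug by bug, since a new rule could catch one bug while another drops out and leave the total unchanged. This is a minimal sketch, assuming you note down which bugs each run caught; compare_runs and the bug labels are hypothetical and not part of /eval-builder.

```python
def compare_runs(known, before, after):
    """Hypothetical helper: compare findings before and after a REVIEW.md change."""
    # Score only the known bugs and ignore unrelated findings.
    caught_before = known & before
    caught_after = known & after
    return {
        "newly_caught": sorted(caught_after - caught_before),
        "regressed": sorted(caught_before - caught_after),
        "still_missed": sorted(known - caught_before - caught_after),
    }


# Made-up labels for illustration only.
known = {"null-deref", "off-by-one", "race", "leak"}
before = {"null-deref", "off-by-one", "leak"}
after = {"null-deref", "off-by-one", "leak", "race"}

result = compare_runs(known, before, after)
print(result["newly_caught"])  # prints ['race']
```

In this example the rule looks helpful: one missed bug is now caught and nothing regressed.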

/eval-builder is in beta for eligible Claude subscriptions. Building a test set and running evals count toward your usage.
