Fifteen everyday apps now connect to Claude

Connect AllTrails, Instacart, Spotify, Uber, and eleven more of the apps you use outside work, on every plan.

Product: Claude
Feature: Plugins

Connectors now reach apps you use outside work: AllTrails, Audible, Booking.com, Instacart, Intuit Credit Karma, Intuit TurboTax, Resy, Spotify, StubHub, Taskrabbit, Thumbtack, Tripadvisor, Uber, Uber Eats, and Viator.

Ask Claude to help plan a trip or a dinner with the apps you already use.

Once you connect a service, it's available in every conversation. Connectors work on all plans and are in beta on mobile.

Earlier updates

Apr 23, 2026