Beta · Dec 9, 2026

Explore is now in beta

Find and build on artifacts your coworkers share with the new Explore page, now in beta on web and desktop.

Product: Claude
Feature: Artifacts
Account type: Team, Enterprise
[Image: Explore page with an "I'm in the mood for" menu open on team tools, above artifact cards]

You can now use Explore to find artifacts your coworkers share, like dashboards and calculators. Use one as is, or choose "Make your own" to get a private copy you can change with Claude.

To list an artifact on Explore, share it with your company and keep "Show on Explore" turned on. When a coworker makes their own version of your artifact, that version may include your artifact's files and any saved data the coworker can see.

Explore is in beta for eligible Team and Enterprise plans. It's on by default for Team. On Enterprise, it's off until an owner turns it on in Organization settings.

There's also a public Explore page that you can browse without logging in. The public page isn't available in the EU or UK.

See the blog for more details.
