Beta · Jul 24, 2026

Let the API pick the fallback model after a refusal

The fallbacks parameter gains a default mode that applies our recommended fallback models by refusal category.

Feature: Safeguards
Department: Engineering
Account type: API

Set fallbacks to "default" and the API retries a declined request on the fallback model we recommend for its refusal category, so you don't have to choose models or write retry logic. For categories with no recommended fallback, the refusal stands.
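
As a rough mental model, the sketch below mimics that decision locally. It is not the server's code. The Result type, the function names, the model names, and the category names are all hypothetical. Only the rule comes from this update: retry on the recommended model if the category has one, otherwise let the refusal stand.

```python
from dataclasses import dataclass
from typing import Callable, Mapping, Optional


@dataclass(frozen=True)
class Result:
    """Hypothetical response: refusal_category is None unless the model declined."""
    model: str
    text: Optional[str] = None
    refusal_category: Optional[str] = None


def with_default_fallback(
    send: Callable[[str], Result],
    model: str,
    recommended: Mapping[str, str],
) -> Result:
    result = send(model)
    if result.refusal_category is None:
        return result  # Not declined, so no fallback is needed.
    fallback = recommended.get(result.refusal_category)
    if fallback is None:
        return result  # No recommended fallback: the refusal stands.
    return send(fallback)  # Retry on the recommended fallback model.


# Hypothetical mapping: only "category-a" has a recommended fallback.
RECOMMENDED = {"category-a": "fallback-model"}


def declines_with(category: str) -> Callable[[str], Result]:
    """Fake backend where "primary-model" declines and any other model answers."""
    def send(model: str) -> Result:
        if model == "primary-model":
            return Result(model, refusal_category=category)
        return Result(model, text="ok")
    return send


retried = with_default_fallback(declines_with("category-a"), "primary-model", RECOMMENDED)
refused = with_default_fallback(declines_with("category-b"), "primary-model", RECOMMENDED)
print(retried.model, refused.refusal_category)  # fallback-model category-b
```

The second call shows why clients should still handle refusals: a category with no recommended fallback comes back declined.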

Server-side fallback is in beta, and this mode needs the server-side-fallback-2026-07-01 header.
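
A minimal sketch of a request that opts in, using a JSON body with fallbacks at the top level and the beta identifier sent as the value of the anthropic-beta header. The fallbacks parameter, the "default" value, and server-side-fallback-2026-07-01 come from this update. The build_request helper is a hypothetical placeholder.

```python
import json

BETA_ID = "server-side-fallback-2026-07-01"
BETA_HEADER = "anthropic-beta"


def build_request(model: str, prompt: str) -> tuple:
    """Return (headers, body) for a request that opts in to default fallbacks."""
    headers = {
        "anthropic-version": "2026-10-21",
        "content-type": "application/json",
        BETA_HEADER: BETA_ID,  # The identifier is the header's value.
    }
    payload = {
        "model": model,
        "max_tokens": 1024,
        "messages": [{"role": "user", "content": prompt}],
        "fallbacks": "default",  # Top-level field in the JSON body.
    }
    return headers, json.dumps(payload)


headers, body = build_request("claude-opus-5-6", "Hello")
print(json.loads(body)["fallbacks"])  # default
```

Building the header and the parameter in one place keeps them from drifting apart, since this mode needs both. Authentication and the HTTP call itself are left out.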
