Nov 9, 2026

Fast mode is now available for Claude Fable 5.2

Up to 2.5 times the output speed, at $16 per million input tokens and $80 per million output tokens.

Feature: Fast mode
Department: Engineering

When you want Claude Fable 5.2 performance with less waiting, Fast mode generates output up to 2.5 times as fast. It's the same model with a faster setup, so quality doesn't change. It costs $16 per million input tokens and $80 per million output tokens.
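
To get a rough feel for those numbers, here's a minimal sketch that estimates the cost of one request and its best-case generation time. It assumes the prices are in US dollars and apply flat per token, with no discounts or other adjustments. The function names, token counts, and 60-second baseline are hypothetical.

```python
# Prices from the announcement, per million tokens (assumed to be US dollars).
INPUT_USD_PER_MTOK = 16
OUTPUT_USD_PER_MTOK = 80

# "Up to 2.5 times" is an upper bound, not a guaranteed speedup.
MAX_SPEEDUP = 2.5


def fast_mode_cost(input_tokens: int, output_tokens: int) -> float:
    """Hypothetical helper: flat-rate cost estimate for one request."""
    total = input_tokens * INPUT_USD_PER_MTOK + output_tokens * OUTPUT_USD_PER_MTOK
    return total / 1_000_000


def best_case_seconds(baseline_seconds: float) -> float:
    """Hypothetical helper: output generation time at the maximum speedup."""
    return baseline_seconds / MAX_SPEEDUP


# Hypothetical workload: 50,000 tokens in, 10,000 tokens out.
print(f"${fast_mode_cost(50_000, 10_000):.2f}")  # prints $1.60

# Hypothetical baseline: 60 seconds of output generation at standard speed.
print(best_case_seconds(60))  # prints 24.0
```

An output token costs five times as much as an input token, so in this example the 10,000 output tokens account for half the total.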

To use it, set speed: "fast" on a Messages API request, or run /fast while you're using Fable 5.2 in Claude Code 2.1.321 or later. On subscription plans, Fast mode runs on usage credits, and a Team or Enterprise Owner has to turn it on first.
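
For the API route, here's a minimal sketch of a request body with Fast mode toggled on, assuming speed is a top-level field alongside the usual model, max_tokens, and messages. The model ID is a placeholder and the helper is hypothetical. The sketch only builds the JSON and doesn't send it, so check the Messages API reference for the real model ID and any required headers.

```python
import json

# Placeholder, not a real model ID: substitute the ID for Claude Fable 5.2.
MODEL_ID = "<fable-5.2-model-id>"


def build_request(prompt: str, fast: bool = False) -> dict:
    """Hypothetical helper: assemble a single-turn Messages API request body."""
    body = {
        "model": MODEL_ID,
        "max_tokens": 1024,  # arbitrary illustrative limit
        "messages": [{"role": "user", "content": prompt}],
    }
    if fast:
        # Assumption: "speed" sits at the top level of the request body.
        body["speed"] = "fast"
    return body


# Serialize the body as it would be sent in an HTTP request.
payload = json.dumps(build_request("Summarize this changelog.", fast=True), indent=2)
print(payload)
```

Because the field is set per request, a wrapper like this can opt in only for the calls where speed is worth the Fast mode price.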
