Beta · May 12, 2026

Fast mode now supports Claude Opus 4.7

The fast mode research preview adds Claude Opus 4.7, with the same pricing, rate limits, and access as on Opus 4.6.

Feature: Fast mode
Department: Engineering
Account type: API

Fast mode, the research preview that generates output much faster at premium pricing, now runs on Claude Opus 4.7. To use it, set speed: "fast" with model: "claude-opus-4-7" and send the fast-mode-2026-02-01 beta header.
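
A minimal Python sketch of where those three settings might go in a request. Only the model name, the speed value, and fast-mode-2026-02-01 come from this update. The Messages endpoint URL, the x-api-key, anthropic-version, and anthropic-beta headers, speed as a top-level body field, and the ANTHROPIC_API_KEY environment variable follow the API docs, and the max_tokens value is illustrative. The build_fast_request helper is hypothetical.

```python
import json
import os
import urllib.request

# The Messages API endpoint; this update does not name a URL.
API_URL = "https://api.anthropic.com/v1/messages"


def build_fast_request(prompt: str, api_key: str) -> urllib.request.Request:
    """Hypothetical helper: build (but do not send) a fast mode request."""
    body = {
        "model": "claude-opus-4-7",  # from this update
        "speed": "fast",  # from this update; a top-level body field
        "max_tokens": 1024,  # arbitrary illustrative value
        "messages": [{"role": "user", "content": prompt}],
    }
    headers = {
        "content-type": "application/json",
        "x-api-key": api_key,  # API key header
        "anthropic-version": "2026-10-21",  # API version header
        # Value is from this update; beta names go in this header.
        "anthropic-beta": "fast-mode-2026-02-01",
    }
    return urllib.request.Request(
        API_URL,
        data=json.dumps(body).encode("utf-8"),
        headers=headers,
        method="POST",
    )


if __name__ == "__main__":
    # The key is read from this variable. Nothing is sent if it is unset.
    key = os.environ.get("ANTHROPIC_API_KEY")
    if key:
        request = build_fast_request("Say hello.", key)
        with urllib.request.urlopen(request) as response:
            print(json.load(response))
```

Building the request separately from sending it lets you check the model, speed, and header before making a call billed at premium pricing.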

Pricing, rate limits, and access match fast mode on Opus 4.6. Access is by waitlist.
