Beta · May 28, 2026

Fast mode for Claude Opus 4.8 costs a third of the earlier price

Claude Opus 4.8 runs at 2.5x speed in fast mode, at a third of what fast mode cost on earlier models.

Department: Engineering

Fast mode now supports Claude Opus 4.8 and runs the model at 2.5 times its normal speed. At $10 per million input tokens and $50 per million output tokens, it costs a third of what fast mode cost on earlier models.
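To see what those rates mean for a workload, here is a minimal sketch of the arithmetic. It assumes a bill made up of plain input and output tokens only, and it assumes the one-third ratio applies equally to both rates. The function names and token counts are hypothetical.

```python
from decimal import Decimal

# Fast mode rates for Opus 4.8, in USD per million tokens.
INPUT_USD_PER_MTOK = Decimal("10")
OUTPUT_USD_PER_MTOK = Decimal("50")

# Assumption: earlier fast mode cost 3x on both input and output tokens.
EARLIER_PRICE_MULTIPLIER = 3


def fast_mode_cost(input_tokens: int, output_tokens: int) -> Decimal:
    """Hypothetical helper: estimated USD cost at the Opus 4.8 fast mode rates."""
    total = input_tokens * INPUT_USD_PER_MTOK + output_tokens * OUTPUT_USD_PER_MTOK
    return total / 1_000_000


def earlier_fast_mode_cost(input_tokens: int, output_tokens: int) -> Decimal:
    """Hypothetical helper: the same workload at the implied earlier rates."""
    return EARLIER_PRICE_MULTIPLIER * fast_mode_cost(input_tokens, output_tokens)


# Made-up workload: 200,000 input tokens and 40,000 output tokens.
print(f"${fast_mode_cost(200_000, 40_000):.2f}")          # $4.00
print(f"${earlier_fast_mode_cost(200_000, 40_000):.2f}")  # $12.00
```

Because an output token costs five times as much as an input token, the 40,000 output tokens in this example cost the same $2 as the 200,000 input tokens.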

For now, it's a research preview, available only on the Claude API. In Claude Code, /fast now runs on Opus 4.8 by default. Fast mode for Opus 4.6 is deprecated, so you'll need to move those requests to Opus 4.8 or Opus 4.7.
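One way to picture that move is a small rewrite rule over your own request settings. This is only a sketch: it uses the Claude API model IDs and the "model" and "speed" request parameters, and the function name is a placeholder, so swap in whatever your code uses.

```python
# Claude API model IDs.
DEPRECATED_FAST_MODEL = "claude-opus-4-6"
FAST_MODE_TARGETS = {"claude-opus-4-8", "claude-opus-4-7"}


def migrate_fast_request(settings: dict, target: str = "claude-opus-4-8") -> dict:
    """Hypothetical helper: return a copy of settings, moved off Opus 4.6 fast mode."""
    if target not in FAST_MODE_TARGETS:
        raise ValueError(f"unsupported fast mode target: {target}")
    # "speed" and "model" are Messages API request fields.
    if settings.get("speed") == "fast" and settings.get("model") == DEPRECATED_FAST_MODEL:
        return {**settings, "model": target}
    # Anything else, including non-fast Opus 4.6 requests, is copied unchanged.
    return dict(settings)


print(migrate_fast_request({"model": "claude-opus-4-6", "speed": "fast"}))
# {'model': 'claude-opus-4-8', 'speed': 'fast'}
```

The rule checks both conditions because the deprecation described here covers fast mode for Opus 4.6, so requests that don't use fast mode are left alone.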
