Deprecated · Oct 30, 2026

Fast mode for Claude Opus 4.8 ends on November 30

After removal, fast mode requests to Claude Opus 4.8 return an error. Migrate to Claude Opus 5.5 to keep using fast mode.

Feature: Fast mode
Department: Engineering

Fast mode for Claude Opus 4.8 ends on November 30, 2026. After that date, requests to claude-opus-4-8 with speed: "fast" return an error, so any app that still sends them will start failing unless it is updated.

To keep using fast mode, change the model to claude-opus-5-5 and leave speed: "fast" as it is.
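As a minimal sketch of that change, assume your app builds its request parameters as a plain dictionary before sending them. The model IDs and the speed: "fast" setting come from this notice. In the Messages API, model and speed are top-level request parameters. The migrate_fast_request helper is for illustration, not part of any SDK.

```python
# Model IDs from this notice.
OLD_MODEL = "claude-opus-4-8"
NEW_MODEL = "claude-opus-5-5"


# Hypothetical helper, not an SDK function.
# "model" and "speed" are top-level Messages API request parameters.
def migrate_fast_request(params: dict) -> dict:
    """Return a copy of params, moving fast mode requests off the old model."""
    if params.get("model") == OLD_MODEL and params.get("speed") == "fast":
        # Swap only the model; "speed" and all other keys carry over unchanged.
        return {**params, "model": NEW_MODEL}
    # Any other request is returned as an unchanged copy.
    return dict(params)


before = {"model": OLD_MODEL, "speed": "fast"}
after = migrate_fast_request(before)
print(after)  # {'model': 'claude-opus-5-5', 'speed': 'fast'}
```

The sketch rewrites a request only when both the model and the speed setting match, since that is the combination this notice says will return an error.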
