
Fast mode now runs on Claude Opus 5 in research preview on the Claude API, at $10 per million input tokens and $50 per million output tokens. In Claude Code, /fast applies to Opus 5 and Opus 4.8.
Fast mode now runs on Claude Opus 5 at $10 and $50 per million tokens. Fast mode requests to Opus 4.7 now return an error. Opus 4.7 still works at standard speed.
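
To show what these rates and the Opus 4.7 change mean for a caller, here is a minimal sketch that estimates the cost of a fast mode request and falls back to standard speed on the client side. Only the $10 and $50 rates and the Opus 4.7 behavior come from the notes above. The function names are hypothetical, the model IDs and the "fast" and "standard" strings are the Messages API's `model` and `speed` values, and the estimate assumes no other pricing adjustments apply.

```python
from decimal import Decimal

# Fast mode rates for Opus 5, in USD per million tokens (from the notes).
INPUT_USD_PER_MTOK = Decimal("10")
OUTPUT_USD_PER_MTOK = Decimal("50")
TOKENS_PER_MTOK = 1_000_000

# Opus 5 is the only model the notes confirm for fast mode on the Claude API.
FAST_MODE_MODELS = {"claude-opus-5"}


def fast_mode_cost(input_tokens: int, output_tokens: int) -> Decimal:
    """Hypothetical helper: estimate the USD cost of one fast mode request."""
    total = input_tokens * INPUT_USD_PER_MTOK + output_tokens * OUTPUT_USD_PER_MTOK
    return total / TOKENS_PER_MTOK


def pick_speed(model: str, want_fast: bool) -> str:
    """Hypothetical helper: use fast mode only for models on the allowlist."""
    return "fast" if want_fast and model in FAST_MODE_MODELS else "standard"


# 20,000 input tokens cost $0.20 and 4,000 output tokens cost $0.20.
print(f"${fast_mode_cost(20_000, 4_000):.2f}")  # prints $0.40
print(pick_speed("claude-opus-4-7", want_fast=True))  # prints standard
```

Because output tokens cost five times as much as input tokens, 4,000 output tokens cost the same as 20,000 input tokens.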

Claude Opus 5 comes close to Claude Fable 5 at half the price, costs the same as Opus 4.8, and is the new default model on the Max plan.

Three new role-based Claude certifications are now available to Claude Partner Network members, joining Claude Certified Architect: Foundations.
In voice mode, you can now pick Claude Opus, Sonnet, or Haiku, use connected tools like Gmail and Slack, and speak in more languages.

Claude Security now runs in Claude Code as a beta plugin that finds and verifies vulnerabilities, then drafts patches for you to apply.

A new connector lets anyone ask Claude how AI is being used across occupations, tasks, and places.

You can now record your screen in Claude Cowork while you do a task, and Claude turns the recording into a skill that repeats your steps.
You can now buy a new Team plan with as few as two seats, down from five, so a small team can get a business plan.
In beta on Mac, Claude can now use logins stored in 1Password to finish browser tasks that need a sign-in, without seeing the password.
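
The 1Password note does not say how the sign-in is built. One general way to let an assistant sign in without seeing a password is a credential broker, sketched below as an illustration only, not as the 1Password integration. Every name here (make_sign_in, run_task, fake_submit, the dictionary standing in for a vault, and the example.com login) is hypothetical.

```python
from typing import Callable


def make_sign_in(
    vault: dict[str, tuple[str, str]],
    submit_login: Callable[[str, str, str], bool],
) -> Callable[[str], bool]:
    """Hypothetical broker: looks up and submits logins on the caller's behalf."""

    def sign_in(site: str) -> bool:
        login = vault.get(site)
        if login is None:
            return False  # no stored login for this site
        username, password = login
        # The password goes to the login form; only success or failure returns.
        return submit_login(site, username, password)

    return sign_in


def run_task(site: str, sign_in: Callable[[str], bool]) -> str:
    """Hypothetical assistant side: passes a site name, receives a boolean."""
    return f"signed in to {site}" if sign_in(site) else f"sign-in failed for {site}"


def fake_submit(site: str, username: str, password: str) -> bool:
    """Assumption: a stand-in for a real login form with one valid account."""
    return (site, username, password) == ("example.com", "ada", "s3cret")


sign_in = make_sign_in({"example.com": ("ada", "s3cret")}, fake_submit)
print(run_task("example.com", sign_in))  # prints signed in to example.com
```

A closure only shows the shape of the interface. Real isolation would need the broker to run outside the assistant's reach, for example in a separate process.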
