Fast mode for Claude Opus 5.5 leaves research preview

You no longer need to request access, and fast mode for Claude Opus 5.5 reaches Microsoft Foundry.

Feature: Fast mode
Department: Engineering
Account type: API

[Image: a Python code card sets speed="fast" on Opus 5.5; a Foundry JSON body uses claude-opus-5-5-fast]

You can now use fast mode with Claude Opus 5.5 without asking for access. The research preview is over for this model, so the fast-mode-2026-02-01 beta header is no longer needed, though nothing breaks if your code still sends it.
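
Here is a minimal sketch of a fast mode request with no beta header, using only the Python standard library. The model ID is claude-opus-5-5, and speed is a top-level field in the Messages API request body. The build_fast_request helper is hypothetical, and the max_tokens value is arbitrary.

```python
import json
import urllib.request

MESSAGES_URL = "https://api.anthropic.com/v1/messages"


def build_fast_request(api_key: str, prompt: str) -> urllib.request.Request:
    """Hypothetical helper: build (but do not send) a fast mode request."""
    body = {
        "model": "claude-opus-5-5",  # model ID for Opus 5.5
        "max_tokens": 1024,  # arbitrary value for this example
        "speed": "fast",  # top-level body field
        "messages": [{"role": "user", "content": prompt}],
    }
    headers = {
        "x-api-key": api_key,
        "anthropic-version": "2026-10-21",
        "content-type": "application/json",
        # No fast-mode-2026-02-01 beta header: Opus 5.5 no longer needs it.
    }
    return urllib.request.Request(
        MESSAGES_URL,
        data=json.dumps(body).encode("utf-8"),
        headers=headers,
        method="POST",
    )
```

To send it, pass the returned object to urllib.request.urlopen.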

The Start, Build, and Scale usage tiers each get a default fast mode rate limit for Opus 5.5. Fast mode for this model is also now available through Claude in Microsoft Foundry, for deployments hosted on Azure.
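
On Foundry, the JSON body uses claude-opus-5-5-fast. The sketch here assumes that name goes in the model field, that it selects fast mode without a separate speed field, and that the rest of the body follows the Messages API shape. The foundry_fast_body helper is hypothetical, and the endpoint and authentication are left out because they depend on your deployment.

```python
import json


def foundry_fast_body(prompt: str, max_tokens: int = 1024) -> str:
    """Hypothetical helper: serialize a Foundry fast mode request body."""
    body = {
        # Assumption: this name goes in "model" and selects fast mode by itself.
        "model": "claude-opus-5-5-fast",
        "max_tokens": max_tokens,  # 1024 is an arbitrary default
        # Assumption: messages follow the Messages API shape.
        "messages": [{"role": "user", "content": prompt}],
    }
    return json.dumps(body)
```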

On Claude Opus 5 and Claude Opus 4.8, fast mode is still a research preview, so keep the beta header on requests to those two models.
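
If your code calls several Opus models, one option is to attach the beta value only where it is still required. This sketch assumes the model IDs are claude-opus-5 and claude-opus-4-8 and that the value is sent in the anthropic-beta header. The fast_mode_headers helper is hypothetical.

```python
FAST_MODE_BETA = "fast-mode-2026-02-01"

# Assumption: model IDs for Opus 5 and Opus 4.8, still in research preview.
PREVIEW_MODELS = frozenset({"claude-opus-5", "claude-opus-4-8"})


def fast_mode_headers(model: str) -> dict:
    """Hypothetical helper: extra headers a fast mode request needs."""
    if model in PREVIEW_MODELS:
        # Assumption: the beta value travels in the anthropic-beta header.
        return {"anthropic-beta": FAST_MODE_BETA}
    # Any other model, such as Opus 5.5, gets no extra header.
    return {}
```

Merge the result into your existing request headers. Because Opus 5.5 still accepts the header, sending it to all three models also works and skips the lookup.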
