Files API, Skills API, and Enterprise user management are now out of beta

The Files API, the Skills API, and Enterprise user management are now stable APIs.

Account type: Enterprise, API
[Image: Python diff moving Files and Skills API calls off client.beta]

The Files API, the Skills API, and Enterprise user management are now out of beta, so you can build on all three as stable APIs.

Requests to /v1/files and /v1/skills no longer need beta headers, though requests that still send them keep working. The Admin API's group and custom role endpoints no longer need the ce-user-management header.
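Here is a minimal sketch of the header change for /v1/files and /v1/skills, using only the Python standard library to build requests without sending them. The two paths come from this update. The build_request helper, the API key, and the old beta header value are placeholders, so substitute the values your integration already uses.

```python
import urllib.request

BASE_URL = "https://api.anthropic.com"
AUTH_HEADER = "x-api-key"
BETA_HEADER = "anthropic-beta"
API_VERSION = "2026-10-21"


def build_request(path, api_key, legacy_beta=None):
    """Hypothetical helper: build (but do not send) a GET request."""
    headers = {AUTH_HEADER: api_key, "anthropic-version": API_VERSION}
    # The beta header is attached only if a caller still passes a value.
    if legacy_beta is not None:
        headers[BETA_HEADER] = legacy_beta
    return urllib.request.Request(BASE_URL + path, headers=headers, method="GET")


# Older style: still sends a beta header value.
old_files_req = build_request("/v1/files", "YOUR_KEY", legacy_beta="YOUR_OLD_BETA_VALUE")

# Stable style: no beta header on either endpoint.
files_req = build_request("/v1/files", "YOUR_KEY")
skills_req = build_request("/v1/skills", "YOUR_KEY")
```

Because requests with the old headers keep working, you can likely drop them one call site at a time rather than in a single cutover.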

The Files API also gains page-based pagination and an optional file expiration. Once a file expires, its content can no longer be retrieved through the API.
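One way a client might handle both changes is to walk the file list page by page and skip expired files before requesting their content. Each list response holds its files in data and the next cursor in next_page, and each file has an expires_at timestamp (RFC 3339) that is null when the file has no expiration. Both helper functions and the in-memory sample pages are hypothetical stand-ins, so check the API reference for the full response shape.

```python
from datetime import datetime, timezone


def iter_files(fetch_page):
    """Hypothetical helper: yield files from every page in order."""
    page = None  # No cursor yet, so fetch the first page.
    while True:
        body = fetch_page(page)
        yield from body["data"]
        page = body.get("next_page")  # null when there are no more results.
        if page is None:
            return


def is_retrievable(file, now):
    """Hypothetical helper: True if the file has no expiry or has not reached it."""
    expires_at = file.get("expires_at")  # RFC 3339 timestamp, or null.
    if expires_at is None:
        return True  # Expiration is optional.
    return now < datetime.fromisoformat(expires_at)


# Hypothetical in-memory pages standing in for responses from /v1/files.
PAGES = {
    None: {
        "data": [
            {"id": "file_a", "expires_at": None},
            {"id": "file_b", "expires_at": "2026-08-25T00:00:00+00:00"},
        ],
        "next_page": "p2",
    },
    "p2": {
        "data": [{"id": "file_c", "expires_at": "2026-10-01T00:00:00+00:00"}],
        "next_page": None,
    },
}

now = datetime(2026, 9, 1, tzinfo=timezone.utc)
retrievable = [f["id"] for f in iter_files(PAGES.get) if is_retrievable(f, now)]
print(retrievable)  # ['file_a', 'file_c']
```

Passing the fetch function in as an argument keeps the paging loop independent of the HTTP client. A file can still expire between the check and the download, so the download call should handle that failure too.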
