Transfer files with connectors

File transfers are now generally available: you can ask Claude to send your files to supported connected apps and save files from those apps.

Feature
Plugins

You can now ask Claude to send a file to a connected app (for example, to put a deck it made in your cloud storage) or to save a file the app offers. This works with directory connectors whose developers have added file support. Claude asks before it sends the first file to each app.

File transfers are generally available on the web, Claude Desktop, iOS, Android, and Claude Code, except Claude Code on the web. They're on for Pro, Max, and Ultra plans. On the Free plan, they work in chats only and are still rolling out. On Team and Enterprise plans, they stay off until an owner turns them on.
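
Availability depends on both the platform and the plan, so it can help to see the rules as one check. This is a minimal sketch of the rules as stated above, not a real Claude API. The function, its parameters, the platform and plan identifiers, and the status labels are all hypothetical names chosen for illustration.

```python
from enum import Enum


class Status(Enum):
    """Hypothetical labels for the availability states described above."""
    ON = "on"
    ROLLING_OUT = "rolling out"
    OFF = "off"


# Hypothetical identifiers. Claude Code on the web is deliberately absent.
SUPPORTED_PLATFORMS = {"web", "desktop", "ios", "android", "claude_code"}


def file_transfer_status(plan: str, platform: str, in_chat: bool = True,
                         owner_enabled: bool = False) -> Status:
    """Return file transfer availability (hypothetical helper, not an API)."""
    # An unsupported platform is off whatever the plan.
    if platform not in SUPPORTED_PLATFORMS:
        return Status.OFF
    if plan in {"pro", "max", "ultra"}:
        return Status.ON
    if plan == "free":
        # Chats only, and not yet available to everyone.
        return Status.ROLLING_OUT if in_chat else Status.OFF
    if plan in {"team", "enterprise"}:
        # Off until an owner turns the feature on.
        return Status.ON if owner_enabled else Status.OFF
    raise ValueError(f"unknown plan: {plan}")


print(file_transfer_status("team", "desktop").value)  # off
print(file_transfer_status("team", "desktop", owner_enabled=True).value)  # on
```

The platform check comes first on the assumption that no plan overrides the Claude Code on the web exception. The sketch covers plan and platform only; the connector itself still needs file support.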
