11 partner connectors for Claude for Financial Advisors
Eleven partner connectors are listed in the connector directory and included in the Claude for Financial Advisors plugin, covering areas such as research, fund data, alternatives, planning, and meeting context.
Earlier updates
A new GSA agreement gives government partners 40% off Claude
The discount covers Claude Enterprise, Claude for Government, and the Claude API, and extends to state, local, tribal, and territorial governments.
Claude Tag analytics show which skills get used
A new Skills view shows how often Claude runs each attached skill in Slack channels, so you can see which skills justify their share of your spend.
Type ultrathink to run one turn at xhigh effort
In the terminal, typing ultrathink in a prompt can raise that single turn to xhigh effort on supported models without changing your session's effort setting.
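Here is a minimal sketch of that per-turn scoping, not Claude's actual implementation. The function effort_for_turn, its parameters, and the "medium" session level are all hypothetical; only the ultrathink keyword and the xhigh level come from the update.

```python
# Hypothetical helper for illustration; not a real Claude API.
def effort_for_turn(prompt: str, session_effort: str, supports_xhigh: bool) -> str:
    """Pick the effort for one turn without modifying the session setting."""
    has_keyword = "ultrathink" in prompt
    if has_keyword and supports_xhigh:
        return "xhigh"  # applies to this turn only
    return session_effort  # otherwise use the session's own setting


session_effort = "medium"  # hypothetical session-level setting
prompts = ["ultrathink: why is this test flaky?", "now apply the fix"]
efforts = [effort_for_turn(p, session_effort, supports_xhigh=True) for p in prompts]
print(efforts)  # ['xhigh', 'medium']
```

Because the override applies to that turn only and doesn't change the session's setting, the second turn falls back to the session setting.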
Claude for Nonprofits adds a plugin for fundraising, marketing, and hiring
The plugin is a set of skills and connectors built with about 30 nonprofits. It is installed automatically for nonprofits on Team and Enterprise plans at no added cost.

Unified Claude is now generally available
Unified Claude, one experience for chat and Cowork, is now generally available for Claude Enterprise organizations after a public beta.
Enterprise custom roles now cover cloud sessions and Remote Control
Owners can control access to Claude Code cloud sessions and Remote Control by role.
The Monitor tool is now supported on Amazon Bedrock, Google Cloud, and Microsoft Foundry
The tool, which lets Claude watch logs and status as they change, now works on all three clouds and also works with telemetry turned off.
Claude Tag API is now available to manage Slack settings from code
New endpoints for Claude Enterprise, currently in beta, let you read and change Claude Tag settings on channels and workspaces.