May 5, 2026

Ten ready-to-run agents for financial services

Agent templates for pitchbooks, KYC screening, month-end close, and more, available as plugins or as Claude Managed Agents cookbooks.

Feature: Plugins
Department: Finance
[Image: Claude's plugin list with 10 finance agents: Pitch builder, KYC screener, Month-end closer, and more]

Firms can now start from a working agent for some of the most time-consuming work in financial services, such as building pitchbooks, screening know-your-customer (KYC) files, and closing the books at month-end. There are ten templates in all. Your team reviews and approves an agent's work before it goes to a client or gets filed.

Each template comes as a plugin for Claude Cowork and Claude Code on all paid plans, and as a cookbook for Claude Managed Agents if you want to run it programmatically. You'll find the templates in the financial services marketplace.
