Dec 1, 2026

Owners can now limit linked GitHub accounts in Claude Code on the web

In Claude Code on the web, Team and Enterprise Owners can now choose which GitHub organizations and personal accounts can be linked to their Claude organization.

Surface: Web
Department: IT and admins
Account type: Team, Enterprise

Owners on Team and Enterprise plans can now choose which GitHub organizations and personal accounts can be linked to their Claude organization. Only the accounts they allow can then be linked for Claude Code on the web.

The setting is off by default. To turn it on, go to Organization settings > Git providers. See the Claude Code release notes for more details.
