Beta | Dec 17, 2026

Usage and estimated spend views are now available in Claude for Government

Organization Owners in Claude for Government can now see usage and estimated spend, and pull the same figures through the Analytics API, both in beta.

Product: Claude
[Diagram: usage and estimated spend split by member, product, and model, with output to CSV and an API]

Organization Owners in Claude for Government can now open the Breakdown tab to see usage and estimated spend by member, product, and model, and download the figures as a CSV file. The tab is in beta, and nothing changes for members. Anthropic-managed seats show usage but no spend.

To bring usage and cost into your own tools, an admin can turn on the Analytics API under Settings > Config. The Analytics API is in beta and offers the same usage and cost endpoints as Claude Enterprise.

Tenant admins at eligible customers can see usage and estimated spend across their organizations on the Analytics page in the tenant admin portal. They can also create one tenant usage key that can read analytics across the organizations in their tenant. This view and the tenant usage key are both in beta.
