Oct 27, 2026

A new GSA agreement gives government partners 40% off Claude

The discount covers Claude Enterprise, Claude for Government, and the Claude API, and extends to state, local, tribal, and territorial governments.

Account type: Enterprise, API

Government agencies now get 40% off Claude Enterprise, Claude for Government, and the Claude API under a new agreement with the General Services Administration (GSA).

The discount applies today when agencies buy directly from us, and it will apply to purchases through cloud providers in the coming months. It also extends to state, local, tribal, and territorial governments.

Agencies aren't bound by a minimum spend and can pay for the usage they consume, so they can start without a large upfront commitment. A program to help agencies implement Claude will follow in the coming weeks.