Oct 29, 2026

Claude Haiku 5.5 replaces Haiku 4.5 in the model selector

Claude Haiku 4.5 is leaving the model selector for Free, Pro, and Max users today.

Product: Claude
Account type: Individual
[Image: Claude model menu open with Haiku 5.5 checked under Opus 5.5, Effort and More models]

We're removing Claude Haiku 4.5 from the model selector in chat, Claude Cowork, and Claude Design on the Free, Pro, and Max plans, including in Claude Desktop and Claude Mobile.

If Haiku 4.5 is your selected model, we switch you to Haiku 5.5. Nothing is deleted. Haiku 4.5 remains available in Claude Code, on Team and Enterprise plans, and on the Claude Platform API.
