HIPAA coverage for local Claude Code and Claude Cowork

Claude Code and Claude Cowork running locally can now be covered under Anthropic's business associate agreement on HIPAA-ready Enterprise plans, on request.

Account type: Enterprise

On HIPAA-ready Claude Enterprise plans, Claude Code and Cowork running on a member's own computer can now be covered under Anthropic's business associate agreement (BAA) without zero data retention. Members can also use Covered Models, such as Claude Fable 5, under the BAA.

Coverage applies to Claude Code (local mode) and Cowork (local mode), subject to the conditions in the article. Cloud sessions, IDE extensions, beta features, connectors, MCP servers, plugins, and skills aren't covered.

Coverage is available on request to organizations with an Anthropic account team. Ask your account team to make the HIPAA configuration available, then have the Primary Owner apply it. The configuration applies to the whole organization, and the Primary Owner can't remove it.
