HIPAA configuration is now self-serve

Eligible admins on Claude Enterprise and the Claude Platform can review the BAA and enable HIPAA settings in one flow.

Account type: Enterprise, API
[Image: Admin settings, Data and privacy: HIPAA configuration enabled, with BAA and guide links]

You can now get a Claude organization ready for HIPAA on your own. An eligible admin does it in one flow: review and accept the Business Associate Agreement (BAA), download the implementation guide, and enable the HIPAA configuration. Once enabled, the configuration can't be turned off.

Healthcare providers, health plans, and data processors can get started without waiting on a separate process.

The flow is available in both Claude Enterprise and the Claude Platform (API). Not every feature is covered, so check the lists in the Help Center and the API docs to see which ones are.
