Admins on Team and Enterprise plans can now open Home to see, on one page, what to do next for their organization.
Home is generally available on Team and Enterprise plans, rolling out from December 14.
Home puts next steps for your organization on one page.
Claude Enterprise admins can now use the generally available Plugins API to manage their organization's plugins from their own tools and release pipelines.
You can now move your own chats into your private projects, in beta on Pro, Max, and Ultra plans.
In the Claude app for iPhone, iPad, and Android, you can now ask Claude for a personal Home Screen widget, in beta on Pro, Max, and Ultra plans.

Admins at eligible Claude Enterprise organizations can now turn on Auto, a model router in beta that picks the model and effort level for each new chat in the unified Claude experience.

In VS Code, you can now ask Claude why a build failed without copying the terminal output into your prompt.

Developers can now pick up where they left off in Claude Code, and admins get new controls for Claude Code and Claude Desktop on third-party (3P).
Dispatch in Claude Cowork is now retired, but you can still save your Dispatch data from the Claude Desktop app for a limited time.
Uptime on the Claude status page is now calculated from the share of requests that succeed and is reported separately for each Claude API model class, claude.ai, and Claude Code.
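
A minimal sketch of request-based uptime, assuming it is simply successful requests divided by total requests for each component. This is not the status page's actual code: the function name, the record format, the "model-class-a" label, and the sample requests are all hypothetical, and the note does not say what counts as a success or what time window applies.

```python
from collections import Counter


def uptime_by_component(requests):
    """Hypothetical helper: percent of successful requests per component."""
    total, succeeded = Counter(), Counter()
    # Assumption: each record is a (component, succeeded) pair.
    for component, ok in requests:
        total[component] += 1
        if ok:
            succeeded[component] += 1
    # Only components with at least one request appear, so no division by zero.
    return {c: 100 * succeeded[c] / total[c] for c in total}


# Made-up sample data, for illustration only.
sample = [
    ("model-class-a", True), ("model-class-a", False),
    ("claude.ai", True), ("claude.ai", True),
    ("claude.ai", True), ("claude.ai", False),
    ("Claude Code", True), ("Claude Code", True),
]
uptime = uptime_by_component(sample)
print(uptime)  # {'model-class-a': 50.0, 'claude.ai': 75.0, 'Claude Code': 100.0}
```

Under this assumption, failures weigh in proportion to traffic, and reporting each component separately keeps failures in one component from being averaged away by the others.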
