Beta · Dec 14, 2026

Ask Claude for a Home Screen widget

In the Claude app for iPhone, iPad, and Android, you can now ask Claude for a personal Home Screen widget, in beta on Pro, Max, and Ultra plans.

Product: Claude
Surface: Mobile
Account type: Individual
[Image: a blue meeting widget showing "Budget review in 24:56" with "Join", on a plain phone screen against a sage green background]

You can now ask Claude in a chat to make a widget for your Home Screen. To get started, update the app.

After you allow access, the widget can use a connector or websites and can ask Claude, even when the app is closed. Asking Claude counts toward your usage limits first, then uses credits if you have them turned on.
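
Here's a minimal sketch of that order in Python, not how the app is actually built. The names (Billing, billing_source, usage_remaining, credits_on) are hypothetical. Counting usage as a single number is a simplification.

```python
from enum import Enum


class Billing(Enum):
    """Hypothetical labels for what a widget's request draws from."""
    USAGE_LIMIT = "usage_limit"
    CREDITS = "credits"


def billing_source(usage_remaining: int, credits_on: bool) -> Billing | None:
    """Hypothetical helper: pick what one widget request counts against."""
    # Usage limits come first (simplified here to a single count).
    if usage_remaining > 0:
        return Billing.USAGE_LIMIT
    # Credits apply only after the limit is reached, and only if turned on.
    if credits_on:
        return Billing.CREDITS
    return None


print(billing_source(usage_remaining=0, credits_on=True).value)  # prints "credits"
```

In this sketch, turning credits on changes nothing until the usage limit is reached.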

Widgets are in beta for Pro, Max, and Ultra plans in the Claude app for iPhone and iPad (iOS 26.4 and later) and Android (Android 12 and later).
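
Those requirements can be sketched as a simple check in Python. The plans and minimum versions come from this update; the names (widgets_available, parse_version, BETA_PLANS, MIN_OS) are hypothetical, and the sketch assumes numeric, dot-separated version strings and an up-to-date app.

```python
# Plans and minimum OS versions listed in this update (names are hypothetical).
BETA_PLANS = {"Pro", "Max", "Ultra"}
MIN_OS = {"iPhone": (26, 4), "iPad": (26, 4), "Android": (12,)}


def parse_version(text: str) -> tuple:
    """Turn "26.4" into (26, 4). Assumption: digits and dots only."""
    return tuple(int(part) for part in text.split("."))


def widgets_available(plan: str, device: str, os_version: str) -> bool:
    """Hypothetical check: both the plan and the OS version must qualify."""
    minimum = MIN_OS.get(device)
    if minimum is None or plan not in BETA_PLANS:
        return False
    # Tuples compare part by part, starting with the major version.
    return parse_version(os_version) >= minimum


print(widgets_available("Pro", "iPhone", "26.4"))  # prints True
print(widgets_available("Max", "Android", "11"))   # prints False
```

Comparing versions as tuples of integers, rather than as text, keeps a version like 26.10 correctly ordered after 26.4.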

Update, December 21: On iPhone and iPad, you can now add a widget to your Lock Screen and run its main action, like logging a glass of water, from Control Center, a Lock Screen button, or the Action button. If a widget doesn't have a Lock Screen version or a control, ask Claude to add one.
