Long idle conversations get summarized in VS Code and the desktop app

Conversations of 200K tokens or more left idle for about an hour are summarized, so your next message sends the summary.

Surface: Desktop, IDE
Department: Engineering

[Image: VS Code panel: an idle chat was compacted using a summary written while you were away]

Idle compaction also runs in the VS Code extension, and in Claude Desktop's Code tab for sessions on your machine or over SSH.

Leave a conversation of 200K tokens or more idle for about an hour and it gets summarized. If the prompt cache has expired by the time you return, your next message sends the summary instead of the whole conversation.
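
Here's a rough model of that rule, not the product's actual code. The function and parameter names are hypothetical, and "about an hour" is rounded to 60 minutes.

```python
# Illustrative model only; all names here are hypothetical.
TOKEN_THRESHOLD = 200_000  # "200K tokens or more"
IDLE_MINUTES = 60          # "about an hour", rounded to 60 minutes


def next_message_sends(tokens: int, idle_minutes: float, cache_expired: bool) -> str:
    """Return "summary" when the idle compaction rule applies to the next message."""
    # The conversation gets summarized when it is both large and idle long enough.
    summarized = tokens >= TOKEN_THRESHOLD and idle_minutes >= IDLE_MINUTES
    # If the prompt cache has expired, the summary is sent instead of the whole conversation.
    if summarized and cache_expired:
        return "summary"
    # The rule doesn't cover any other case.
    return "rule does not apply"


print(next_message_sends(250_000, 90, cache_expired=True))   # summary
print(next_message_sends(150_000, 90, cache_expired=True))   # rule does not apply
```

In this model all three conditions have to hold, so the rule doesn't apply to a 150K-token conversation no matter how long it sits idle.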

You'll see a notice saying the chat was compacted using a summary written while you were away. To turn idle compaction off, set idleCompaction to false in settings.json.
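
If you'd rather script that change, here's a minimal sketch. It assumes idleCompaction is a top-level key and that settings.json is plain JSON with no comments; the helper name is hypothetical, and you supply the path to your own file.

```python
import json
from pathlib import Path


def disable_idle_compaction(settings_path: Path) -> dict:
    """Hypothetical helper: set idleCompaction to false, keeping other settings."""
    settings = {}
    if settings_path.exists():
        # Assumption: the file is plain JSON, so json.loads can parse it.
        settings = json.loads(settings_path.read_text(encoding="utf-8"))
    # Assumption: the key sits at the top level. Python's False is written as JSON false.
    settings["idleCompaction"] = False
    settings_path.write_text(json.dumps(settings, indent=2) + "\n", encoding="utf-8")
    return settings
```

Reading the file before writing it back keeps your other settings intact. The value is the JSON boolean false, not the string "false".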
