In-app surveys ask your team how Claude is helping

Now generally available for Claude Enterprise. Members see a short card at a natural break, and admins choose the questions and who gets them.

Department: IT and admins
Account type: Enterprise

In-app surveys are now generally available for Claude Enterprise. Members see a short card at a natural break in their work: after a reply in chat, between tasks in Cowork, or after Claude finishes responding in Claude Code.

The default questions focus on value, such as the most valuable thing someone has done with Claude recently and what would break or slow down first if the team lost access tomorrow. Admins can change or remove questions and choose who gets a survey, when it runs, and where it appears.

Responses appear as they arrive and can be exported as a CSV that includes each respondent's email address. Surveys can now be enabled for organizations that use customer-managed encryption keys, but they aren't currently available with a HIPAA configuration.
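
Because the export includes email addresses, an admin may want to summarize it without them before sharing results. Here is a minimal sketch for the export's layout of one row per response and one column per question. The summarize helper, the sample headers, and the sample rows are placeholders, so pass the question headers from a real export.

```python
import csv
import io
from collections import defaultdict


def summarize(csv_file, questions):
    """Hypothetical helper: count responses and group answers by question."""
    responses = 0
    answers = defaultdict(list)
    # One row per response, with one column per question.
    for row in csv.DictReader(csv_file):
        responses += 1
        # Only the question columns are read, so emails are not returned.
        for question in questions:
            answer = (row[question] or "").strip()
            if answer:  # Skip questions left blank.
                answers[question].append(answer)
    return responses, dict(answers)


# Placeholder headers and rows for illustration only, not real survey data.
SAMPLE = """submitted,email,group,surface,Most valuable use,What breaks first
2026-10-29,a@example.com,Finance,chat,Drafting reports,
2026-10-29,b@example.com,Engineering,Cowork,Code review,Release notes
"""

count, by_question = summarize(
    io.StringIO(SAMPLE), ["Most valuable use", "What breaks first"]
)
print(count, by_question)
```

To run it on a downloaded file, pass an open file instead, for example open(path, newline="", encoding="utf-8"). Free-text answers can still identify people, so they may need a read-through before sharing.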
