Beta · Aug 5, 2026

Your security tools can now check prompts before they reach Claude

Each governed prompt in claude.ai, Cowork, and Claude Code waits for your AI security server's allow or deny verdict.

Department: Security
Account type: Enterprise
[Image: Inference hooks settings with Enforce verdicts on, sending prompts to your endpoint first]

Your data loss prevention tools can now check prompts before they reach Claude.

Point Claude at your organization's AI security server, and each governed prompt across claude.ai, Cowork, and Claude Code is held until the server returns an allow or deny verdict based on the policies your compliance team already has.
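To make the allow-or-deny step concrete, here is a minimal sketch of the decision logic such a server might run on a prompt's text. The decide function and both rules are hypothetical stand-ins.

```python
import re

# Hypothetical rules standing in for your compliance team's existing policies.
DENY_RULES = [
    ("us-ssn", re.compile(r"\b\d{3}-\d{2}-\d{4}\b")),
    ("confidential-marking", re.compile(r"\bcompany confidential\b", re.IGNORECASE)),
]


def decide(prompt: str) -> tuple:
    """Deny on the first matching rule; allow if no rule matches."""
    for name, pattern in DENY_RULES:
        if pattern.search(prompt):
            return ("deny", name)
    return ("allow", None)


print(decide("Summarize this meeting"))  # ('allow', None)
print(decide("SSN 123-45-6789"))  # ('deny', 'us-ssn')
```

A real server would likely call your data loss prevention engine in place of the regular expressions. Because the prompt waits on the verdict, time spent in this check adds to the user's wait.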

Requests to your server are signed, failure handling is configurable, and every denial lands in the compliance Activity Feed. Inference hooks are in beta for Enterprise organizations, and setup requires the Owner or Primary Owner role.
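A signature lets your server reject requests it cannot authenticate. The signature is an HMAC-SHA256 over the webhook-id header value, the webhook-timestamp header value, and the raw request body, joined with periods. The key is the base64-decoded secret without its whsec_ prefix, and the digest is base64-encoded and prefixed with v1, in the webhook-signature header. The secret, the sample values, and the sign and is_authentic helpers are this sketch's own.

```python
import base64
import hashlib
import hmac


def sign(secret: str, message_id: str, timestamp: str, body: bytes) -> bytes:
    # HMAC-SHA256 over "id.timestamp.body", base64-encoded, prefixed with "v1,".
    key = base64.b64decode(secret.removeprefix("whsec_"))
    payload = f"{message_id}.{timestamp}.".encode() + body
    return b"v1," + base64.b64encode(hmac.new(key, payload, hashlib.sha256).digest())


def is_authentic(
    secret: str, message_id: str, timestamp: str, body: bytes, signatures: str
) -> bool:
    """Recompute the signature over the raw bytes and compare it."""
    expected = sign(secret, message_id, timestamp, body)
    # compare_digest is designed to resist timing analysis, unlike ==.
    return any(
        hmac.compare_digest(expected, candidate.encode())
        for candidate in signatures.split()
    )


secret = "whsec_" + base64.b64encode(b"placeholder-secret").decode()  # placeholder value
message_id = "example-id"  # stands in for the webhook-id header
timestamp = "1785888000"  # stands in for the webhook-timestamp header
body = b"raw request body"  # placeholder value
signature = sign(secret, message_id, timestamp, body).decode()  # stands in for the sender's signature

print(is_authentic(secret, message_id, timestamp, body, signature))  # True
print(is_authentic(secret, message_id, timestamp, body + b" ", signature))  # False
```

The check runs on the raw bytes before any parsing, since re-serializing the body can change whitespace or key order and invalidate the signature.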
