Beta · Dec 4, 2026

Inference hooks can now check uploaded files

File checks, now in beta for Inference hooks, let your organization's endpoint deny covered file uploads in claude.ai before Claude stores them.

Product: Claude
Department: Security
Account type: Enterprise

Inference hooks can now check files uploaded in chats and classic projects in claude.ai. Your organization's endpoint can use a file's details, Microsoft sensitivity label, or content to allow or deny it before Claude stores it.
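
To illustrate the kind of decision an endpoint might make, here is a minimal sketch that checks those three inputs in turn. It covers only the policy logic, not the HTTP handling. Every name and value in it is a hypothetical assumption: the UploadedFile fields, the check_file function, the "allow" and "deny" strings, the size limit, the blocked extensions, the label name, and the content pattern. It does not reflect the actual Inference hooks request or response format.

```python
import re
from dataclasses import dataclass
from typing import Optional, Tuple

# Hypothetical policy values: substitute your organization's own rules.
MAX_SIZE_BYTES = 25 * 1024 * 1024
BLOCKED_EXTENSIONS = (".pem", ".key")
BLOCKED_LABELS = {"highly confidential"}  # stored lowercase for comparison
PRIVATE_KEY = re.compile(r"-----BEGIN [A-Z ]*PRIVATE KEY-----")


@dataclass
class UploadedFile:
    """Hypothetical shape of an upload; not the real Inference hooks payload."""
    name: str
    size_bytes: int
    sensitivity_label: Optional[str] = None  # Microsoft sensitivity label, if any
    text: Optional[str] = None  # file content as text, if available


def check_file(upload: UploadedFile) -> Tuple[str, str]:
    """Return a hypothetical (decision, reason) pair; the first failed check denies."""
    # 1. File details: extension and size.
    if upload.name.lower().endswith(BLOCKED_EXTENSIONS):
        return "deny", "blocked file extension"
    if upload.size_bytes > MAX_SIZE_BYTES:
        return "deny", "file too large"

    # 2. Sensitivity label, compared case-insensitively; unlabeled files pass this step.
    label = (upload.sensitivity_label or "").strip().lower()
    if label in BLOCKED_LABELS:
        return "deny", "blocked sensitivity label"

    # 3. Content: look for a PEM private key header.
    if upload.text and PRIVATE_KEY.search(upload.text):
        return "deny", "private key found in content"

    return "allow", "all checks passed"


print(check_file(UploadedFile("notes.txt", 1024, text="Meeting notes")))
# ('allow', 'all checks passed')
print(check_file(UploadedFile("plan.docx", 2048, "Highly Confidential")))
# ('deny', 'blocked sensitivity label')
```

The sketch runs the inexpensive detail and label checks first, so content is scanned only for files that pass both. A stricter policy could also deny files that carry no label.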

File checks are in beta on Claude Enterprise and are off by default. To enable them, an Owner turns on "Check files" in Organization settings > Data and privacy > Inference hooks. See the docs for more details.
