Inference hooks, which check prompts before they reach Claude, are now out of beta

Department: Security
Account type: Enterprise
[Image: Inference hooks admin page under Data and privacy, with Enforce verdicts switched on]

Inference hooks are now out of beta for Claude Enterprise organizations. A hook sends each governed prompt to an AI security server that you or your security vendor run, then waits for an allow or deny verdict before inference starts.
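To picture the security server's side of that exchange, here is a minimal sketch. Anthropic sends an HTTPS `POST` whose body carries the conversation transcript, and the server responds with HTTP 200 and a JSON verdict: `action` is `allow` or `deny`, and a denial can carry a `deny_reason`. The sketch scans the whole request body as text; the port and both rules are hypothetical. Simple regex matching stands in for whatever detection a real AI security server uses.

```python
import json
import re
from http.server import BaseHTTPRequestHandler, HTTPServer

# Hypothetical policy: (pattern, reason returned when the pattern matches).
RULES = [
    (re.compile(r"-----BEGIN [A-Z ]*PRIVATE KEY-----"),
     "Prompt contains a private key."),
    (re.compile(r"\b\d{3}-\d{2}-\d{4}\b"),
     "Prompt appears to contain a US Social Security number."),
]


def decide(text: str) -> dict:
    """Deny on the first matching rule, otherwise allow."""
    for pattern, reason in RULES:
        if pattern.search(text):
            return {"action": "deny", "deny_reason": reason}
    return {"action": "allow"}


class HookHandler(BaseHTTPRequestHandler):
    def do_POST(self):
        # The request body carries the conversation transcript.
        length = int(self.headers.get("Content-Length", 0))
        text = self.rfile.read(length).decode("utf-8", errors="replace")
        body = json.dumps(decide(text)).encode("utf-8")
        self.send_response(200)
        self.send_header("Content-Type", "application/json")
        self.send_header("Content-Length", str(len(body)))
        self.end_headers()
        self.wfile.write(body)


def serve(port: int = 8080) -> None:
    # Binds to localhost only, for local experiments (hypothetical port).
    HTTPServer(("127.0.0.1", port), HookHandler).serve_forever()


print(decide("Summarize this memo"))  # {'action': 'allow'}
```

Calling `serve()` starts the local endpoint. Keeping `decide` separate from the HTTP handler lets you test the policy on its own. The sketch leaves out TLS, caller authentication, and input validation, which a deployed server would need.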

A denied request never reaches the model, and the person who sent it sees the reason your server gave.
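That ordering can be modeled in a few lines. This is an illustration of the behavior described here, not Anthropic's implementation: `Verdict`, `handle`, and both stub functions are hypothetical.

```python
from typing import Callable, NamedTuple


class Verdict(NamedTuple):
    # Local stand-in for the security server's answer.
    allow: bool
    reason: str = ""


def handle(prompt: str,
           check: Callable[[str], Verdict],
           infer: Callable[[str], str]) -> str:
    verdict = check(prompt)  # get the verdict before anything else runs
    if not verdict.allow:
        # Return early: infer() is never called and the sender sees the reason.
        return verdict.reason
    return infer(prompt)


model_calls = []  # records every prompt that reaches the stub model


def stub_check(prompt: str) -> Verdict:
    # Hypothetical rule standing in for the security server.
    if "confidential" in prompt.lower():
        return Verdict(False, "Confidential material is not allowed.")
    return Verdict(True)


def stub_infer(prompt: str) -> str:
    # Hypothetical stand-in for the model.
    model_calls.append(prompt)
    return "model response"


print(handle("Draft a greeting", stub_check, stub_infer))
# model response
print(handle("Summarize this confidential plan", stub_check, stub_infer))
# Confidential material is not allowed.
print(model_calls)
# ['Draft a greeting']
```

Because the reason is shown to the sender, it helps to write it as something they can act on.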

The hook runs on Anthropic's servers, so it applies across supported Claude products with nothing to install on anyone's device. Shadow mode, a rollout percentage, and role exclusions let you turn on enforcement at your own pace. Owners and Primary Owners configure the hook.
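One way to picture the three rollout controls together is sketched here: excluded roles skip the check, the rollout percentage sets the share of requests that are inspected, and shadow mode records verdicts without blocking. `HookConfig`, the helper functions, and the role names are the example's own.

```python
import random
from dataclasses import dataclass


@dataclass(frozen=True)
class HookConfig:
    # Example settings mirroring the three controls.
    shadow_mode: bool
    rollout_percentage: int  # 0 to 100
    excluded_roles: frozenset = frozenset()


def bucket() -> int:
    """Draw a number in the range 0 to 99 for one request."""
    return random.randrange(100)


def treatment(cfg: HookConfig, role: str) -> str:
    """Return "skip", "shadow", or "enforce" for one request."""
    if role in cfg.excluded_roles:
        return "skip"  # excluded role
    if bucket() >= cfg.rollout_percentage:
        return "skip"  # request falls outside the rollout percentage
    # Shadow mode records the verdict but never blocks the request.
    return "shadow" if cfg.shadow_mode else "enforce"


cfg = HookConfig(shadow_mode=True, rollout_percentage=100,
                 excluded_roles=frozenset({"auditor"}))
print(treatment(cfg, "member"))   # shadow
print(treatment(cfg, "auditor"))  # skip
```

The rollout percentage is the percentage of requests that are inspected, and while shadow mode is on, requests are never blocked.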
