Beta · Nov 24, 2026

Install Claude artifacts as apps

Install a Claude artifact as a desktop app on Mac or Windows, with its own icon and window, now in beta.

Product: Claude
Feature: Artifacts
Surface: Desktop
[Image: Artifact menu open on "Install as app", beside a Team planner artifact in its own app window]

Installing a Claude artifact as a desktop app is now rolling out in beta. To install an artifact, select "Install as app" in its menu.

Installing artifacts as apps is available on all plans in Claude Desktop on Mac and Windows. On Team plans, it's on by default, though some organizations start with it off. On Enterprise plans, it's off until an Owner turns it on. On both Team and Enterprise plans, full access to the computer is off until an admin turns it on.

Organizations with HIPAA-ready configurations or hybrid deployments can't install artifacts as apps, and installed apps aren't covered by zero data retention.
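
The availability rules above can be read as a small decision procedure. Here is a minimal sketch, assuming hypothetical names throughout (`Plan`, `Account`, `can_install`, `full_access_allowed`, and every field). It only restates the rules in this update and is not a Claude API or the product's actual logic. In the sketch, a Team organization that starts with the feature off has `install_setting=False`.

```python
from dataclasses import dataclass
from enum import Enum
from typing import Optional


# All names below are hypothetical, for illustration only.
class Plan(Enum):
    TEAM = "team"
    ENTERPRISE = "enterprise"
    OTHER = "other"  # stands in for every other plan


@dataclass(frozen=True)
class Account:
    plan: Plan
    platform: str  # Claude Desktop platform, e.g. "mac" or "windows"
    hipaa_ready: bool = False
    hybrid_deployment: bool = False
    # None means the plan default applies; True/False means on or off for this organization.
    install_setting: Optional[bool] = None
    full_access_enabled: bool = False  # True once an admin turns it on


def can_install(account: Account) -> bool:
    """Return whether "Install as app" should be usable."""
    if account.platform not in {"mac", "windows"}:
        return False
    # These deployments are excluded regardless of plan or settings.
    if account.hipaa_ready or account.hybrid_deployment:
        return False
    if account.plan is Plan.TEAM:
        # On by default, though some organizations start with it off.
        return account.install_setting is not False
    if account.plan is Plan.ENTERPRISE:
        # Off until an Owner turns it on.
        return account.install_setting is True
    return True


def full_access_allowed(account: Account) -> Optional[bool]:
    """Return full-access status, or None where this update doesn't say."""
    if account.plan in (Plan.TEAM, Plan.ENTERPRISE):
        return account.full_access_enabled
    return None
```

In this sketch, `can_install(Account(Plan.TEAM, "mac"))` is `True`, while `can_install(Account(Plan.ENTERPRISE, "mac"))` stays `False` until `install_setting=True` is set. The exclusions are checked before the plan defaults, so no setting overrides them.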
