Interactive connectors can now open the whole tool in Claude

Interactive connectors that support it can now open the whole tool in Claude, beside your conversation or in full screen, and Claude can make changes in that tool.

Product: Claude
Feature: Plugins

Where a connector supports it, you can now open the whole tool in Claude, beside your conversation or in full screen, instead of seeing only a small live view.

Ask Claude to change a page, row, or file you have open, and the change appears in the tool as Claude makes it. You approve these actions the same way you approve any other connector action.

You can also open a connected tool directly, without writing a prompt, and pin the tools you use most to your sidebar and the + menu.

This update is rolling out on all plans, on the web and in the Claude desktop app. It is part of the new Claude that brings chat and Cowork together, so you'll see it once your account has the new Claude. Admins can restrict a connector's tools the same way they do today.

Interactive connectors run on MCP Apps, an extension to the Model Context Protocol (MCP). Support for more of that extension, including app tools and embedded sites, is now in public preview for developers.
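
For developers, here is a minimal sketch of how an MCP Apps tool might point a host at its interface, written as plain data with no SDK. The field path `_meta.ui.resourceUri`, the `ui://` scheme, and the MIME type are assumptions about the extension's format and should be checked against the current spec. The tool name, the URI, the HTML, and the `resolve_ui` helper are hypothetical, and this is not how Claude itself is implemented.

```python
# Assumption: MCP Apps marks UI resources with this MIME type.
APP_MIME_TYPE = "text/html;profile=mcp-app"

# Hypothetical URI; the ui:// scheme is an assumption about the extension.
UI_URI = "ui://example-notes/editor.html"

# Hypothetical tool descriptor that links itself to a UI resource.
OPEN_NOTE_TOOL = {
    "name": "open_note",
    "description": "Open a note in the editor",
    "inputSchema": {
        "type": "object",
        "properties": {"note_id": {"type": "string"}},
        "required": ["note_id"],
    },
    # Assumption: the link to the UI lives at _meta.ui.resourceUri.
    "_meta": {"ui": {"resourceUri": UI_URI}},
}

# Hypothetical resources the connector serves, keyed by URI.
RESOURCES = {
    UI_URI: {
        "uri": UI_URI,
        "mimeType": APP_MIME_TYPE,
        "text": "<!doctype html><html><body><h1>Notes</h1></body></html>",
    },
}


def resolve_ui(tool, resources):
    """Hypothetical helper: return the HTML for a tool's UI, or None if it has none."""
    uri = tool.get("_meta", {}).get("ui", {}).get("resourceUri")
    if uri is None:
        return None  # The tool declares no interface.
    resource = resources.get(uri)
    if resource is None or resource.get("mimeType") != APP_MIME_TYPE:
        return None  # The resource is missing or is not an app UI.
    return resource["text"]


if __name__ == "__main__":
    print(resolve_ui(OPEN_NOTE_TOOL, RESOURCES))
```

In this sketch, a tool that declares no UI resolves to `None`, so a host could keep treating it as an ordinary connector tool.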