Intuit QuickBooks in Claude is now available

You can now add the Intuit QuickBooks plugin in Claude to categorize transactions, reconcile accounts, and manage bills in QuickBooks.

Product: Claude
Feature: Plugins

With the plugin, you can categorize QuickBooks transactions, match them to invoices and bills, reconcile accounts against bank statements, and pull profit and loss or cash flow reports. To start, go to Plugins, search for QuickBooks, select Intuit QuickBooks, and click Add.

The plugin is available on all plans in the US, on web and desktop. You control when Claude asks for confirmation before making changes in QuickBooks, and some settings let it make changes without asking.
