Beta | Dec 9, 2026

IP Allowlist API is now available in beta

Claude Enterprise and Claude Console organizations can now manage their IP allowlist with the Admin API, in beta.

Account type: Enterprise, API

You can now read and replace your organization's IP allowlist through the Admin API. To start, read the current list by sending GET /v1/organizations/ip_allowlist with the admin-ip-allowlist-2026-10-22 beta header, as described in the IP Allowlist API docs.
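A minimal sketch of that first read, using only the Python standard library. The path and the beta value come from this announcement. The base URL, the header names (x-api-key, anthropic-version, anthropic-beta), and the version value come from the Claude API docs. The ANTHROPIC_ADMIN_KEY variable and both function names are hypothetical.

```python
import json
import os
import urllib.request

# The Claude API host.
BASE_URL = "https://api.anthropic.com"
# Path and beta value as given in the announcement.
ALLOWLIST_PATH = "/v1/organizations/ip_allowlist"
BETA = "admin-ip-allowlist-2026-10-22"


def build_read_request(admin_key, base_url=BASE_URL):
    """Hypothetical helper: build (but do not send) the GET request."""
    return urllib.request.Request(
        base_url + ALLOWLIST_PATH,
        headers={
            # Claude API header names and the latest API version.
            "x-api-key": admin_key,
            "anthropic-version": "2026-10-21",
            "anthropic-beta": BETA,
        },
        method="GET",
    )


def read_ip_allowlist(admin_key):
    """Hypothetical helper: send the request and decode the body."""
    request = build_read_request(admin_key)
    with urllib.request.urlopen(request, timeout=30) as response:
        # Assumption: the body is JSON. No particular fields are assumed.
        return json.load(response)


if __name__ == "__main__":
    # Hypothetical variable name; the request is sent only when it is set.
    key = os.environ.get("ANTHROPIC_ADMIN_KEY")
    if key:
        print(json.dumps(read_ip_allowlist(key), indent=2))
    else:
        print("Set ANTHROPIC_ADMIN_KEY to read the current allowlist.")
```

The sketch prints the response as is rather than picking out fields, since the API may change during the beta. Saving that output before you replace the list also gives you a record of the previous entries.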

The IP Allowlist API is available to eligible Claude Enterprise and Claude Console organizations and may change during the beta.
