Beta · Nov 5, 2026

Set up your own IP allowlist in the Claude Console

Refuse requests to covered services from addresses not on your list, which limits where a leaked API key can be used. In beta.

Department: Security
Account type: Enterprise, API
[Image: Claude Console Security page with the IP allowlist on, listing three allowed addresses]

You can now limit where your organization's API keys work by setting up an IP allowlist in the Claude Console. If a key leaks, requests to covered services from addresses outside your list are refused, which makes the key much harder to use. Add IPv4 and IPv6 addresses or CIDR ranges, up to 1,000 per organization.
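Before entering a list in the Console, it can help to check locally which addresses it would cover. This is a minimal sketch using Python's standard ipaddress module. It assumes ordinary CIDR matching and that the 1,000 limit counts each address or range as one entry. The function names are hypothetical, the addresses come from ranges reserved for documentation, and none of this is Anthropic's implementation or API.

```python
import ipaddress

# Per-organization limit; assumes each address or range counts as one entry.
MAX_ENTRIES = 1000


def parse_allowlist(entries):
    """Hypothetical helper: turn addresses and CIDR ranges into networks."""
    if len(entries) > MAX_ENTRIES:
        raise ValueError(f"{len(entries)} entries exceeds the limit of {MAX_ENTRIES}")
    # A bare address becomes a /32 (IPv4) or /128 (IPv6) network.
    # A range with host bits set, such as 203.0.113.5/24, raises ValueError.
    return [ipaddress.ip_network(entry) for entry in entries]


def is_allowed(address, networks):
    """Hypothetical helper: True if any entry covers the address."""
    ip = ipaddress.ip_address(address)
    # An IPv4 address never matches an IPv6 network, and vice versa.
    return any(ip in network for network in networks)


# Placeholder entries from ranges reserved for documentation.
allowlist = parse_allowlist(["203.0.113.0/24", "198.51.100.7", "2001:db8::/48"])

print(is_allowed("203.0.113.42", allowlist))  # True: inside the /24 range
print(is_allowed("198.51.100.8", allowlist))  # False: only .7 is listed
print(is_allowed("2001:db8::1", allowlist))   # True: inside the IPv6 range
```

In this sketch an IPv4 entry never covers an IPv6 address, so a network that sends traffic over both would need an entry for each.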

An allowlist limits where a key works but not how long it works, so pair it with a short key expiration or Workload Identity Federation. IP allowlists are in beta. Claude Enterprise admins can manage their own allowlists the same way, without going through Anthropic.
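A toy model can show why location and time are separate limits. It assumes a request succeeds only when it comes from a listed address and the key has not expired. The function name, address range, and 30-day lifetime are hypothetical, and the real checks may differ.

```python
import ipaddress
from datetime import datetime, timedelta, timezone

# Placeholder range reserved for documentation.
ALLOWED = ipaddress.ip_network("203.0.113.0/24")


def key_works(source_ip, now, expires_at=None):
    """Hypothetical model: the allowlist limits where, expiration limits when."""
    right_place = ipaddress.ip_address(source_ip) in ALLOWED
    right_time = expires_at is None or now < expires_at
    return right_place and right_time


issued = datetime(2026, 11, 5, tzinfo=timezone.utc)
year_later = issued + timedelta(days=365)
expiry = issued + timedelta(days=30)  # assumed lifetime, for illustration only

# Outside the list: refused even while the key is fresh.
print(key_works("198.51.100.9", issued, expiry))      # False
# Inside the list with no expiration: still works a year later.
print(key_works("203.0.113.10", year_later))          # True
# Inside the list with a 30-day expiration: no longer works.
print(key_works("203.0.113.10", year_later, expiry))  # False
```

The second case is the gap an allowlist alone leaves open: in this model, anyone who holds the leaked key and can send traffic from a listed address keeps access indefinitely.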

Earlier updates

Nov 5, 2026
Nov 4, 2026
Nov 3, 2026

Plugins auto-connect at Claude login

In beta, on eligible plans, plugins an admin sets up now connect automatically when members with a matching email log in to Claude, with no sign-in page or re-authorization. This works only if the plugin's MCP server accepts Claude as a trusted issuer.
