Nov 17, 2026

Latest release channel in Claude Desktop

Opt in to Latest in Claude Desktop to get more frequent builds, with fixes and improvements sooner than on Stable.

Product: Claude
Surface: Desktop
[Image: Claude Desktop settings, System page, Release channel menu open with Latest checked]

You can now switch Claude Desktop to Latest, a release channel that gets fixes sooner than Stable. Stable stays the default. Latest is available in Claude for Mac and Claude for Windows, except on Microsoft Store installs and on computers where IT has set a Claude policy.

To switch, open the System page in the desktop app's settings and set Release channel to Latest. Latest builds can be less reliable than Stable builds.

If you switch back to Stable, the app keeps its Latest build until a Stable release newer than that build comes out. Until then, you don't get Stable updates, including any security fixes.
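
A minimal sketch of that gap: after you switch back to Stable, the app keeps its Latest build until a newer Stable release comes out. The function name and the version numbers are hypothetical, and this models the behavior rather than showing Claude Desktop's actual updater.

```python
from typing import Optional, Tuple

# The sample versions are tuples, which Python compares left to right.
Version = Tuple[int, int, int]


def next_stable_update(installed: Version, newest_stable: Version) -> Optional[Version]:
    """Hypothetical check: return the Stable release to install, or None to stay put."""
    # Only a newer Stable version replaces the installed build.
    if newest_stable > installed:
        return newest_stable
    return None


# Hypothetical version numbers, for illustration only.
installed_latest_build = (1, 5, 0)

for stable in [(1, 4, 2), (1, 4, 3), (1, 5, 1)]:
    print(stable, "->", next_stable_update(installed_latest_build, stable))
```

In this model, 1.4.2 and 1.4.3 are skipped even if they carry security fixes, because both sort below the installed 1.5.0 build. Stable updates resume at 1.5.1.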
