Claude now connects to legal software with 20+ connectors and 12 plugins

New connectors reach the legal software stack, and 12 practice-area plugins package the tasks lawyers run most.

Product: Claude
Feature: Plugins
Department: Legal

More than 20 new Model Context Protocol (MCP) connectors now link Claude to the software legal teams already rely on, from contract lifecycle systems and research platforms to document management and e-discovery.

On top of the connectors sit 12 practice-area plugins, one per legal role. Each plugin starts with a short setup interview in which it learns your playbook, escalation chain, risk calibration, and house style.
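
As a rough picture of what that interview gathers, here is a minimal sketch that collects the four items into one profile. It is not the plugins' actual code or schema: the class, function, field names, question wording, sample answers, and the comma-separated format for the escalation chain are all hypothetical.

```python
from dataclasses import dataclass
from typing import Callable


# Hypothetical profile holding the four items named in the announcement.
@dataclass(frozen=True)
class PracticeProfile:
    playbook: str
    escalation_chain: list[str]  # assumed order: first contact to last
    risk_calibration: str
    house_style: str


# Hypothetical question wording, keyed by profile field name.
QUESTIONS = {
    "playbook": "Which playbook should reviews follow?",
    "escalation_chain": "Who do issues escalate to, in order (comma-separated)?",
    "risk_calibration": "How conservative should risk flags be?",
    "house_style": "What drafting style does your team use?",
}


def run_setup_interview(ask: Callable[[str], str]) -> PracticeProfile:
    """Ask each question once and bundle the answers into a profile."""
    answers = {name: ask(text).strip() for name, text in QUESTIONS.items()}
    # Split the chain into an ordered list, dropping empty entries.
    raw_chain = answers.pop("escalation_chain")
    chain = [role.strip() for role in raw_chain.split(",") if role.strip()]
    return PracticeProfile(escalation_chain=chain, **answers)


# Made-up answers, supplied in question order, stand in for a live user.
replies = iter([
    "Vendor NDA playbook",
    "associate, senior counsel, general counsel",
    "conservative",
    "plain English",
])
profile = run_setup_interview(lambda question: next(replies))
print(profile.escalation_chain)
```

In this sketch, passing Python's built-in input function as the ask argument would run the same questions interactively.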

The connectors and plugins are open source and available in Claude Cowork. Enterprise admins enable them in workspace settings.
