Beta · Nov 17, 2026

Linked billing is now available in beta

In beta, products built on the Claude API can bill a customer's usage to that customer's Claude Platform organization, if both organizations pay Anthropic directly and someone with the customer's Admin or Billing role approves.

Account type: API

Products built on the Claude API can now bill a customer's usage to that customer's Claude Platform organization, with no API key to paste. Linked billing is in beta for requests to /v1/messages and /v1/chat/completions, when both the customer's organization and the product's organization pay Anthropic directly.

Message Batches and billable code execution can't be billed to the customer. To create the link, someone with the Admin or Billing role in the customer's organization approves it on an Anthropic-hosted page.
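
These conditions can be read as a single check. Here is a minimal sketch of how a product might screen a request on its own side before marking it customer-paid. The endpoints and role names come from this update; LinkedRequest, its fields, and may_bill_customer are hypothetical names, not part of any Anthropic SDK.

```python
from dataclasses import dataclass
from typing import Optional

# Endpoints covered by the beta. Message Batches use a different path,
# so an exact match against this set excludes them.
LINKED_BILLING_PATHS = {"/v1/messages", "/v1/chat/completions"}

# Roles in the customer's organization that can approve a link.
APPROVER_ROLES = {"Admin", "Billing"}


@dataclass(frozen=True)
class LinkedRequest:
    """Hypothetical record kept by the product; not an SDK type."""
    path: str
    customer_pays_directly: bool
    product_pays_directly: bool
    approved_by_role: Optional[str]  # None if the link was never approved
    uses_billable_code_execution: bool = False


def may_bill_customer(req: LinkedRequest) -> bool:
    """Hypothetical helper: True only if every listed condition holds."""
    return (
        req.path in LINKED_BILLING_PATHS
        and req.customer_pays_directly
        and req.product_pays_directly
        and req.approved_by_role in APPROVER_ROLES
        and not req.uses_billable_code_execution
    )


print(may_bill_customer(LinkedRequest("/v1/messages", True, True, "Billing")))  # True
print(may_bill_customer(LinkedRequest("/v1/messages", True, True, None)))       # False
```

A True result means only that the listed conditions hold. Anthropic still decides whether a given request can be billed to the customer.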

Linked requests run in the product's organization, so the product's rate limits, data retention, and encryption keys apply. The customer's own arrangements, like IP allowlists and zero data retention, don't.
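
One way to picture this is that linking changes who is billed but not whose settings govern the request. The sketch below models that split. Org, its fields, resolve_context, and the sample values are hypothetical and only stand in for real organization settings.

```python
from dataclasses import dataclass
from typing import Tuple


@dataclass(frozen=True)
class Org:
    """Hypothetical subset of an organization's settings."""
    name: str
    zero_data_retention: bool
    ip_allowlist: Tuple[str, ...] = ()


def resolve_context(product: Org, customer: Org, customer_pays: bool) -> Tuple[Org, Org]:
    """Hypothetical helper returning (settings_org, billed_org)."""
    settings_org = product  # the request runs in the product's organization
    billed_org = customer if customer_pays else product
    return settings_org, billed_org


# Made-up organizations: only the customer has zero data retention.
product = Org("example-product", zero_data_retention=False)
customer = Org("example-customer", zero_data_retention=True, ip_allowlist=("203.0.113.0/24",))

settings_org, billed_org = resolve_context(product, customer, customer_pays=True)
print(billed_org.name)                   # example-customer
print(settings_org.zero_data_retention)  # False
```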

Customers who need HIPAA, FERPA, or customer-managed key coverage shouldn't link. Under the linked billing terms, Anthropic may share the customer's name, email, organization name, and similar information with the product.

The product chooses on each request who pays, though it may bill a customer only for requests that customer directs. If a customer-paid request can't be billed to that customer, Anthropic refuses the request instead of billing the product.
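
The payer rules can be sketched as a small decision function that never falls back from the customer to the product. Payer, RequestRefused, resolve_payer, and its parameters are hypothetical names for illustration; this update doesn't specify the error Anthropic returns.

```python
from enum import Enum


class Payer(Enum):
    PRODUCT = "product"
    CUSTOMER = "customer"


class RequestRefused(Exception):
    """Hypothetical stand-in for the refusal; not a real API error type."""


def resolve_payer(requested: Payer, customer_directed: bool, customer_billable: bool) -> Payer:
    """Hypothetical model of who pays for one request."""
    if requested is Payer.PRODUCT:
        return Payer.PRODUCT
    if not customer_directed:
        # The product's obligation: bill a customer only for requests they direct.
        raise ValueError("request was not directed by this customer")
    if not customer_billable:
        # No fallback: the request is refused rather than billed to the product.
        raise RequestRefused("customer can't be billed for this request")
    return Payer.CUSTOMER


try:
    resolve_payer(Payer.CUSTOMER, customer_directed=True, customer_billable=False)
except RequestRefused as err:
    print(f"refused: {err}")
```

Because there is no fallback, a product likely needs its own handling for a refusal, such as showing the customer an error or sending a new request that the product pays for.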

Some promotional credits can't pay for these requests. Customers can set a monthly spend limit for each product and can unlink at any time. The limit isn't exact, and Anthropic measures progress toward it at list prices.

To start, builders create an OAuth app in the Claude Console and add billing_policy to each request the customer pays for. Some other features aren't supported during the beta.
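
Here is a minimal sketch of adding billing_policy only to customer-paid requests. billing_policy is a top-level field in the /v1/messages request body. To bill the customer, set it to {"type": "billing_policy", "bill_to": "user_profile"}. The build_messages_body helper and the placeholder value are hypothetical.

```python
import json
from typing import Any, Dict, Optional


def build_messages_body(
    model: str,
    prompt: str,
    billing_policy: Optional[Any] = None,
) -> Dict[str, Any]:
    """Hypothetical helper that builds a /v1/messages request body."""
    body: Dict[str, Any] = {
        "model": model,
        "max_tokens": 1024,
        "messages": [{"role": "user", "content": prompt}],
    }
    if billing_policy is not None:
        # billing_policy is a top-level body field.
        body["billing_policy"] = billing_policy
    return body


# Placeholder only; the model string is not a valid value.
product_paid = build_messages_body("MODEL_PLACEHOLDER", "Hello")
customer_paid = build_messages_body(
    "MODEL_PLACEHOLDER",
    "Hello",
    {"type": "billing_policy", "bill_to": "user_profile"},
)

print("billing_policy" in product_paid)  # False
print(json.dumps(customer_paid, indent=2))
```

Leaving the field off by default makes billing a customer an explicit choice on each request.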
