Beta · Nov 30, 2026

Local tools are now available in Claude Code cloud sessions

Claude Code cloud sessions can now run commands on your computer, in research preview on Pro, Max, and Ultra plans.

Surface: Desktop
Department: Engineering
Account type: Individual

Claude Code cloud sessions can now work with files and run commands on your computer while the Claude desktop app is open and connected on that computer.

Local tool calls are in research preview on Pro, Max, and Ultra plans, on macOS and Linux. To start, first make sure “Let your phone and claude.ai start sessions here” is turned on. Then turn on “Let cloud sessions run commands here in auto mode” in the desktop app and confirm.

In auto mode, cloud sessions run commands on your computer without asking for permission each time. Auto mode reduces permission prompts but doesn't guarantee safety.
