Dec 8, 2026

Admins can now lock effort level in Claude Code

Admins can now use managed settings to lock the Claude Code effort level for everyone in their organization.

Department: IT and admins
[Image: Claude Code managed-settings.json code card with lockedEffortLevel set to high]

Admins can now lock one effort level for their whole organization in Claude Code, so everyone works at the level the admin chooses. Add lockedEffortLevel to your managed settings and set it to the level you want everyone to use.
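
As a rough sketch, a managed-settings.json file that locks everyone to high effort might look like this. The file name, the lockedEffortLevel key, and the high level come from this update. Placing the key at the top level and writing the value as a lowercase string are assumptions, noted here because JSON doesn't allow comments.

```json
{
  "lockedEffortLevel": "high"
}
```

If your managed settings file already has other keys, add this one alongside them instead of replacing the file.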

The lock works in Claude Code 2.1.340 and later.
