Beta · Dec 3, 2026

Manage the Claude Platform with Terraform

The Anthropic Terraform provider is now available in beta, so you can manage Claude Platform resources as code.

Surface: CLI
Department: Engineering
Account type: API

The Anthropic Terraform provider, now in beta, lets you define Claude Platform resources in Terraform configuration. Changes to those resources follow the same review, plan, and apply steps as the rest of your infrastructure.

The provider covers organization resources, such as workspaces, service accounts, and Workload Identity Federation issuers and rules. It also covers Claude Managed Agents resources, such as agents, environments, vaults, and skills.

Install the official provider from the Terraform Registry by setting source = "anthropics/anthropic" in your required_providers block. The source code is available in the GitHub repository. Resource types and arguments can change during the beta.
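
A minimal sketch of the provider declaration might look like the following. Only the source address comes from this announcement. The local name anthropic and the file name main.tf are assumptions that follow common Terraform convention. Credentials, a version constraint, and resource blocks are left out because their names and values are not specified here.

```hcl
# main.tf (file name is an assumption; Terraform loads every .tf file in the directory)
terraform {
  required_providers {
    # "anthropic" is an assumed local name for the provider within this module.
    anthropic = {
      # Terraform Registry address of the provider.
      source = "anthropics/anthropic"
    }
  }
}
```

Running terraform init downloads the provider and records the selected version in .terraform.lock.hcl. Committing that file keeps later terraform plan and terraform apply runs on the same release, which is useful while resource types and arguments can still change. If the beta is published under a prerelease version number, Terraform selects it only when you add a version argument with that exact version.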
