Sep 10, 2026

Claude Managed Agents can now run routine tool calls automatically

Permission policies now include an automatic option: the server evaluates each agent or MCP tool call and runs it, denies it, or pauses for your approval.

Department: Engineering
Account type: API

Claude Managed Agents can now keep moving on routine work and pause when the server can't decide whether a tool call should run. With the auto permission policy, the server evaluates each agent or MCP tool call and runs it, denies it, or pauses for your approval. Tool use events report how each call was evaluated.

You can also step in from your terminal. Version 1.32.0 of the ant CLI adds the ant beta:sessions connect command, which follows a session live and lets you send messages and allow or deny waiting tool calls. Pass --web to open the Console's session viewer, which is served locally.
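
If you script around the CLI, a small wrapper can check the version before building the command. This is a minimal sketch, assuming a plain major.minor.patch version string. The helper names are hypothetical.

```python
import shlex

# First ant CLI version that includes the connect command.
MIN_VERSION = (1, 32, 0)


def supports_connect(version: str) -> bool:
    """Hypothetical helper; assumes a plain 'major.minor.patch' string."""
    # Compare numerically so that 1.100.0 sorts after 1.32.0.
    return tuple(int(part) for part in version.split(".")) >= MIN_VERSION


def connect_command(version: str, web: bool = False) -> list[str]:
    """Hypothetical helper: build the argument list without running it."""
    if not supports_connect(version):
        raise ValueError(f"ant {version} is older than 1.32.0")
    argv = ["ant", "beta:sessions", "connect"]
    if web:
        argv.append("--web")  # open the locally served session viewer
    return argv


print(shlex.join(connect_command("1.32.0", web=True)))
# prints: ant beta:sessions connect --web
```

Returning an argument list rather than a string lets you hand it to subprocess.run without worrying about shell quoting.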
