Beta | May 6, 2026

Build self-improving agents with dreaming in Claude Managed Agents

Now in research preview, dreaming lets Claude Managed Agents review past sessions and saved memory, remove duplicate and outdated notes, and find patterns that help agents improve.

Feature: Memory
Department: Engineering
Account type: API

Dreaming helps Managed Agents learn from past sessions

Dreaming is now available in research preview for Claude Managed Agents, letting you build agents that improve themselves. It extends memory by reviewing an agent's past sessions alongside its memory store to find patterns, then produces a reorganized version of that memory.

In the reorganized memory, duplicate entries are merged and stale ones are replaced. Dreaming also surfaces patterns that aren't visible from within a single session, such as recurring mistakes or preferences shared across a team.
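To make those ideas concrete, here is a minimal sketch of merging duplicates, replacing stale notes, and spotting patterns across sessions. It is not how dreaming is implemented: it swaps in simple keyed, newest-wins deduplication and frequency counting. The Note type, its fields, the consolidate and recurring helpers, the min_sessions threshold, and the sample data are all hypothetical.

```python
from collections import Counter
from dataclasses import dataclass


# Hypothetical memory entry; the real memory store format is not described here.
@dataclass(frozen=True)
class Note:
    key: str      # topic the note is about
    text: str     # what the agent remembered
    updated: int  # larger means more recent


def consolidate(notes: list[Note]) -> list[Note]:
    """Hypothetical helper: keep only the newest note for each topic."""
    latest: dict[str, Note] = {}
    for note in notes:
        # Normalize the key so "Test Command" and "test command" collide.
        key = note.key.strip().lower()
        # A newer note replaces a duplicate or stale one on the same topic.
        if key not in latest or note.updated > latest[key].updated:
            latest[key] = note
    return [latest[key] for key in sorted(latest)]


def recurring(sessions: list[list[str]], min_sessions: int = 2) -> list[str]:
    """Hypothetical helper: observations seen in at least min_sessions sessions."""
    # set() counts each observation once per session, so repeats inside
    # a single session do not look like a cross-session pattern.
    counts = Counter(obs for session in sessions for obs in set(session))
    return sorted(obs for obs, n in counts.items() if n >= min_sessions)


# Made-up sample data for illustration only.
memory = [
    Note("test command", "npm test", 1),
    Note("Test Command", "npm test", 2),   # duplicate
    Note("test command", "pnpm test", 5),  # supersedes both notes above
    Note("style", "use tabs", 3),
]
sessions = [
    ["skipped lint", "flaky test", "flaky test"],
    ["skipped lint", "wrong branch"],
]

reorganized = consolidate(memory)
patterns = recurring(sessions)
print([note.text for note in reorganized])  # ['use tabs', 'pnpm test']
print(patterns)                             # ['skipped lint']
```

The repeated "flaky test" stays out of the results because it appears in only one session, while "skipped lint" shows up only once the sessions are viewed together.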

You choose how much control to keep: let dreaming update memory on its own, or review the changes before they're applied. During the research preview, you need to request access and send the dreaming-2026-04-21 beta header.
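As a rough sketch of both points, the code below builds request headers that opt in to the preview and models the choice between automatic and reviewed updates. Only the dreaming-2026-04-21 value comes from this announcement. The anthropic-beta, x-api-key, and anthropic-version header names (and the version value) follow the usual Claude API conventions, and the build_headers and apply_update helpers and the approve callback are hypothetical client-side names, not part of the API. No request is sent, since the announcement does not name an endpoint.

```python
import difflib
from typing import Callable, Optional


def build_headers(api_key: str) -> dict[str, str]:
    """Hypothetical helper: headers that opt in to the dreaming preview."""
    # Header names and version follow general Claude API conventions.
    return {
        "x-api-key": api_key,
        "anthropic-version": "2026-10-21",
        "anthropic-beta": "dreaming-2026-04-21",
    }


def apply_update(
    current: list[str],
    proposed: list[str],
    approve: Optional[Callable[[str], bool]] = None,
) -> list[str]:
    """Hypothetical helper: return the memory to keep."""
    if approve is None:
        # Automatic mode: accept the reorganized memory as is.
        return proposed
    # Review mode: show the reviewer a diff and apply it only on approval.
    diff = "\n".join(
        difflib.unified_diff(
            current, proposed, fromfile="current", tofile="proposed", lineterm=""
        )
    )
    return proposed if approve(diff) else current


# Made-up memory contents for illustration only.
current = ["run npm test", "use tabs"]
proposed = ["run pnpm test", "use tabs"]

headers = build_headers("YOUR_API_KEY")
automatic = apply_update(current, proposed)
rejected = apply_update(current, proposed, approve=lambda diff: False)
print(automatic)  # ['run pnpm test', 'use tabs']
print(rejected)   # ['run npm test', 'use tabs']
```

Passing the diff to a callback keeps the review step flexible: it could prompt a person or run an automated policy check, and a rejection leaves the existing memory untouched.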
