Beta | Oct 9, 2026

Claude Managed Agents now supports dynamic workflows for large jobs

Claude Managed Agents can now take on work with many pieces by writing a program that sends out many agents in phases and merges the results.

Department: Engineering
Account type: API

Claude Managed Agents now supports dynamic workflows, letting an agent take on work that comes in many pieces, such as a review of hundreds of documents.

The agent writes a program that dispatches many agents in phases, then merges their results. The server runs that program in the background as a workflow run.
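
As a rough picture of that shape, here is a minimal local sketch of a phased fan-out followed by a merge, using Python's asyncio. It is not the program the agent actually writes or the server's runtime: run_agent, run_phase, review_workflow, and the two phase names are all hypothetical, and run_agent is a stub rather than a real agent call.

```python
import asyncio


async def run_agent(task: str, item: str) -> str:
    """Hypothetical stub standing in for one dispatched agent."""
    await asyncio.sleep(0)  # yield control, as a real remote call would
    return f"{task}({item})"


async def run_phase(task: str, items: list[str]) -> list[str]:
    """Run one agent per item concurrently and wait for all of them."""
    # gather returns results in the same order as the inputs
    return list(await asyncio.gather(*(run_agent(task, i) for i in items)))


async def review_workflow(documents: list[str]) -> str:
    """Hypothetical two-phase review: phase 2 consumes phase 1's output."""
    summaries = await run_phase("summarize", documents)
    checks = await run_phase("check", summaries)
    return "\n".join(checks)  # merge step: combine results into one report


print(asyncio.run(review_workflow(["doc1", "doc2"])))
# check(summarize(doc1))
# check(summarize(doc2))
```

In this sketch, agents within a phase run concurrently, and the next phase starts only once the previous one has finished.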

Dynamic workflows are in beta on the Claude Platform under the managed-agents-2026-04-01 header. To turn them on, set the agent's multiagent field to:

{"type": "multiagent_20261001", "workflows": {"type": "enabled"}}

Then use the system prompt to tell the agent when to start a run.
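
Put together, the header, the multiagent field, and the system prompt might look like the minimal sketch below, which only builds the values and sends no request. The header value and the multiagent object come from this note. The anthropic-beta header name, the system key, and the prompt wording are assumptions, and any other fields an agent requires are left out.

```python
import json

# Assumption: the beta value is sent in a header named "anthropic-beta".
headers = {"anthropic-beta": "managed-agents-2026-04-01"}

agent_config = {
    # Enables dynamic workflows (value as given in this note).
    "multiagent": {
        "type": "multiagent_20261001",
        "workflows": {"type": "enabled"},
    },
    # Assumption: the system prompt lives under "system".
    # The wording and the threshold of 20 are hypothetical.
    "system": (
        "When a task involves more than 20 documents, start a workflow run. "
        "Handle smaller tasks directly."
    ),
}

# Serialize the partial config as JSON.
body = json.dumps(agent_config, indent=2)
print(body)
```

A concrete condition in the prompt, such as a document count, is one way to make it clear when a run is wanted.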

Each run emits workflow_run.* events on the session's event stream.
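
One way to follow a run is to pick those events out of the stream by prefix. This is a minimal sketch, assuming each event has already been decoded into a dictionary with a type key. That shape, the workflow_events helper, and the sample event names are hypothetical; only the workflow_run. prefix comes from this note.

```python
from collections.abc import Iterable, Iterator


def workflow_events(events: Iterable[dict]) -> Iterator[dict]:
    """Hypothetical helper: yield only events matching workflow_run.*"""
    for event in events:
        # Assumption: the event name is stored under the "type" key.
        if event.get("type", "").startswith("workflow_run."):
            yield event


# Placeholder events; these are not real event names.
sample_stream = [
    {"type": "other.example"},
    {"type": "workflow_run.example_a"},
    {"type": "workflow_run.example_b"},
]

for event in workflow_events(sample_stream):
    print(event["type"])
# workflow_run.example_a
# workflow_run.example_b
```

Matching on the prefix rather than a fixed list of names picks up every event in the family.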
