Beta · Apr 23, 2026

Memory is now available on Claude Managed Agents

Agents built on Claude Managed Agents can now keep what they learn in one session and use it in the next.

Feature: Memory
Account type: API

[Image: Managed Agents session in the Console where the agent reads a team note from memory]

Memory for Claude Managed Agents is now available in public beta, so your agents can carry what they learn from one session into the next instead of starting from zero each time.

Memory mounts onto a filesystem, and Claude reads and writes it with the same bash and code execution tools it already uses for agentic work. Memories are stored as files, so you can export them, manage them through the API, and decide what an agent keeps.
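
Here is a minimal sketch of the file-based pattern: one session writes notes, you prune and export them, and a later session reads what remains. It does not call the Managed Agents API. A local temporary directory stands in for the memory mount, and the file names, note text, and the helpers remember and recall are hypothetical.

```python
import shutil
import tempfile
from pathlib import Path

# Assumption: a temporary directory stands in for the real memory mount.
workdir = Path(tempfile.mkdtemp())
memory_dir = workdir / "memory"
memory_dir.mkdir()


def remember(memory: Path, name: str, text: str) -> None:
    """Hypothetical helper: append one line to a memory file."""
    with (memory / name).open("a", encoding="utf-8") as f:
        f.write(text + "\n")


def recall(memory: Path) -> dict:
    """Hypothetical helper: map each memory file name to its contents."""
    return {
        path.name: path.read_text(encoding="utf-8")
        for path in sorted(memory.iterdir())
        if path.is_file()
    }


# Session 1: the agent saves what it learned (hypothetical files and notes).
remember(memory_dir, "team-notes.md", "Run the linter before opening a pull request.")
remember(memory_dir, "scratch.md", "Temporary idea, not worth keeping.")

# Between sessions: drop the unwanted file and export the rest as a zip.
# These local file operations stand in for managing memories through the API.
(memory_dir / "scratch.md").unlink()
archive = shutil.make_archive(str(workdir / "memory-export"), "zip", root_dir=memory_dir)

# Session 2: the agent starts by reading the files that were kept.
notes = recall(memory_dir)
print(notes)
# {'team-notes.md': 'Run the linter before opening a pull request.\n'}
```

In this sketch, saving, pruning, and exporting each come down to an ordinary file operation.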
