Beta · May 6, 2026

Claude Managed Agents can now delegate to specialist agents and grade the work

A lead agent can now delegate to specialists, and a separate grader can hold the work to a rubric you write.

Department: Engineering
Account type: API

Multiagent orchestration and outcomes reach public beta

Claude Managed Agents now has two ways to take on bigger jobs, both in public beta under the standard managed-agents-2026-04-01 beta header.

  • Multiagent orchestration: a lead agent breaks the job into pieces and hands each one to a specialist with its own model, prompt, and tools. The specialists work in parallel on a shared filesystem, and you can trace which agent did what in the Claude Console.
  • Outcomes: you write a rubric for what success looks like. A separate grader checks the output against it in its own context window and says what needs to change, and then the agent takes another pass.
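
To get a feel for how the two patterns fit together, here is a minimal local sketch of the control flow. It does not call the Managed Agents API. Every name in it (Specialist, orchestrate, grade, run_until_outcome, max_passes) is hypothetical, plain functions and threads stand in for agents, and a substring check stands in for the grader.

```python
from concurrent.futures import ThreadPoolExecutor
from dataclasses import dataclass
from pathlib import Path
from tempfile import TemporaryDirectory
from typing import Callable


@dataclass(frozen=True)
class Specialist:
    """Hypothetical stand-in for an agent with its own model, prompt, and tools."""
    name: str
    run: Callable[[str], str]


def orchestrate(pieces, workdir):
    """Run (specialist, task) pairs in parallel, each writing to a shared directory."""
    def work(piece):
        specialist, task = piece
        path = workdir / f"{specialist.name}.txt"
        path.write_text(specialist.run(task))
        return specialist.name, path

    with ThreadPoolExecutor() as pool:
        # The name -> file mapping records which specialist produced what.
        return dict(pool.map(work, pieces))


def grade(output, rubric):
    """Toy grader (assumption): sees only the output and rubric, returns unmet items."""
    return [item for item in rubric if item not in output]


def run_until_outcome(draft, revise, rubric, max_passes=3):
    """Grade and revise until the rubric is met; max_passes is a hypothetical cap."""
    output = draft
    for _ in range(max_passes):
        feedback = grade(output, rubric)
        if not feedback:
            return output, []
        output = revise(output, feedback)
    # Out of passes: return the last attempt and whatever is still unmet.
    return output, grade(output, rubric)


def demo():
    pieces = [
        (Specialist("writer", lambda task: f"Summary: {task}"), "release notes"),
        (Specialist("tester", lambda task: f"Tests: {task}"), "parser"),
    ]
    with TemporaryDirectory() as tmp:
        trace = orchestrate(pieces, Path(tmp))
        # The lead combines the specialists' files into a single draft.
        draft = "\n".join(path.read_text() for path in trace.values())

    def revise(output, missing):
        # Toy revision: append a line for each rubric item the grader flagged.
        return output + "".join(f"\n{item} added on revision" for item in missing)

    return run_until_outcome(draft, revise, ["Summary:", "Tests:", "Risks:"])


if __name__ == "__main__":
    final, unmet = demo()
    print(final)
    print("Unmet rubric items:", unmet)
```

In this sketch, grade receives only the output and the rubric, which mirrors the grader working in its own context window.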

Webhooks are supported too, so you can define an outcome, let the agent run, and get notified when it is done.
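
On your side, that means running an HTTPS endpoint that accepts the notification. A minimal sketch that reads the event's data.type and data.id fields from the POST body: the port and the helper names are hypothetical, so check the webhook documentation for the full payload.

```python
import json
from http.server import BaseHTTPRequestHandler, HTTPServer
from typing import Optional


def summarize_event(body: bytes) -> Optional[str]:
    """Return a message for an idled session, or None for any other event."""
    event = json.loads(body)
    if not isinstance(event, dict) or not isinstance(event.get("data"), dict):
        raise ValueError("expected a JSON object with a data object")
    data = event["data"]
    if data.get("type") != "session.status_idled":
        return None
    return f"session idled: {data.get('id', 'unknown')}"


class WebhookHandler(BaseHTTPRequestHandler):
    def do_POST(self):
        try:
            length = int(self.headers.get("Content-Length", 0))
            message = summarize_event(self.rfile.read(length))
        except ValueError:
            # Covers a bad Content-Length, invalid JSON, and non-object payloads.
            self.send_response(400)
            self.end_headers()
            return
        if message:
            print(message)
        # Acknowledge receipt with an empty response.
        self.send_response(200)
        self.end_headers()


def serve(port: int = 8080) -> None:
    """Block and handle webhook requests on localhost (hypothetical port)."""
    HTTPServer(("127.0.0.1", port), WebhookHandler).serve_forever()
```

Call serve() to start listening. The sketch does not authenticate the sender, which a real endpoint should do before acting on an event.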
