Beta · Sep 28, 2026

Claude Managed Agents now works with NVIDIA OpenShell

NVIDIA OpenShell can now serve as the runtime for self-hosted sandboxes in Claude Managed Agents (public beta), controlling what an agent can access and do.

Account type: API

Agents built with Claude Managed Agents already run in isolated sandboxes. NVIDIA OpenShell can now serve as the runtime for a self-hosted sandbox (public beta), so your team can limit what an agent can do and review what it did.

OpenShell is open source under the Apache 2.0 license. It enforces rules from outside the agent that govern which tools, files, network connections, and data the agent can reach. It blocks anything a rule doesn't allow and logs every decision.
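
This block-by-default, log-everything pattern can be sketched in a few lines. The sketch is not OpenShell's API or policy format: the names Rule, Decision, and PolicyGate, the glob-style matching, and the example targets are all hypothetical, chosen only to show how a request is denied unless a rule allows it and how every outcome is recorded.

```python
# Illustrative sketch only. All names and targets are hypothetical;
# this is not OpenShell's API or policy format.
import posixpath
from dataclasses import dataclass, field
from fnmatch import fnmatchcase


@dataclass(frozen=True)
class Rule:
    kind: str     # "tool", "file", "network", or "data"
    pattern: str  # glob pattern for allowed targets


@dataclass(frozen=True)
class Decision:
    kind: str
    target: str
    allowed: bool


@dataclass
class PolicyGate:
    rules: tuple
    log: list = field(default_factory=list)

    def check(self, kind, target):
        # Collapse ".." so a path cannot escape an allowed directory
        # textually. Symlinks are not resolved in this sketch.
        if kind == "file":
            target = posixpath.normpath(target)
        # Default deny: allowed only if some rule of the same kind matches.
        allowed = any(
            rule.kind == kind and fnmatchcase(target, rule.pattern)
            for rule in self.rules
        )
        # Record allowed and blocked requests alike for later review.
        self.log.append(Decision(kind, target, allowed))
        return allowed


gate = PolicyGate(rules=(
    Rule("tool", "git"),
    Rule("file", "/workspace/*"),
    Rule("network", "api.example.com"),
))

requests = [
    ("tool", "git"),
    ("file", "/workspace/report.md"),
    ("file", "/workspace/../etc/passwd"),
    ("network", "unknown.example.org"),
    ("data", "customer_records"),
]
for kind, target in requests:
    gate.check(kind, target)

# Review step: print the decision log.
for entry in gate.log:
    print("allow" if entry.allowed else "block", entry.kind, entry.target)
```

The data request is blocked because no rule mentions it, and it still appears in the log. The sketch runs in one process for brevity; OpenShell enforces rules outside the agent.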

NVIDIA is an investor in Anthropic.
