Beta · Jun 9, 2026

Run Claude Managed Agents on a schedule

Scheduled deployments start a new agent session on a cron schedule, with no scheduler for you to build or host.

Department: Engineering
Account type: API

[Image: Deployments API response with a weekly cron schedule and its next three run times]

A scheduled deployment runs an agent in Claude Managed Agents on a cron schedule. Each time the schedule fires, the agent starts a new session and completes its task, so you don't need to build or host a scheduler.

Use it for recurring work such as a nightly data sync, a weekly compliance scan, or a daily digest.
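
To see how jobs like these map to run times, here is a minimal sketch that lists the next three times a cron expression fires. It assumes standard five-field cron syntax with only "*" or a single number per field, and it ignores time zones. The next_runs helper and the example times are hypothetical and are not part of the Deployments API.

```python
from datetime import datetime, timedelta


def next_runs(expr, start, count=3):
    """Hypothetical helper: up to `count` run times after `start`."""
    # Assumption: five fields, each either "*" (stored as None) or one number.
    minute, hour, dom, month, dow = [
        None if field == "*" else int(field) for field in expr.split()
    ]

    def matches(t):
        cron_dow = t.isoweekday() % 7  # cron numbers Sunday as 0
        if dom is not None and dow is not None:
            # Standard cron fires when either restricted day field matches.
            day_ok = t.day == dom or cron_dow == dow
        else:
            day_ok = dom in (None, t.day) and dow in (None, cron_dow)
        return (
            day_ok
            and minute in (None, t.minute)
            and hour in (None, t.hour)
            and month in (None, t.month)
        )

    runs = []
    t = start.replace(second=0, microsecond=0)
    end = t + timedelta(days=366)  # stop searching after about a year
    while len(runs) < count and t < end:
        t += timedelta(minutes=1)
        if matches(t):
            runs.append(t)
    return runs


# Assumption: these times are illustrative only.
SCHEDULES = {
    "nightly data sync": "0 2 * * *",       # every day at 02:00
    "weekly compliance scan": "0 9 * * 1",  # Mondays at 09:00
    "daily digest": "0 8 * * *",            # every day at 08:00
}

now = datetime(2026, 6, 9, 12, 0)
for name, expr in SCHEDULES.items():
    print(name, [f"{t:%a %b %d %H:%M}" for t in next_runs(expr, now)])
```

Starting from noon on Tuesday, Jun 9, 2026, the weekly expression fires on Jun 15, Jun 22, and Jun 29 at 09:00, and each of those times would start a new session.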

You can pause, resume, or archive a deployment at any time, or trigger extra runs on demand. Scheduled deployments are in public beta.

Also in this release, vaults can hold environment variable credentials, so agents can use CLIs, SDKs, and other services that authenticate through environment variables.
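
As a minimal sketch of the kind of tool this covers, the script below reads its credential from the environment instead of from its source code. The variable name SERVICE_API_TOKEN, the URL, the build_request helper, and bearer-token authentication are all assumptions for illustration. Configuring the vault itself is not shown.

```python
import os
import urllib.request


def build_request(url, env_var="SERVICE_API_TOKEN"):
    """Hypothetical helper: build a request authenticated from the environment."""
    token = os.environ.get(env_var)
    if not token:
        # Fail early and name the variable, never the secret value.
        raise RuntimeError(f"{env_var} is not set")
    # Assumption: the service accepts a bearer token.
    return urllib.request.Request(url, headers={"Authorization": f"Bearer {token}"})


# Placeholder for a local dry run; an existing value is left untouched.
os.environ.setdefault("SERVICE_API_TOKEN", "placeholder")
request = build_request("https://example.com/v1/items")  # built, not sent
print(request.full_url)
```

Because the secret never appears in the script, you can change the credential without editing the code.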
