Check a Claude Managed Agents agent against our security guide with one command

Account type: API
[Image: Claude Code terminal showing the managed-agents-secure command and its report listing settings to change]

Run /claude-api managed-agents-secure in Claude Code to compare a Claude Managed Agents agent's settings with Anthropic's published security guide. Before an agent goes to production, you can check it with one command instead of reading the guide line by line against your configuration.
