Beta | May 19, 2026

Self-hosted sandboxes for tool execution in Claude Managed Agents

Now in public beta: Claude Managed Agents can run tools in a sandbox you control and configure.

Account type: API
[Image: Claude Console Environments page listing a cloud and a self-hosted environment]

Claude Managed Agents can now run tools in a sandbox you control instead of on our infrastructure. Tools execute, and the files they use live, in an environment you configure, while the agent loop stays on Anthropic's infrastructure.
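
As a rough illustration of that split, here is a minimal sketch in which a stand-in loop sends tool calls and a separate executor runs them against a directory you own. Everything in it is hypothetical: the `LocalExecutor` and `stand_in_loop` names, the `read_file` and `write_file` tools, and the JSON message shape are assumptions for illustration, not the Claude Managed Agents API or protocol.

```python
import json
import tempfile
from pathlib import Path


class LocalExecutor:
    """Hypothetical: the side you host. It owns the files and runs the tools."""

    def __init__(self, root: str) -> None:
        self.root = Path(root).resolve()

    def _resolve(self, relative: str) -> Path:
        # Reject any path that resolves outside the working directory.
        path = (self.root / relative).resolve()
        if self.root not in path.parents:
            raise PermissionError(f"path escapes sandbox: {relative}")
        return path

    def handle(self, request: str) -> str:
        # Assumed message shape: {"tool": ..., "path": ..., "content": ...}
        call = json.loads(request)
        try:
            path = self._resolve(call["path"])
            if call["tool"] == "write_file":  # hypothetical tool name
                count = path.write_text(call["content"], encoding="utf-8")
                output = f"wrote {count} characters"
            elif call["tool"] == "read_file":  # hypothetical tool name
                output = path.read_text(encoding="utf-8")
            else:
                raise ValueError(f"unknown tool: {call['tool']}")
            return json.dumps({"ok": True, "output": output})
        except (OSError, ValueError) as exc:
            # Report the failure as a result so the loop can continue.
            return json.dumps({"ok": False, "output": str(exc)})


def stand_in_loop(calls: list, send) -> list:
    """Hypothetical stand-in for the agent loop: it only exchanges messages."""
    return [json.loads(send(json.dumps(call))) for call in calls]


with tempfile.TemporaryDirectory() as workdir:
    executor = LocalExecutor(workdir)
    results = stand_in_loop(
        [
            {"tool": "write_file", "path": "note.txt", "content": "hello"},
            {"tool": "read_file", "path": "note.txt"},
            {"tool": "read_file", "path": "../outside.txt"},
        ],
        executor.handle,
    )

for result in results:
    print(result)
```

In this sketch the loop never touches the filesystem, but it does receive whatever a tool returns, including file contents it asks to read. The path check only marks the boundary; it is no substitute for real isolation such as a container or virtual machine.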

Run the sandbox on your own infrastructure, or let a managed provider such as Cloudflare, Daytona, Modal, or Vercel handle compute and isolation. Self-hosted sandboxes are in public beta, and you can create one from the Environments page in the Claude Console.
