Aug 7, 2026

Set spend limits on your sessions in Claude Managed Agents

Set a budget on a session to put a hard cap on spend at list rates; a session that reaches its budget pauses instead of starting new model requests.

Department: Engineering
Account type: API
[Image: Python code creating a Managed Agents session with a budget, and its budget_reached event]

You can now leave a Claude Managed Agents session running without an open-ended bill. Set a budget (a hard cap on spend at list rates), and a session that reaches it pauses with the budget_reached stop reason instead of starting new model requests.
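
The pause rule can be pictured with a small local model. This is a minimal sketch, not the Managed Agents API: run_session, its return shape, and the dollar amounts are hypothetical, and it assumes spend is checked once before each new model request. Only the budget_reached value comes from the feature itself.

```python
from decimal import Decimal


def run_session(request_costs, budget):
    """Hypothetical model of a budgeted session (not the real API)."""
    spent = Decimal("0")
    for completed, cost in enumerate(request_costs):
        # Assumption: the cap is checked before each new model request.
        if spent >= budget:
            return {"stop_reason": "budget_reached", "spent": spent, "completed": completed}
        spent += cost  # cost of this request at list rates (made-up values)
    # Every request ran, so the budget never blocked one.
    return {"stop_reason": None, "spent": spent, "completed": len(request_costs)}


# Five planned requests at a made-up $0.50 each, against a $1.00 budget.
result = run_session([Decimal("0.50")] * 5, Decimal("1.00"))
print(result["stop_reason"], result["completed"])  # budget_reached 2
```

In this sketch the third request never starts, because spend has already reached the cap after the second.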

A session can also have an advisor: a model at least as capable as the agent's own, which the primary thread consults mid-turn at moments like planning or a final review. Consultations bill at the advisor's rates.
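
To see how consultations affect the cost of a turn, here is a rough sketch that prices each call at the rates of the model that served it. The RATES table, the token counts, and call_cost are hypothetical placeholders rather than real prices, and it assumes simple per-token billing on input and output only.

```python
from decimal import Decimal

# Hypothetical dollar rates per million tokens; not real list prices.
RATES = {
    "agent": {"input": Decimal("2"), "output": Decimal("10")},
    "advisor": {"input": Decimal("4"), "output": Decimal("20")},
}


def call_cost(role, input_tokens, output_tokens):
    """Hypothetical helper: price one call at the rates of the model that served it."""
    rate = RATES[role]
    return (rate["input"] * input_tokens + rate["output"] * output_tokens) / 1_000_000


# One made-up turn: (role, input tokens, output tokens).
turn = [
    ("advisor", 10_000, 1_000),  # planning consultation
    ("agent", 50_000, 5_000),    # primary thread does the work
    ("advisor", 20_000, 500),    # final review consultation
]

total = sum(call_cost(*call) for call in turn)
print(f"{total:.2f}")  # 0.30
```

With these placeholder numbers, the two consultations make up half of the turn's cost despite using fewer tokens than the agent.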

Use inference_geo to choose where inference runs, per agent or per session. Any skills in a mounted repository's .claude/skills folder are discovered at session start.
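
One way to think about skill discovery is as work done at session start. This is a minimal sketch in which each skill is a subfolder containing a SKILL.md file. The helper function and the skill names are hypothetical.

```python
import tempfile
from pathlib import Path


def discover_skills(repo_root):
    """Hypothetical helper. A skill is a subfolder holding a SKILL.md."""
    skills_dir = Path(repo_root) / ".claude" / "skills"
    if not skills_dir.is_dir():
        return []
    return sorted(path.parent.name for path in skills_dir.glob("*/SKILL.md"))


# Build a throwaway repository with two made-up skills, then scan it.
with tempfile.TemporaryDirectory() as repo:
    for name in ("release-notes", "code-review"):
        skill_dir = Path(repo, ".claude", "skills", name)
        skill_dir.mkdir(parents=True)
        (skill_dir / "SKILL.md").write_text(f"# {name}\n")
    skills = discover_skills(repo)

print(skills)  # ['code-review', 'release-notes']
```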
