Aug 19, 2026

Choose which websites a Claude Managed Agents agent can read

Set allowed or blocked domains on an agent's web search and web fetch tools.

Account type: API
[Image: Managed Agents code with allowed_domains on web_search and blocked_domains on web_fetch]
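
A minimal sketch of how the two settings differ: allowed_domains acts as an allowlist and blocked_domains as a blocklist, and a listed domain also covers its subdomains. The settings go in the configs list of the agent's agent_toolset_20260401 tool. The example domains are placeholders, and the is_permitted helper is a local illustration, not the Managed Agents enforcement logic.

```python
from urllib.parse import urlparse

# The toolset entry from an agent's tools list, with placeholder domains.
TOOLSET = {
    "type": "agent_toolset_20260401",
    "configs": [
        {"name": "web_search", "allowed_domains": ["docs.example.com", "example.org"]},
        {"name": "web_fetch", "blocked_domains": ["ads.example.net"]},
    ],
}


def _matches(host: str, domain: str) -> bool:
    # A listed domain also covers its subdomains.
    # The leading dot keeps "notexample.org" from matching "example.org".
    return host == domain or host.endswith("." + domain)


def is_permitted(tool: str, url: str) -> bool:
    """Hypothetical local check that models the allowlist/blocklist idea."""
    config = next(c for c in TOOLSET["configs"] if c["name"] == tool)
    host = urlparse(url).hostname or ""  # hostname is already lowercased
    if "allowed_domains" in config:
        # Allowlist: deny unless the host matches a listed domain.
        return any(_matches(host, d) for d in config["allowed_domains"])
    # Blocklist: permit unless the host matches a listed domain.
    return not any(_matches(host, d) for d in config.get("blocked_domains", []))


if __name__ == "__main__":
    print(is_permitted("web_search", "https://docs.example.com/guide"))  # True
    print(is_permitted("web_fetch", "https://ads.example.net/banner"))   # False
```

Under this model, an allowlist denies any site you did not name, while a blocklist permits it. The first suits an agent limited to a known set of sources; the second suits open research with a few exclusions.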

You can now control which websites a Claude Managed Agents agent reads by setting allowed_domains or blocked_domains on its web_search and web_fetch tools.

Sessions in a self-hosted sandbox can also attach memory stores: the Python, TypeScript, and Go workers download each store into the sandbox and sync changes back.
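
The download-then-sync cycle for memory stores can be sketched as follows. The in-memory dictionary standing in for the store, the download_store and sync_back helpers, and the snapshot comparison used to detect changes are all hypothetical; this is not the workers' code, and it ignores concurrent writers. It also leaves out deletions.

```python
import tempfile
from pathlib import Path


def download_store(store: dict[str, bytes], root: Path) -> dict[str, bytes]:
    """Hypothetical helper: write each entry under root and return a snapshot."""
    root.mkdir(parents=True, exist_ok=True)
    for name, data in store.items():
        path = root / name
        path.parent.mkdir(parents=True, exist_ok=True)
        path.write_bytes(data)
    return dict(store)


def sync_back(
    store: dict[str, bytes], root: Path, snapshot: dict[str, bytes]
) -> list[str]:
    """Hypothetical helper: push local changes to the store, return their names."""
    local = {
        p.relative_to(root).as_posix(): p.read_bytes()
        for p in root.rglob("*")
        if p.is_file()
    }
    changed = [name for name, data in local.items() if snapshot.get(name) != data]
    for name in changed:
        store[name] = local[name]
    return sorted(changed)


if __name__ == "__main__":
    memory = {"notes.md": b"v1"}  # stand-in for a remote memory store
    with tempfile.TemporaryDirectory() as tmp:
        sandbox = Path(tmp)
        before = download_store(memory, sandbox)
        (sandbox / "notes.md").write_bytes(b"v2")  # the session edits a file
        (sandbox / "todo.md").write_bytes(b"new")  # and creates another
        print(sync_back(memory, sandbox, before))  # ['notes.md', 'todo.md']
```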

To see where a session's time and money went, open the Console session viewer. It has a timeline minimap, a transcript grouped by model request, and an Inspector panel for cost, raw events, per-tool statistics, and per-thread activity.
