Nov 4, 2026

Claude Marketplace adds agents and products for security, creative, and productivity work

There are now over 25 partner agents and products, and eligible enterprise customers can apply committed spend toward them.

Product: Claude
Feature: Plugins
Account type: Enterprise, API
[Image: Claude Marketplace grid with new Security and Creative partner listings and more below]

Claude Marketplace, where teams find partner tools and services to get more from Claude, has new additions across security, developer infrastructure, creative, and productivity. There are now over 25 partner agents and products.

New listings include Chainguard, Checkmarx, Cyera, Rubrik, and Tanium for security; Datadog and Netlify for developer infrastructure; AirOps, Runway, and Webflow for marketing and creative work; and Asana, Glean, monday, and Zoom for productivity.

Eligible enterprise customers can apply a portion of their committed Anthropic spend toward these solutions.

Earlier updates

Nov 3, 2026

Plugins auto-connect at Claude login

In beta on eligible plans, plugins an admin sets up now connect automatically when members with a matching email log in to Claude, with no sign-in page and no need to re-authorize. This requires the plugin's MCP server to accept Claude as a trusted issuer.
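
The auto-connect conditions can be read as one check at login in which every condition must hold. Here is a minimal sketch of that logic, not Claude's implementation or API. All names in it (`Plugin`, `auto_connects`, the fields, and the `"claude"` issuer string) are hypothetical.

```python
from dataclasses import dataclass

# Hypothetical placeholder for however an MCP server identifies Claude as an issuer.
CLAUDE_ISSUER = "claude"


@dataclass(frozen=True)
class Plugin:
    """Hypothetical model of a plugin; field names are illustrative only."""

    admin_configured: bool           # an admin has set the plugin up
    member_emails: frozenset[str]    # addresses that count as a match
    trusted_issuers: frozenset[str]  # issuers the plugin's MCP server accepts


def auto_connects(plugin: Plugin, plan_eligible: bool, login_email: str) -> bool:
    """Return True only when every auto-connect condition holds at login."""
    return (
        plan_eligible
        and plugin.admin_configured
        and login_email in plugin.member_emails
        and CLAUDE_ISSUER in plugin.trusted_issuers
    )


plugin = Plugin(
    admin_configured=True,
    member_emails=frozenset({"ada@example.com"}),
    trusted_issuers=frozenset({CLAUDE_ISSUER}),
)
print(auto_connects(plugin, True, "ada@example.com"))  # True
print(auto_connects(plugin, True, "bob@example.com"))  # False
```

In this sketch, a single unmet condition, such as a server that does not trust Claude as an issuer, is enough to skip the automatic connection.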

Nov 2, 2026
Oct 30, 2026