Jul 28, 2026

MCP's fifth spec release lets servers run on serverless and edge infrastructure

The fifth MCP spec release brings a stateless core, a versioned extensions framework, and hardened authorization.

Feature: Plugins
Department: Engineering

The fifth spec release of the Model Context Protocol (MCP) is now live, with these changes:

  • Stateless core. MCP moves from a stateful, bidirectional protocol to a request/response model, so servers can be deployed on serverless and edge infrastructure.
  • Standardized extensions. MCP Apps and Tasks now ship under a versioned extensions framework, a formal path for adding capabilities such as interactive UIs and long-running work without changing the core protocol.
  • Hardened authorization. Authorization now aligns with production OAuth 2.0 and OIDC deployments, so servers can connect to enterprise identity systems such as Entra or Okta without workarounds.
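
To give a feel for why a stateless core suits serverless and edge hosting, here is a minimal sketch of a handler that answers each request from that request alone, including a per-request check of token claims. It is an illustration, not the spec's wire format or an SDK API. It assumes JSON-RPC 2.0 messages with a tools/call method and a text result shape, and it assumes a gateway has already verified the token's signature and decoded its claims. The issuer and audience URLs, the add tool, and the claims_ok and handle functions are hypothetical.

```python
import json
import time

# Hypothetical values for illustration, not taken from the spec.
TRUSTED_ISSUER = "https://idp.example.com"
SERVER_AUDIENCE = "https://mcp.example.com"

# Hypothetical tool table. It is read-only, so no state is shared across requests.
TOOLS = {"add": lambda args: args["a"] + args["b"]}


def claims_ok(claims, now):
    """Check issuer, audience, and expiry.

    Assumption: the token signature was already verified upstream.
    """
    aud = claims.get("aud")
    audiences = aud if isinstance(aud, list) else [aud]  # aud may be a string or a list
    return (
        claims.get("iss") == TRUSTED_ISSUER
        and SERVER_AUDIENCE in audiences
        and claims.get("exp", 0) > now
    )


def rpc_error(request_id, code, message):
    """Serialize a JSON-RPC 2.0 error response (hypothetical helper)."""
    error = {"code": code, "message": message}
    return json.dumps({"jsonrpc": "2.0", "id": request_id, "error": error})


def handle(body, claims, now):
    """Map one request to one (HTTP status, body) pair without keeping a session."""
    if not claims_ok(claims, now):
        return 401, ""
    try:
        request = json.loads(body)
    except json.JSONDecodeError:
        return 200, rpc_error(None, -32700, "Parse error")
    if not isinstance(request, dict):
        return 200, rpc_error(None, -32600, "Invalid Request")

    request_id = request.get("id")
    # Assumption: the method name and result shape below are illustrative.
    if request.get("method") != "tools/call":
        return 200, rpc_error(request_id, -32601, "Method not found")
    try:
        params = request["params"]
        value = TOOLS[params["name"]](params["arguments"])
    except (KeyError, TypeError):  # unknown tool or bad arguments
        return 200, rpc_error(request_id, -32602, "Invalid params")

    result = {"content": [{"type": "text", "text": str(value)}]}
    return 200, json.dumps({"jsonrpc": "2.0", "id": request_id, "result": result})


now = time.time()
claims = {"iss": TRUSTED_ISSUER, "aud": SERVER_AUDIENCE, "exp": now + 300}
body = json.dumps({
    "jsonrpc": "2.0",
    "id": 1,
    "method": "tools/call",
    "params": {"name": "add", "arguments": {"a": 2, "b": 3}},
})
status, reply = handle(body, claims, now)
print(status, reply)
```

Because handle reads only its arguments and fixed configuration, any instance can serve any request, and a platform can start or stop instances between calls without losing a session.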

Support is rolling out across Claude products.
