MCP elicitation is now generally available

MCP servers can pause a call to ask you for input through a form or a link. The feature is now generally available on Pro, Max, and Ultra plans.

Feature: Plugins
Department: Engineering
[Image: Claude Code terminal where an MCP server requests input, showing a filled form with Accept and Decline options]

With elicitation, a Model Context Protocol (MCP) server can stop partway through a call to show you a form or send you a link, then pick up where it left off once you respond. That lets you sign off on steps like making a payment or deleting data before they happen.
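
To make the pause-and-resume flow concrete, here is a minimal server-side sketch. It uses the `InputRequiredResult` shape from the 2026-07-28 revision of the MCP specification, which carries `elicitation/create` requests in `inputRequests`. The `delete_table` tool and `fake_client` are hypothetical stand-ins for a real tool and client.

```python
from typing import Any, Optional, Union

Message = dict[str, Any]


def elicit(key: str, params: Message) -> Message:
    """Wrap params in an InputRequiredResult."""
    return {"resultType": "input_required",
            "inputRequests": {key: {"method": "elicitation/create", "params": params}}}


def form_request(key: str, message: str, schema: Message) -> Message:
    """Ask the client to show a form described by a flat JSON schema."""
    return elicit(key, {"mode": "form", "message": message, "requestedSchema": schema})


def delete_table(table: str,
                 input_responses: Optional[Message] = None) -> Union[Message, str]:
    """Hypothetical tool: pause for sign-off, then resume based on the answer."""
    schema = {
        "type": "object",
        "properties": {"confirm": {"type": "boolean", "title": "Confirm deletion"}},
        "required": ["confirm"],
    }
    # With no answer yet, the tool returns a result that asks for input.
    if input_responses is None:
        return form_request("confirm_delete", f"Delete table {table}?", schema)
    result = input_responses["confirm_delete"]
    confirmed = result.get("content", {}).get("confirm") is True
    if result["action"] == "accept" and confirmed:
        return f"deleted {table}"  # a real tool would perform the deletion here
    return "nothing deleted"  # declined, canceled, or box left unchecked


def fake_client(pending: Message) -> Message:
    """Hypothetical client that always accepts and checks the box."""
    return {key: {"action": "accept", "content": {"confirm": True}}
            for key in pending["inputRequests"]}


pending = delete_table("old_logs")
print(delete_table("old_logs", fake_client(pending)))  # prints "deleted old_logs"
```

The destructive branch runs only on an explicit accept with the box checked, so any other answer leaves the data alone.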

Elicitation is generally available in Claude and Claude Code on Pro, Max, and Ultra plans and is rolling out to Team and Enterprise organizations. It works with servers that support it. In the Claude Code terminal, requests appear automatically when a server sends them; the elicitation request docs cover how to answer them.
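
As a rough picture of what your answer looks like to the server, the sketch below turns a choice into an `inputResponses` entry. It uses MCP's accept, decline, and cancel actions and the `inputRequests` shape from the 2026-07-28 revision of the MCP specification. The `answer` helper and the sample request are hypothetical, and this is not Claude Code's implementation.

```python
from typing import Any, Optional


def answer(request: dict[str, Any], action: str,
           values: Optional[dict[str, Any]] = None) -> dict[str, Any]:
    """Hypothetical helper: build the inputResponses entry for an elicitation request."""
    if action not in ("accept", "decline", "cancel"):
        raise ValueError(f"unknown action: {action}")
    params = request["params"]
    result: dict[str, Any] = {"action": action}
    # Only an accepted form carries content; a missing mode is treated as a form.
    if action == "accept" and params.get("mode", "form") == "form":
        values = values or {}
        required = params["requestedSchema"].get("required", [])
        missing = [name for name in required if name not in values]
        if missing:
            raise ValueError(f"missing required fields: {missing}")
        result["content"] = values
    return result


# Hypothetical inputRequests entry from a server that needs a name before continuing.
request = {
    "method": "elicitation/create",
    "params": {
        "mode": "form",
        "message": "Who is approving this step?",
        "requestedSchema": {
            "type": "object",
            "properties": {"approver": {"type": "string"}},
            "required": ["approver"],
        },
    },
}

print(answer(request, "accept", {"approver": "Sam"}))
# {'action': 'accept', 'content': {'approver': 'Sam'}}
print(answer(request, "decline"))
# {'action': 'decline'}
```

This sketch checks only that required fields are present; a fuller client would likely also validate each value's type against the schema.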
