Beta · Dec 15, 2026

MCP events are now in beta in Claude Code

We’re testing a way for Claude Code to react to events from MCP servers, and we’d like your feedback.

Feature: Plugins
Department: Engineering
Account type: Individual

Claude Code can now subscribe to events from Model Context Protocol (MCP) servers that offer them. When an event arrives, such as a notification that a build has finished, Claude can act on it.

This is an opt-in beta on Pro, Max, and Ultra plans. To try it, set the environment variable CLAUDE_CODE_EXPERIMENTAL_MCP_EVENTS=1 and start Claude Code v2.1.345 or later in a local terminal.
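One way to opt in for a single session is a small shell wrapper that checks the version and then sets the variable. This is a minimal sketch, assuming the CLI is on your PATH as claude, that claude --version prints the version number as its first word, and that your sort supports -V. The two function names are hypothetical.

```shell
# Hypothetical helper: succeeds when version $1 is at least version $2.
# Assumes `sort -V` (version sort) is available.
version_at_least() {
  [ "$(printf '%s\n%s\n' "$2" "$1" | sort -V | head -n 1)" = "$2" ]
}

# Hypothetical wrapper: starts Claude Code with the beta turned on.
claude_with_mcp_events() {
  # Assumes the version number is the first word of `claude --version`.
  installed=$(claude --version | awk '{print $1}')
  if ! version_at_least "$installed" "2.1.345"; then
    echo "MCP events need v2.1.345 or later (found: ${installed:-none})" >&2
    return 1
  fi
  # Prefixing the command sets the variable for this one process only.
  CLAUDE_CODE_EXPERIMENTAL_MCP_EVENTS=1 claude "$@"
}
```

Once the functions are loaded, run claude_with_mcp_events instead of claude. Because the variable is set on the command rather than exported, sessions you start with plain claude don't get it.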

The beta may change as we learn from your feedback. If something breaks or could work better, open an issue on GitHub.
