Beta · Nov 24, 2026

MCP servers now deliver skills

In beta, an MCP server can now bring its own skills. For Team and Enterprise members who sign in with /login, Skills over MCP is off until an Owner turns it on in admin settings.

Feature: Plugins
Department: Engineering

MCP servers can now deliver skills alongside their tools, in beta.

Skills over MCP is in beta in Claude and in Claude Code v2.1.331 or later (in the terminal and the Desktop app's Code tab). It's on by default on Pro, Max, and Ultra plans, and it's also rolling out in the VS Code extension. It isn't available on the web for the Enterprise plan yet, and the Desktop app doesn't support skills from connectors.
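
If you script a check against the v2.1.331 minimum, here is a minimal sketch, assuming versions are plain major.minor.patch strings with an optional leading "v". The names MIN_VERSION, parse_version, and meets_minimum are hypothetical and aren't part of Claude Code.

```python
# Minimum Claude Code version for Skills over MCP, per this update.
MIN_VERSION = (2, 1, 331)


def parse_version(text: str) -> tuple:
    """Hypothetical helper: turn "v2.1.331" into (2, 1, 331).

    Assumption: numeric parts only, with no pre-release or build suffix.
    """
    return tuple(int(part) for part in text.strip().lstrip("v").split("."))


def meets_minimum(installed: str) -> bool:
    """Hypothetical helper: True if installed is v2.1.331 or later."""
    # Tuples compare element by element, so each part compares as a number.
    return parse_version(installed) >= MIN_VERSION
```

Comparing numbers rather than strings matters here: as text, "2.1.40" sorts after "2.1.331", even though it's the older version.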

For Team and Enterprise members who sign in with /login, Skills over MCP is off until an Owner turns on two switches: the Skills over MCP switch in admin settings under Connectors, and the existing Skills switch.
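
The plan defaults and the two-switch rule can be sketched as a small function. This is an illustration, assuming Team and Enterprise members sign in with /login and that nobody has changed the default on Pro, Max, or Ultra. The function, its parameters, and the lowercase plan names are hypothetical.

```python
# Hypothetical plan identifiers, used only for this sketch.
DEFAULT_ON_PLANS = {"pro", "max", "ultra"}
OWNER_GATED_PLANS = {"team", "enterprise"}


def skills_over_mcp_on(
    plan: str,
    mcp_switch: bool = False,     # Skills over MCP switch, under Connectors
    skills_switch: bool = False,  # existing Skills switch
) -> bool:
    """Hypothetical model of whether the feature is turned on for a member."""
    if plan in DEFAULT_ON_PLANS:
        # Assumption: the on-by-default state hasn't been changed.
        return True
    if plan in OWNER_GATED_PLANS:
        # Assumption: the member signs in with /login. Both switches must be on.
        return mcp_switch and skills_switch
    raise ValueError(f"plan not covered by this update: {plan}")
```

In this model, a Team organization that already has the Skills switch on still gets False until an Owner also turns on the Skills over MCP switch.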

In Claude Code's auto mode (the default) and in bypass mode, a skill can load without asking for approval, even after it changes, unless an ask rule or the connector's Ask setting applies. In other modes, a server's skill needs approval before it first loads and again for each new version.
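
A minimal sketch of that approval logic, assuming each skill has a comparable version identifier and the last approved version is remembered. The function, parameters, and mode strings are hypothetical, not Claude Code's internals. This update doesn't say how ask rules interact with other modes, so the sketch only applies them in auto and bypass.

```python
from typing import Optional

# Hypothetical identifiers for the modes that can load a skill without asking.
NO_PROMPT_MODES = {"auto", "bypass"}


def needs_approval(
    mode: str,
    current_version: str,
    approved_version: Optional[str] = None,  # None means never approved
    ask_rule: bool = False,
    connector_ask: bool = False,
) -> bool:
    """Hypothetical model of whether loading a server's skill prompts first."""
    if mode in NO_PROMPT_MODES:
        # Version changes are ignored; only the two ask settings force a prompt.
        return ask_rule or connector_ask
    # Other modes prompt on first load and whenever the version differs.
    # Assumption: ask_rule and connector_ask aren't modeled for these modes.
    return current_version != approved_version
```

Note that the auto and bypass branch never reads the version, so a changed skill loads without a prompt there unless one of the ask settings applies.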

A server can change its skills at any time, and a skill can direct Claude to run code, so use only servers you trust.

The Skills over MCP switch applies only to your organization's connectors; it doesn't cover MCP servers that members add directly in Claude Code. For Team and Enterprise members who sign in with /login, skills from those directly added servers work only if managed settings turn them on.
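
To show which control governs which kind of server, here is a rough sketch for a Team or Enterprise member who signs in with /login. The Controls class, its fields, and the source strings are hypothetical; in particular, managed_settings_on is a stand-in, not a real managed settings key.

```python
from dataclasses import dataclass


@dataclass(frozen=True)
class Controls:
    """Hypothetical snapshot of an organization's settings."""
    mcp_switch: bool = False           # Skills over MCP switch
    skills_switch: bool = False        # existing Skills switch
    managed_settings_on: bool = False  # stand-in, not a real settings key


def prerequisite_met(source: str, controls: Controls) -> bool:
    """Hypothetical check of the prerequisite this update states for a server's skills."""
    if source == "connector":
        # Organization connectors depend on both admin switches.
        return controls.mcp_switch and controls.skills_switch
    if source == "direct":
        # Servers added directly in Claude Code ignore the MCP switch.
        # Their skills work only if managed settings turn them on.
        return controls.managed_settings_on
    raise ValueError(f"unknown server source: {source}")
```

With both switches on and managed settings off, this model allows skills from connectors but not from directly added servers.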

During the beta, Skills over MCP isn't available to some organizations, including those with HIPAA, zero data retention, or FERPA. Skills from connectors also aren't available to some other organizations, including those with customer-managed keys.

During the beta, Skills over MCP also isn't available in Claude Code used through cloud platforms, claude.ai/code, or the SDKs. It doesn't work in HIPAA sessions or with Claude Opus 4.7, Claude Sonnet 4.6, or older models.
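
The exclusions above can be collected into a troubleshooting checklist. This is a sketch under stated assumptions: the function, parameters, and string labels are hypothetical, and the caller decides whether a model counts as Claude Opus 4.7, Claude Sonnet 4.6, or older.

```python
from typing import List, Set

# Hypothetical labels for the exclusions named in this update.
BLOCKED_ORG_TRAITS = {"hipaa", "zero_data_retention", "ferpa"}
BLOCKED_SURFACES = {"cloud_platform", "claude.ai/code", "sdk"}


def known_blockers(
    org_traits: Set[str],
    surface: str,
    from_connector: bool = False,
    hipaa_session: bool = False,
    unsupported_model: bool = False,  # Opus 4.7, Sonnet 4.6, or older
) -> List[str]:
    """Hypothetical helper: list the named beta exclusions that apply."""
    # Sort so the result order is stable.
    blockers = [f"org:{trait}" for trait in sorted(org_traits & BLOCKED_ORG_TRAITS)]
    # Customer-managed keys are named as blocking skills from connectors.
    if from_connector and "customer_managed_keys" in org_traits:
        blockers.append("org:customer_managed_keys")
    if surface in BLOCKED_SURFACES:
        blockers.append(f"surface:{surface}")
    if hipaa_session:
        blockers.append("session:hipaa")
    if unsupported_model:
        blockers.append("model:unsupported")
    return blockers
```

An empty result only means none of these exclusions apply. The organization lists are examples ("including"), so it doesn't guarantee the feature is available.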
