Beta | Dec 9, 2026

MCP Tasks is now available in beta on Claude Managed Agents

In beta, an MCP server can now run a long call as an MCP Task for up to 24 hours while your agent keeps working.

Department: Engineering
[Image: Console's Managed Agents Sessions list: two sessions, one running, IDs grayed]

In Claude Managed Agents, an MCP server can now run a call as an MCP Task, a background job that runs for up to 24 hours while your agent keeps working and replying to your messages.
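
To picture the flow, here is a minimal local sketch in Python's asyncio: a slow call runs in the background while the agent answers messages, and its result arrives when the call ends. It is an analogy, not the service's implementation. The slow_tool_call and run_session names, the short delay, and the timeout handling are all hypothetical; only the 24-hour limit comes from this update.

```python
import asyncio

MAX_TASK_SECONDS = 24 * 60 * 60  # the 24-hour limit on an MCP Task


async def slow_tool_call() -> str:
    """Hypothetical stand-in for a long call on an MCP server."""
    await asyncio.sleep(0.05)  # assumption: a short delay replaces hours of work
    return "report ready"


async def run_session(messages: list[str]) -> list[str]:
    """Hypothetical agent loop that replies while a background call runs."""
    log: list[str] = []

    async def background_job() -> None:
        # Assumption: the limit is modeled as a local timeout.
        result = await asyncio.wait_for(slow_tool_call(), timeout=MAX_TASK_SECONDS)
        log.append(f"task result: {result}")

    task = asyncio.create_task(background_job())  # start it without waiting
    for message in messages:
        log.append(f"replied to: {message}")
        await asyncio.sleep(0)  # yield so the background job can make progress
    await task  # keep the loop alive until the result is recorded
    return log


if __name__ == "__main__":
    for line in asyncio.run(run_session(["status?", "any news?"])):
        print(line)
```

Both replies are logged before the result, because the loop does not wait on the slow call between messages.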

To start, turn on async tools by setting async_tools to {"type": "enabled"} when you create a session. When an MCP Task finishes, its result goes back to your agent.
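
A minimal sketch of adding that setting to your session parameters. The with_async_tools helper is hypothetical, and the sketch leaves out the other session fields and the request itself.

```python
import json
from typing import Any


def with_async_tools(session_params: dict[str, Any]) -> dict[str, Any]:
    """Hypothetical helper: return a copy of the params with async tools on."""
    return {**session_params, "async_tools": {"type": "enabled"}}


if __name__ == "__main__":
    # Replace the empty dict with the parameters you already use to create a session.
    print(json.dumps(with_async_tools({})))
    # prints {"async_tools": {"type": "enabled"}}
```

Returning a copy leaves your original parameters unchanged, so you can reuse them for sessions that don't need async tools.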

MCP Tasks is in beta for eligible models on the Claude API, Claude Platform on AWS, and Claude Models on Google Cloud (Anthropic managed). It works with MCP servers that support both the MCP Tasks extension and protocol version 2026-07-28.
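
The two server requirements can be sketched as a simple check, assuming you already know what each of your servers supports. The ServerSupport type, its fields, and the meets_task_requirements function are hypothetical bookkeeping for illustration, not part of the MCP protocol or the Claude API.

```python
from dataclasses import dataclass

REQUIRED_PROTOCOL_VERSION = "2026-07-28"


@dataclass(frozen=True)
class ServerSupport:
    """Hypothetical record of what one MCP server supports."""

    protocol_versions: frozenset[str]
    has_tasks_extension: bool


def meets_task_requirements(server: ServerSupport) -> bool:
    """Hypothetical check: both the extension and the version are needed."""
    return (
        server.has_tasks_extension
        and REQUIRED_PROTOCOL_VERSION in server.protocol_versions
    )


if __name__ == "__main__":
    ready = ServerSupport(frozenset({"2026-07-28"}), has_tasks_extension=True)
    no_extension = ServerSupport(frozenset({"2026-07-28"}), has_tasks_extension=False)
    print(meets_task_requirements(ready))  # prints True
    print(meets_task_requirements(no_extension))  # prints False
```

This covers only the server side; the model also has to be eligible.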

You're billed for session runtime for as long as an MCP Task runs.
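
As a rough way to budget for this, here is a sketch using the public list rate for session runtime, $0.08 per hour. The estimate_runtime_cost function is hypothetical.

```python
from decimal import Decimal

MAX_TASK_HOURS = Decimal(24)  # an MCP Task runs for up to 24 hours


def estimate_runtime_cost(task_hours: Decimal, hourly_rate: Decimal) -> Decimal:
    """Hypothetical estimate of session runtime cost while one task runs."""
    if task_hours < 0:
        raise ValueError("task_hours must not be negative")
    # Hours times the hourly rate, capped at the task limit.
    return min(task_hours, MAX_TASK_HOURS) * hourly_rate


if __name__ == "__main__":
    list_rate = Decimal("0.08")  # list rate in USD per hour of session runtime
    print(estimate_runtime_cost(Decimal(6), list_rate))  # prints 0.48
    print(estimate_runtime_cost(Decimal(24), list_rate))  # prints 1.92
```

At this rate, a single task adds at most 24 times the hourly rate in session runtime.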
