Beta · Dec 18, 2026

Claude can now see images returned through the MCP connector

In beta on the Messages API, Claude now gets the actual image when a tool on a remote MCP server returns one, instead of a line of text.

Department: Engineering
Account type: API
[Figure: Diagram of a chart image from a remote MCP server passing through the MCP connector to Claude]

When a tool on a remote Model Context Protocol (MCP) server returns an image in its result, the MCP connector now passes that image to Claude. Previously, Claude couldn't see the image and received only a line of text saying the tool had returned one.
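
As a rough illustration of the server side, here is a minimal sketch of a tool result that carries an image. It assumes the image content shape from the MCP specification (type, base64 data, and mimeType). The helper name image_tool_result and the caption are hypothetical, and the bytes are only a PNG file signature standing in for a real chart.

```python
import base64


def image_tool_result(png_bytes: bytes, caption: str) -> dict:
    """Hypothetical helper: build an MCP tool result with a caption and a PNG."""
    return {
        "content": [
            {"type": "text", "text": caption},
            {
                # Assumption: image block shape per the MCP specification.
                "type": "image",
                "data": base64.b64encode(png_bytes).decode("ascii"),
                "mimeType": "image/png",
            },
        ],
        "isError": False,
    }


# Placeholder bytes: the 8-byte PNG signature only, not a complete image.
PNG_SIGNATURE = b"\x89PNG\r\n\x1a\n"
result = image_tool_result(PNG_SIGNATURE, "Example chart")
print([block["type"] for block in result["content"]])  # ['text', 'image']
```

The image block is the part of the result that used to reach Claude only as a line of text.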

The change is in beta for developers who connect to remote MCP servers directly from the Messages API. To turn it on, send mcp-client-2026-11-21 as your only MCP beta header.
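
A minimal sketch of opting in might look like the following. The value mcp-client-2026-11-21 comes from this announcement. It goes in the anthropic-beta header, which takes comma-separated values. The mcp-client- prefix is used to spot older MCP connector betas such as mcp-client-2025-11-20, and the mcp_servers and mcp_toolset request fields are the ones used with that earlier beta. The helper names, server name, server URL, model ID, and API key are hypothetical placeholders.

```python
import json
import urllib.request

MCP_BETA = "mcp-client-2026-11-21"


def beta_header(existing: list) -> str:
    """Hypothetical helper: drop other MCP betas, keep the rest, add the new one."""
    # Drop older values such as "mcp-client-2025-11-20".
    others = [b for b in existing if not b.startswith("mcp-client-")]
    return ",".join(others + [MCP_BETA])


def build_request(api_key: str, model: str, server_url: str,
                  betas: list) -> urllib.request.Request:
    """Hypothetical helper: build (but do not send) a Messages API request."""
    body = {
        "model": model,
        "max_tokens": 1024,
        "messages": [{"role": "user", "content": "Describe the chart."}],
        "mcp_servers": [{"type": "url", "url": server_url, "name": "charts"}],
        "tools": [{"type": "mcp_toolset", "mcp_server_name": "charts"}],
    }
    return urllib.request.Request(
        "https://api.anthropic.com/v1/messages",
        data=json.dumps(body).encode("utf-8"),
        headers={
            "content-type": "application/json",
            "x-api-key": api_key,
            "anthropic-version": "2026-10-21",
            "anthropic-beta": beta_header(betas),
        },
        method="POST",
    )


# All arguments are placeholders, including the older beta value being replaced.
req = build_request("YOUR_API_KEY", "YOUR_MODEL_ID",
                    "https://mcp.example.com/mcp", ["mcp-client-older"])
print(req.get_header("Anthropic-beta"))  # mcp-client-2026-11-21
```

With real values filled in, urllib.request.urlopen(req) sends the request. Filtering out older MCP values, rather than just appending the new one, keeps mcp-client-2026-11-21 as the only MCP beta while leaving unrelated betas in place.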
