MCP tunnels are now generally available on Claude Enterprise

Connect Claude to MCP servers inside your private network with MCP tunnels, now generally available on Claude Enterprise.

Product: Claude
Account type: Enterprise
[Figure: Diagram of Claude beside a private network where one tunnel links out to several MCP servers]

MCP tunnels are now generally available on Claude Enterprise, so you can connect Claude to MCP servers inside your private network without opening inbound firewall ports.

To get access, contact your Anthropic account team.

Your infrastructure team runs the tunnel software inside your network. Members then use the MCP servers behind the tunnel as custom connectors.
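
To show how a tunnel can work without inbound ports, here is a minimal sketch of the general reverse tunnel pattern. It assumes the software inside the network dials out and that requests then travel back over that one connection. This is not Anthropic's tunnel software or protocol: the relay, the newline-delimited JSON framing, the server names, and every function name are hypothetical, and authentication and encryption are left out.

```python
import json
import socket
import threading

# Hypothetical stand-ins for MCP servers inside the private network.
PRIVATE_SERVERS = {
    "wiki": lambda method: {"server": "wiki", "method": method},
    "tickets": lambda method: {"server": "tickets", "method": method},
}


def run_tunnel_agent(relay_addr):
    """Hypothetical agent: dials out and never listens on a port."""
    with socket.create_connection(relay_addr) as conn, conn.makefile("rb") as reader:
        # Assumed framing: one JSON message per line, until the relay hangs up.
        for line in reader:
            msg = json.loads(line)
            handler = PRIVATE_SERVERS.get(msg["server"])
            reply = handler(msg["method"]) if handler else {"error": "unknown server"}
            conn.sendall(json.dumps(reply).encode() + b"\n")


def relay_requests(requests):
    """Hypothetical outside relay: sends requests over the agent's connection."""
    # Loopback stands in for a public endpoint; port 0 picks a free port.
    with socket.create_server(("127.0.0.1", 0)) as relay:
        agent = threading.Thread(target=run_tunnel_agent, args=(relay.getsockname(),))
        agent.start()
        conn, _ = relay.accept()  # The agent opened this connection.
        replies = []
        with conn, conn.makefile("rb") as reader:
            for msg in requests:
                conn.sendall(json.dumps(msg).encode() + b"\n")
                replies.append(json.loads(reader.readline()))
        agent.join()  # Closing the connection ends the agent's loop.
    return replies


replies = relay_requests([
    {"server": "wiki", "method": "tools/list"},
    {"server": "tickets", "method": "tools/list"},
    {"server": "payroll", "method": "tools/list"},  # Not behind the tunnel.
])
print(replies)
```

In this sketch only the relay listens, so the private side needs just an outbound connection, and one connection can reach several servers.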

Tunnels are not available for HIPAA-ready organizations. Existing research preview tunnels keep working, but they are not migrated automatically.

Read the MCP tunnels docs to get started.
