Beta · May 19, 2026

MCP tunnels are now available as a research preview

This research preview lets you connect Claude to MCP servers that run inside your private network.

Account type: API

[Image: Claude Console MCP tunnel page with its domain, MCP tunnels selected under Manage]

MCP tunnels are now available as a research preview. They connect Claude to MCP servers inside your private network without opening inbound ports or exposing services to the public internet, so agents can reach internal systems while those services stay within your enterprise boundary.
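
To see how a private service can be reachable without an inbound port, here is a minimal sketch of a generic reverse tunnel, assuming the private side dials out to a relay and requests travel back over that same connection. It illustrates the general pattern only, not how MCP tunnels are actually implemented. The names `internal_service`, `run_connector`, and `relay_demo`, the newline-delimited JSON-RPC framing over plain TCP, and the localhost relay are all hypothetical, and authentication and encryption are left out.

```python
import json
import socket
import threading


def internal_service(request):
    """Hypothetical stand-in for a private MCP server."""
    if request["method"] == "ping":
        return {"jsonrpc": "2.0", "id": request["id"], "result": {}}
    return {
        "jsonrpc": "2.0",
        "id": request["id"],
        "error": {"code": -32601, "message": "Method not found"},
    }


def run_connector(relay_addr):
    """Hypothetical private-side connector: it dials out and never listens."""
    with socket.create_connection(relay_addr) as conn, conn.makefile("rb") as reader:
        # Assumed framing: one JSON message per line, until the relay hangs up.
        for line in reader:
            reply = internal_service(json.loads(line))
            conn.sendall(json.dumps(reply).encode() + b"\n")


def relay_demo(requests):
    """Hypothetical public-side relay: the only side with a listening port."""
    replies = []
    with socket.create_server(("127.0.0.1", 0)) as listener:
        # A thread stands in for a process running inside the private network.
        connector = threading.Thread(
            target=run_connector, args=(listener.getsockname(),)
        )
        connector.start()
        conn, _ = listener.accept()  # the connector's outbound connection
        with conn, conn.makefile("rb") as reader:
            for request in requests:
                # Send each request back over the connection the connector opened.
                conn.sendall(json.dumps(request).encode() + b"\n")
                replies.append(json.loads(reader.readline()))
    connector.join()
    return replies


if __name__ == "__main__":
    for reply in relay_demo([{"jsonrpc": "2.0", "id": 1, "method": "ping"}]):
        print(reply)
```

In this sketch only the relay accepts connections, so a firewall in front of the connector would need to allow outbound traffic to the relay and nothing inbound.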

Organization admins manage tunnels in the Claude Console. To use the preview, you need to request access.
