Memory now works across chat and Cowork, and you decide what is in it

Memory now works across chat and Cowork in the cloud.

Product: Claude
Feature: Memory
[Image: Claude sidebar with its Chat and Cowork tab, beside Settings open on Memory habits]

What Claude remembers in chat now comes with you into Cowork, so you don't have to re-explain yourself when you move from a conversation to a task.

Everything Claude remembers is listed under Topics in Settings > Your Claude, where you can edit or delete any item. Sensitive topics such as health or beliefs stay out of memory unless you turn on the "Include sensitive topics in memory" setting.

Memory is on by default for Free, Pro, Max, and Ultra plans. On Team and Enterprise plans, admins control availability in Organization settings, and memory stays off for each user until they turn it on.
