Claude's memory is now a set of entries, not a daily summary

Claude now keeps what it remembers as separate entries, sorted by category, and updates them as you talk.

Product: Claude
Feature: Memory
[Image: Claude Settings dialog with Memory selected, entries filed under Habits and People]

Claude's memory is now a set of separate entries, each filed under a category, instead of one summary written once a day. Claude reads and updates these entries while you talk, so what you say can carry into your next conversation right away.
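
One way to picture this is a small store where each entry can change on its own and be read back immediately, with no daily rewrite in between. This is a rough sketch of the idea, not how Claude actually stores memory. Only the category names Habits and People come from the Settings dialog; the EntryMemory class, its methods, the entry keys, and the sample text are all hypothetical.

```python
from collections import defaultdict


class EntryMemory:
    """Hypothetical store of separate entries, filed by category."""

    def __init__(self):
        # Assumption: each entry has a short key that is unique in its category.
        self._entries = defaultdict(dict)

    def update(self, category, key, text):
        """Add an entry or overwrite it, leaving all other entries untouched."""
        self._entries[category][key] = text

    def read(self, category):
        """Return a copy of the entries currently filed under a category."""
        return dict(self._entries.get(category, {}))


# Hypothetical sample entries.
memory = EntryMemory()
memory.update("Habits", "exercise", "Runs in the morning")
memory.update("People", "sister", "Lives abroad")

# A later remark changes one entry, and the next read sees it right away.
memory.update("Habits", "exercise", "Runs in the evening")
print(memory.read("Habits"))  # {'exercise': 'Runs in the evening'}
```

In this sketch, changing the Habits entry leaves the People entry as it was.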

You can review, edit, or turn off memory in Settings > Your Claude.
