Beta · Nov 2, 2026

Message threads send only new messages each turn

Long conversations and agent loops send smaller requests and get a lower time to first token. In public beta.

Department: Engineering
Account type: API

With message threads, the first request includes the full conversation and starts a thread. Each later request sends only the new messages and the ID of the previous response.
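
A small offline sketch can show the difference in request size by counting messages sent per turn, with and without a thread. It makes no API calls, all names in it are hypothetical, and it assumes the thread already holds the previous response, so the client does not resend it.

```python
def simulate(prior_messages, turns):
    """Return (messages sent per turn without a thread, with a thread).

    Hypothetical model for illustration only; no API is called.
    """
    history = [f"earlier-{i}" for i in range(prior_messages)]
    previous_response_id = None  # None means no thread has been started yet
    held_by_thread = 0           # how many history entries the thread already has
    full_counts, thread_counts = [], []

    for turn in range(turns):
        history.append(f"user-{turn}")

        # Without a thread, every request carries the whole conversation.
        full_counts.append(len(history))

        # With a thread, only the first request carries everything.
        if previous_response_id is None:
            outgoing = history
        else:
            outgoing = history[held_by_thread:]
        thread_counts.append(len(outgoing))

        # Assumption: the reply becomes part of the thread and is not resent.
        history.append(f"assistant-{turn}")
        held_by_thread = len(history)
        previous_response_id = f"response-{turn}"  # made-up ID format

    return full_counts, thread_counts


print(simulate(prior_messages=4, turns=3))  # ([5, 7, 9], [5, 1, 1])
```

In this model, a request without a thread grows every turn, while a threaded request after the first contains only what was added since the last response.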

Message threads are on by default for most Claude Code users. In Claude Code, median time to first token drops by about 35% for requests with 500K to 1M tokens. To use threads in your own requests, add the thread parameter and the message-threads-2026-08-12 beta header.
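
A minimal sketch of where those two pieces go in a raw Claude API request, built but not sent. The beta name goes in the anthropic-beta header and thread is a top-level body field. The thread value is {"type": "create"} on the first request, and {"type": "continue", "previous_message_id": ...} with the ID of the previous response on later ones; build_request and the placeholder values are hypothetical.

```python
import json

BETA_NAME = "message-threads-2026-08-12"


def build_request(api_key, model, messages, thread, max_tokens=1024):
    """Hypothetical helper: assemble headers and a JSON body without sending them."""
    headers = {
        "x-api-key": api_key,
        "anthropic-version": "2026-10-21",
        "anthropic-beta": BETA_NAME,  # opts the request in to the beta
        "content-type": "application/json",
    }
    body = {
        "model": model,
        "max_tokens": max_tokens,
        "messages": messages,
        # thread is a top-level field. Its value is passed through as-is.
        "thread": thread,
    }
    return headers, json.dumps(body)


# Placeholder API key and model; replace them before making a real call.
headers, payload = build_request(
    api_key="YOUR_API_KEY",
    model="YOUR_MODEL",
    messages=[{"role": "user", "content": "Summarize the last change."}],
    thread={"type": "create"},
)
print(headers["anthropic-beta"])  # message-threads-2026-08-12
```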

A thread expires 5 minutes after its last request and is deleted within 1 hour of its last use. Message threads are in public beta on the Claude API, Claude Platform on AWS, Claude Models on Google Cloud (Anthropic managed), and Claude in Microsoft Foundry.
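
One way a client might account for the 5-minute expiry is to keep the full conversation locally and start a new thread after an idle gap. This is a sketch, and ThreadState and its fields are hypothetical.

```python
from dataclasses import dataclass
from typing import Optional

THREAD_TTL_SECONDS = 5 * 60  # a thread expires 5 minutes after its last request


@dataclass
class ThreadState:
    """Hypothetical client-side record of the current thread."""
    previous_response_id: Optional[str] = None
    last_request_at: float = 0.0  # seconds, from a clock such as time.monotonic()
    held_by_thread: int = 0       # history entries the thread is assumed to hold

    def plan(self, history, now):
        """Return (messages to send, previous response ID or None)."""
        expired = now - self.last_request_at >= THREAD_TTL_SECONDS
        if self.previous_response_id is None or expired:
            # Send the full history with thread {"type": "create"} to start a fresh thread.
            return list(history), None
        return history[self.held_by_thread:], self.previous_response_id


history = ["user-0", "assistant-0", "user-1"]
state = ThreadState("response-0", last_request_at=1000.0, held_by_thread=2)

print(state.plan(history, now=1120.0))  # (['user-1'], 'response-0')
print(state.plan(history, now=1400.0))  # (['user-0', 'assistant-0', 'user-1'], None)
```

A local timer only estimates the server's expiry, so a request sent close to the 5-minute mark could still find the thread expired. Keeping the full history on the client leaves a way to start over.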
