Messages API requests can now be up to 128 MB

The request size limit for the Messages API and the Token Counting API rose from 32 MB to 128 MB on the native Claude API.

Department: Engineering
Account type: API

Requests to the Messages API and the Token Counting API can now be up to 128 MB on the native Claude API, up from 32 MB. Long agent conversations and requests with many images or documents are less likely to need trimming before they are sent. A request that exceeds the limit returns a 413 request_too_large error.
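
If a conversation still grows past the limit, one option is to measure the serialized body and trim it on the client before sending. Here is a minimal sketch, assuming that "MB" means decimal megabytes, that the limit applies to the JSON request body, and that its "messages" list alternates user and assistant turns. The names body_size and trim_to_fit are hypothetical helpers, not part of any SDK.

```python
import json

# Assumption: "128 MB" is read as decimal megabytes, the smaller of the two
# common readings, so this check errs on the conservative side.
MAX_REQUEST_BYTES = 128 * 1000 * 1000


def body_size(body: dict) -> int:
    """Hypothetical helper: byte length of the body serialized as UTF-8 JSON."""
    return len(json.dumps(body).encode("utf-8"))


def trim_to_fit(body: dict, limit: int = MAX_REQUEST_BYTES) -> dict:
    """Hypothetical helper: drop the oldest turns until the body fits the limit."""
    messages = list(body["messages"])
    while body_size({**body, "messages": messages}) > limit:
        if len(messages) <= 2:
            # Dropping another pair would leave no messages to send.
            raise ValueError("request cannot be trimmed to fit the limit")
        # Assumption: turns alternate user/assistant, so removing two at a
        # time keeps a user turn at the front of the list.
        messages = messages[2:]
    return {**body, "messages": messages}


# Usage with a deliberately tiny limit so the trimming is visible.
request = {
    "messages": [
        {"role": "user", "content": "x" * 100},
        {"role": "assistant", "content": "ok"},
        {"role": "user", "content": "hi"},
    ]
}
trimmed = trim_to_fit(request, limit=80)
print(len(trimmed["messages"]))  # 1
```

Your HTTP client may serialize the body slightly differently, so leave some headroom and still handle a 413 response. Agent conversations with tool calls would likely need a smarter rule that keeps each call together with its result.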

Other platforms keep their existing limits, which range from 20 MB on Amazon Bedrock to 32 MB on Microsoft Foundry.
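
Because the limit depends on the platform, a request that fits on one may be too large for another. This small sketch compares a request size against the three limits named in this update, assuming decimal megabytes and an inclusive limit. The dictionary keys and the platforms_that_fit function are hypothetical names chosen for illustration.

```python
# Assumption: decimal megabytes.
MB = 1000 * 1000

# Limits named in this update; the keys are hypothetical labels, not API values.
REQUEST_LIMITS = {
    "claude_api": 128 * MB,
    "amazon_bedrock": 20 * MB,
    "microsoft_foundry": 32 * MB,
}


def platforms_that_fit(size_bytes: int) -> list:
    """Hypothetical helper: sorted platforms whose limit is at least size_bytes."""
    # Assumption: a request exactly at the limit is accepted.
    return sorted(
        name for name, limit in REQUEST_LIMITS.items() if size_bytes <= limit
    )


print(platforms_that_fit(25 * MB))   # ['claude_api', 'microsoft_foundry']
print(platforms_that_fit(100 * MB))  # ['claude_api']
```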
