The Microsoft 365 connector can now write, not just search

With write tools turned on, Claude can now send email, manage calendar events, and update files in OneDrive and SharePoint.

Product: Claude
Feature: Plugins
Account type: Team, Enterprise
[Image: Microsoft 365 connector settings listing Write/delete tools, including outlook_send_mail]

The Microsoft 365 connector can now write, not just read and search. Turn on write tools and Claude can draft, send, and organize email, manage events on your calendar, change mailbox settings, and create or update files in OneDrive and SharePoint. Reading and searching work as before, and Microsoft Teams is still read-only.

Write tools need two approvals before members can use them. A Microsoft Entra administrator consents to the updated permission set, and an admin turns the tools on for your organization.
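As a rough model of that rule, here is a minimal sketch, assuming each approval is a simple on/off flag. All names in it (Approvals, can_write, the service labels) are hypothetical and made up for illustration; they are not the connector's settings or API.

```python
from dataclasses import dataclass

# Hypothetical labels for the areas this update makes writable.
# Teams is left out because it is still read-only.
WRITABLE_SERVICES = frozenset(
    {"email", "calendar", "mailbox_settings", "onedrive", "sharepoint"}
)


@dataclass(frozen=True)
class Approvals:
    """Hypothetical record of the two approvals, modeled as on/off flags."""

    entra_consent: bool = False  # Entra administrator consented to the updated permissions
    tools_enabled: bool = False  # an admin turned write tools on for the organization


def can_write(service: str, approvals: Approvals) -> bool:
    """Hypothetical check: both approvals are given and the service is writable."""
    return (
        approvals.entra_consent
        and approvals.tools_enabled
        and service in WRITABLE_SERVICES
    )


both = Approvals(entra_consent=True, tools_enabled=True)
print(can_write("email", Approvals(entra_consent=True)))  # False: only one approval
print(can_write("email", both))  # True
print(can_write("teams", both))  # False: Teams stays read-only
```

In this model, neither approval is enough alone, and having both still does not make Teams writable.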
