Connect a personal Microsoft account to Claude

Outlook.com, Hotmail, Live, and MSN accounts can connect Outlook and OneDrive to Claude on the Free, Pro, Max, and Ultra plans, with no admin required.

Product: Claude
Feature: Plugins
Account type: Individual
[Image: Connect Microsoft 365 dialog with Personal account selected over Work or school account]

You can now connect your own Outlook.com, Hotmail, Live, or MSN account to Claude and have it search your mail and files, draft and send email, manage your calendar, and create or update files in OneDrive. This works on the Free, Pro, Max, and Ultra plans and doesn't require an admin.

On the web, add the Microsoft 365 connector in Connectors and choose Personal account. After that, the connector also works in Claude for iOS and Android. A personal account doesn't currently include SharePoint, Teams, shared mailboxes, or inbox rules, and the Personal account option isn't shown on Team and Enterprise plans.
