Microsoft 365 connector write tools turning on by default

Starting December 9, off-by-default Microsoft 365 write tools will gradually turn on, set to Always ask, for organizations that first added the connector before November 9.

Product: Claude
Department: IT and admins
Account type: Team, Enterprise

Starting December 9, write tools that are off by default and that no admin has blocked will gradually turn on, set to Always ask. This applies to eligible Team and Enterprise organizations that first added the Microsoft 365 connector before November 9.
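
These conditions can be read as a single check per tool. The following is a minimal sketch of that reading, not the product's actual logic. The function and parameter names are hypothetical, `eligible` stands in for eligibility criteria this notice does not spell out, and the cutoff is passed in because only the month and day (November 9) are stated.

```python
from datetime import date


def turns_on_in_rollout(plan: str, eligible: bool, first_added: date,
                        cutoff: date, off_by_default: bool,
                        admin_blocked: bool) -> bool:
    """Hypothetical check: would this write tool be turned on with Always ask?"""
    # Organization conditions: plan, eligibility, and when the connector was added.
    # "Before November 9" is read as strictly earlier than the cutoff date.
    org_in_scope = (
        plan in {"Team", "Enterprise"}
        and eligible  # assumption: placeholder for unstated criteria
        and first_added < cutoff
    )
    # Tool conditions: off by default and not blocked by any admin.
    tool_in_scope = off_by_default and not admin_blocked
    return org_in_scope and tool_in_scope


# The year below is an assumption, used only to build example dates.
cutoff = date(2026, 11, 9)
print(turns_on_in_rollout("Team", True, date(2026, 11, 8), cutoff, True, False))  # True
print(turns_on_in_rollout("Team", True, date(2026, 11, 8), cutoff, True, True))   # False
```

Because the rollout is gradual, a True result here indicates only that a tool is in scope, not the day it turns on.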

Saved settings are kept, so a blocked tool or connector stays Blocked. If a tool is set to Always allow, Claude may use it without asking anyone first, including in “Automatically approve” mode and in some scheduled tasks.
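
One way to picture how the three settings relate is the small sketch that follows. The names `Setting` and `outcome` are hypothetical.

```python
from enum import Enum


class Setting(Enum):
    """The three settings named in this notice (hypothetical representation)."""
    BLOCKED = "Blocked"
    ALWAYS_ASK = "Always ask"
    ALWAYS_ALLOW = "Always allow"


def outcome(tool: Setting) -> str:
    """Hypothetical summary of what happens when Claude reaches for a tool."""
    if tool is Setting.BLOCKED:
        return "unavailable"
    # Always allow: Claude may proceed without asking anyone first.
    if tool is Setting.ALWAYS_ALLOW:
        return "may run without asking"
    # Remaining case is Always ask.
    return "asks first"


print(outcome(Setting.ALWAYS_ALLOW))  # may run without asking
print(outcome(Setting.BLOCKED))       # unavailable
```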

You can review write tools in Connectors and block any you want to keep off. Saving takes effect immediately: unblocked tools turn on, and members' earlier Always allow choices can apply, so Claude may stop asking before it uses those tools. See the Help Center for more details.
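
To reason about the effect of a save, it may help to list which earlier Always allow choices could apply once a tool is left unblocked. This is a rough sketch over made-up data, not a Connectors feature or API; the function, member names, and tool names are all hypothetical.

```python
def may_stop_asking(blocked: set[str],
                    member_choices: dict[str, dict[str, str]]) -> list[tuple[str, str]]:
    """Hypothetical audit: (member, tool) pairs where Claude may stop asking after a save."""
    return sorted(
        (member, tool)
        for member, choices in member_choices.items()
        for tool, choice in choices.items()
        # Only unblocked tools with an earlier Always allow choice qualify.
        if tool not in blocked and choice == "Always allow"
    )


# Hypothetical members and write tool names, for illustration only.
choices = {
    "member_a": {"tool_x": "Always allow", "tool_y": "Always ask"},
    "member_b": {"tool_x": "Always ask", "tool_y": "Always allow"},
}
print(may_stop_asking({"tool_x"}, choices))  # [('member_b', 'tool_y')]
```

In this example, blocking `tool_x` keeps the Always allow choice from `member_a` inactive, while leaving `tool_y` unblocked lets the choice from `member_b` apply.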
