Beta · Sep 1, 2026

Change effort and instructions partway through a long conversation

Three betas for long conversations: per-message effort, turn-scoped system messages, and progress notes from thinking.

Department: Engineering
Account type: API

Three betas now give you more control over long conversations:

  • Add a system message with output_config.effort inside messages to change effort for later turns while preserving the prompt cache.
  • Set clear_at to next_user_message so that a system message renders for the current turn only, then stays in history at no token cost.
  • Set thinking.display to updates to get the short progress notes Claude writes between tool calls, so your users have something to read while an agent works.
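
Here is a minimal sketch of a request body that uses all three options; it only builds the payload and sends nothing. The names output_config.effort, clear_at, next_user_message, thinking.display, and updates come from this note. The rest is assumed: that output_config and clear_at sit as top-level keys on the system message, that such messages carry text content, that they go after the current user message, and that "high" is a valid effort value. The system_message helper and the model ID are hypothetical.

```python
import json


def system_message(text, effort=None, this_turn_only=False):
    """Hypothetical helper: build a system message for the messages array."""
    message = {"role": "system", "content": text}
    if effort is not None:
        # Assumption: output_config is a top-level key on the message.
        message["output_config"] = {"effort": effort}
    if this_turn_only:
        # Assumption: clear_at is a top-level key on the message.
        message["clear_at"] = "next_user_message"
    return message


# Earlier turns, left exactly as they were first sent.
history = [
    {"role": "user", "content": "Summarize the failing tests."},
    {"role": "assistant", "content": "Two tests fail in the parser module."},
]

# New messages are appended, never spliced into the history.
# Assumption: system messages follow the current user message, so that
# the *next* user message is the one that clears the turn-scoped one.
messages = history + [
    {"role": "user", "content": "Find the root cause and propose a fix."},
    system_message("Investigate carefully from here on.", effort="high"),
    system_message("Answer in three bullet points.", this_turn_only=True),
]

request_body = {
    "model": "your-model-id",  # Hypothetical placeholder, not a real ID.
    "max_tokens": 4096,
    "thinking": {"type": "adaptive", "display": "updates"},
    "messages": messages,
}

print(json.dumps(request_body, indent=2))
```

The sketch appends messages instead of editing earlier ones because prompt caching matches on a prefix: as long as the earlier turns stay unchanged, the cached prefix can still be reused.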

Each beta has its own header: mid-conversation-output-config-2026-07-01 for per-message effort, mid-conversation-system-clear-at-2026-08-21 for turn-scoped system messages, and thinking-display-updates-2026-08-18 for progress notes. Per-message effort works on Claude Fable 5.1, Claude Mythos 5.1, and Claude Opus 5 on the Claude API.
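
A minimal sketch of opting in to one or more of these betas, assuming they are sent as a comma-separated list in the anthropic-beta request header. The header values come from this note; the short feature keys and the beta_header helper are hypothetical names chosen for illustration.

```python
# Hypothetical short keys mapped to the header values from this note.
BETA_HEADERS = {
    "effort": "mid-conversation-output-config-2026-07-01",
    "clear_at": "mid-conversation-system-clear-at-2026-08-21",
    "updates": "thinking-display-updates-2026-08-18",
}


def beta_header(*features):
    """Hypothetical helper: build the header that enables the given betas."""
    unknown = [name for name in features if name not in BETA_HEADERS]
    if unknown:
        raise ValueError(f"unknown features: {unknown}")
    # Assumption: several betas are joined with commas in one header.
    return {"anthropic-beta": ",".join(BETA_HEADERS[name] for name in features)}


# Enable per-message effort and progress notes, but not clear_at.
headers = beta_header("effort", "updates")
print(headers["anthropic-beta"])
```

Merge the result with your usual authentication and version headers before sending the request.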
