Change instructions mid-conversation and keep your cache

Send system messages after a user turn, so instructions can change in a long session without losing cache hits.

Department: Engineering
Account type: API

Instructions sometimes change partway through a long session. You can send a role: "system" message inside the messages array, after a user turn, and keep your prompt cache hits. The cache matches on the start of the prompt, so appending a message leaves the cached prefix intact, and an agent gets new instructions without paying to reprocess the conversation.
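Here is a minimal sketch of what such a request body might look like, built as plain data with no API call. The add_instruction helper, the MODEL_ID placeholder, the message text, and the position of the cache_control breakpoint are assumptions for illustration. The helper checks only that the new message follows a user turn, not any other placement rule.

```python
import copy
import json


def add_instruction(request, text):
    """Hypothetical helper: return a copy of request with a system message appended."""
    messages = request["messages"]
    # Checks only the "after a user turn" rule; other placement rules are not covered.
    if not messages or messages[-1]["role"] != "user":
        raise ValueError("the system message must follow a user turn")
    updated = copy.deepcopy(request)  # leave the caller's request untouched
    updated["messages"].append({"role": "system", "content": text})
    return updated


request = {
    "model": "MODEL_ID",  # placeholder: substitute a model ID that supports the feature
    "max_tokens": 1024,
    "system": "You are a coding agent.",  # original instructions, never edited
    "messages": [
        {"role": "user", "content": "Refactor the parser."},
        {"role": "assistant", "content": "Done. Want tests next?"},
        {
            "role": "user",
            "content": [
                {
                    "type": "text",
                    "text": "Yes, add tests.",
                    # Assumed breakpoint: cache everything up to this block.
                    "cache_control": {"type": "ephemeral"},
                }
            ],
        },
    ],
}

updated = add_instruction(request, "From now on, do not modify files outside tests/.")
print(json.dumps(updated, indent=2))
```

The top-level system field and all earlier messages are identical in both requests; only the tail of the messages array grows. Rewriting the system field instead would change the start of the prompt and invalidate the cached conversation after it. A real session also needs to meet the minimum cacheable prompt length, which this toy conversation does not.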

Placement rules limit where the system message can appear. The feature is available for Claude Opus 4.8 on the Claude API, Claude in Amazon Bedrock, and Google Cloud.
