Beta · Jul 24, 2026

Add or remove tools mid-conversation and keep your cache

A new beta lets you change a conversation's tool list from one turn to the next without losing the prompt cache.

Department: Engineering
Account type: API

A conversation's tool list no longer has to stay fixed. You can add or remove tools between turns and the prompt cache stays intact, so an agent can pick up a tool only when a task needs it and still keep the savings from caching.
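
Here is a minimal sketch of the client-side bookkeeping an agent might use to pick up and drop tools between turns. The catalog, the tool names, and the ToolSet helper are all hypothetical. The sketch only tracks which tools are active and what changed; it makes no claim about how the beta expects those changes to be sent.

```python
def make_tool(name, description, arg):
    """Hypothetical helper: build a tool definition with one string argument."""
    return {
        "name": name,
        "description": description,
        "input_schema": {
            "type": "object",
            "properties": {arg: {"type": "string"}},
            "required": [arg],
        },
    }


# Hypothetical catalog of every tool the agent could use.
CATALOG = {
    "search_docs": make_tool("search_docs", "Search internal docs.", "query"),
    "run_sql": make_tool("run_sql", "Run a read-only SQL query.", "sql"),
}


class ToolSet:
    """Hypothetical helper that tracks the tools active on the current turn."""

    def __init__(self, names):
        self.active = list(names)

    def update(self, add=(), remove=()):
        # Skip no-ops: tools already active, or tools that are not active.
        added = [n for n in dict.fromkeys(add) if n not in self.active]
        removed = [n for n in self.active if n in remove]
        # Surviving tools keep their order; new tools go at the end.
        self.active = [n for n in self.active if n not in removed] + added
        return added, removed

    def definitions(self):
        return [CATALOG[n] for n in self.active]


tools = ToolSet(["search_docs"])      # turn 1: search only
tools.update(add=["run_sql"])         # turn 2: the task needs a database
print(tools.active)                   # ['search_docs', 'run_sql']
tools.update(remove=["run_sql"])      # turn 3: the database work is done
print(tools.active)                   # ['search_docs']
```

Because update returns what was added and removed, and definitions returns the full list, the same helper works whether you end up sending the whole tool list or just the changes.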

It's in beta on Claude Fable 5, Claude Mythos 5, Claude Opus 5, and Claude Opus 4.8. To turn it on, send the mid-conversation-tool-changes-2026-07-01 beta header with your requests.
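
A rough sketch of attaching that header to a Messages API request follows. The value goes in the anthropic-beta header, the usual place for API betas. The model ID, API key, system prompt, and build_request helper are placeholders, and the body shows only a standard tools field, so check the beta's documentation for the exact shape of a tool change. The code builds the request but does not send it.

```python
import json
import urllib.request

BETA = "mid-conversation-tool-changes-2026-07-01"


def build_request(api_key, model, messages, tools):
    """Hypothetical helper: build (but do not send) a Messages API request."""
    body = {
        "model": model,
        "max_tokens": 1024,
        # Set a prompt-cache breakpoint at the end of the system prompt.
        "system": [{
            "type": "text",
            "text": "You are a helpful agent.",  # placeholder prompt
            "cache_control": {"type": "ephemeral"},
        }],
        # Standard tools field; this request does not show a tool change.
        "tools": tools,
        "messages": messages,
    }
    headers = {
        "content-type": "application/json",
        "x-api-key": api_key,
        "anthropic-version": "2026-10-21",
        # The beta name is passed through anthropic-beta.
        "anthropic-beta": BETA,
    }
    return urllib.request.Request(
        "https://api.anthropic.com/v1/messages",
        data=json.dumps(body).encode("utf-8"),
        headers=headers,
        method="POST",
    )


request = build_request(
    api_key="YOUR_API_KEY",    # placeholder
    model="YOUR_MODEL_ID",     # placeholder: the ID of a supported model
    messages=[{"role": "user", "content": "Hello"}],
    tools=[],                  # placeholder: your tool definitions
)
```

With real values filled in, urllib.request.urlopen(request) sends it. To see whether the cache survived a tool change, check usage.cache_read_input_tokens in the response; prompts below the model's minimum cacheable length, like the placeholder here, are not cached.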
