Dec 9, 2026

Mobile restrictions cover browsers, notifications, and calls

The mobile access setting for Team and Enterprise plans now also covers claude.ai in mobile browsers, push notifications, and Claude Duet voice calls.

Product: Claude
Surface: Mobile
Department: IT and admins

The setting that controls access to your organization from the Claude mobile apps now also covers claude.ai in phone and tablet browsers, push notifications to the mobile apps, and Claude Duet voice calls.

There's no new setting and no action needed: the expanded restriction already applies to anyone you've blocked from the Claude mobile apps. The setting is still under Organization settings > Capabilities > Claude mobile apps. The Help Center lists current limitations.
