Beta | Jul 1, 2026

Enterprise admins can now control model access for their team

Model entitlements, in beta, control which models and effort levels are available. Admins can also set a default.

Department: IT and admins
Account type: Enterprise
[Image: A role's model access table, with Opus 4.8 capped at Medium and Sonnet 5's effort menu open on High.]

Admins on Enterprise plans can now control which models their users can access and which effort levels they can use, either for specific roles or for the whole organization. These controls are on the model settings page in Admin settings. Model entitlements are in beta.
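One way to picture an entitlement is as a table that maps each allowed model to its highest allowed effort level. The minimal sketch below models that idea only; it is not a real API, since these settings are managed in Admin settings. The names (ORG_CAPS, ROLE_CAPS, is_allowed), the "support" role, and the sample caps other than Opus 4.8 at Medium are all placeholders.

```python
from enum import IntEnum


class Effort(IntEnum):
    # Three of the effort levels, ordered from lowest to highest.
    LOW = 1
    MEDIUM = 2
    HIGH = 3


# Hypothetical tables: model name -> highest allowed effort level.
# A model missing from a table is treated as unavailable.
ORG_CAPS = {"Opus 4.8": Effort.HIGH, "Sonnet 5": Effort.HIGH}
ROLE_CAPS = {
    # "support" is a hypothetical role with Opus 4.8 capped at Medium.
    "support": {"Opus 4.8": Effort.MEDIUM, "Sonnet 5": Effort.HIGH},
}


def is_allowed(caps: dict, model: str, effort: Effort) -> bool:
    """Hypothetical check: does this table allow this model at this effort?"""
    cap = caps.get(model)
    return cap is not None and effort <= cap


print(is_allowed(ROLE_CAPS["support"], "Opus 4.8", Effort.MEDIUM))  # True
print(is_allowed(ROLE_CAPS["support"], "Opus 4.8", Effort.HIGH))    # False
```

In this sketch, one table covers both controls: leaving a model out removes access to it, and lowering its cap limits effort without removing the model.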

You can also set the model that new conversations start with across chat, Cowork, and Claude Code, so routine work doesn't default to the most expensive option. In Claude Code, that choice shows up as Org default or Role default in /model for anyone who hasn't picked a model themselves.
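In Claude Code, the starting model can be thought of as a fallback chain. Here is a minimal sketch, in which the admin's default applies to anyone who hasn't picked a model themselves; the function starting_model and its parameters are hypothetical, not part of Claude Code.

```python
from typing import Optional, Tuple


def starting_model(
    user_choice: Optional[str],
    admin_default: Optional[str],
    admin_label: str,
) -> Tuple[Optional[str], Optional[str]]:
    """Hypothetical helper: return (model, label) for a new conversation."""
    if user_choice is not None:
        # The user picked a model, so no admin default label applies.
        return user_choice, None
    if admin_default is not None:
        # The label is "Org default" or "Role default".
        return admin_default, admin_label
    # No admin default is set; this sketch does not model that case further.
    return None, None


print(starting_model(None, "Sonnet 5", "Org default"))        # ('Sonnet 5', 'Org default')
print(starting_model("Opus 4.8", "Sonnet 5", "Org default"))  # ('Opus 4.8', None)
```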
