Beta · Aug 27, 2026

The Model Hardware Standard is now available as a research preview

A shared specification for AI agents to safely operate lab and manufacturing devices. Access is by application.

Department: Engineering

The Model Hardware Standard (MHS), a shared specification for AI agents to safely operate physical devices, is now available as a research preview.

It lets agents run several lab and manufacturing instruments, such as microscopes, liquid handlers, and robotic arms, in parallel. It also cuts integration work that usually takes weeks or months down to hours or minutes.

The research preview is open to a first group of scientific research labs and advanced manufacturers, and you can apply for access. Claude's spatial and physical reasoning still has limits, so expert oversight is required.
