Oct 7, 2026

Monthly API credits now come with Max, Ultra, and Team plans

Use the credits to run your own apps and agents on the Claude Platform. Claim them by linking a Console organization.

[Image: Claude Billing settings with the new API credits section under the Max plan]

Max, Ultra, and Team plans include monthly credits for the Claude Platform, so you can now run apps and agents of your own without adding a payment method.

  • Max gets $100 in credit a month.
  • Ultra gets $200 a month.
  • Team gets $20 per Standard seat and $100 per Premium seat, pooled and capped at $500 a month.
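The Team amount depends on seat counts, so here is a minimal sketch of the arithmetic. The dollar figures come from the list above. The function and constant names are hypothetical, and the sketch assumes a full month with no proration for seats added or removed partway through.

```python
# Dollar amounts per month, as listed for the Team plan.
STANDARD_SEAT_CREDIT = 20
PREMIUM_SEAT_CREDIT = 100
TEAM_MONTHLY_CAP = 500


def team_monthly_credit(standard_seats: int, premium_seats: int) -> int:
    """Hypothetical helper: estimate a Team plan's pooled monthly credit.

    Assumption: seat counts stay fixed for the whole month (no proration).
    """
    if standard_seats < 0 or premium_seats < 0:
        raise ValueError("seat counts cannot be negative")
    # Pool the per-seat amounts first, then cap the total.
    pooled = (standard_seats * STANDARD_SEAT_CREDIT
              + premium_seats * PREMIUM_SEAT_CREDIT)
    return min(pooled, TEAM_MONTHLY_CAP)


print(team_monthly_credit(5, 2))   # 100 + 200 = 300, under the cap
print(team_monthly_credit(10, 4))  # 200 + 400 = 600, capped at 500
```

By this arithmetic, a team reaches the cap with 25 Standard seats, 5 Premium seats, or any mix worth $500 or more.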

Claim the credits by linking a Claude Console organization. On Max or Ultra, go to Settings > Billing; on Team, go to Organization settings > Billing. The credits reach accounts over a few days.
