Beta · Jul 9, 2026

See a monthly recap of how you use Claude

Reflect shows your topics, busiest day, and working patterns. You can also now set break reminders and quiet hours.

Product: Claude
Account type: Individual
A monthly recap of how you use Claude

Settings > Wellbeing > Reflect now gives you a monthly recap of your time with Claude. It covers the topics you spent time on, the day and hour you were most active, and a few observations about how you work with Claude.

The recap is in beta for Free, Pro, Max, and Ultra plans, on the web and in Claude Desktop, and it requires memory to be turned on. You can also set optional break reminders and quiet hours.