Monthly recap is now available on mobile

Your monthly recap of how you work with Claude is now generally available, including in the iPhone and Android apps.

Product: Claude
Surface: Mobile
Account type: Individual
[Image: A phone showing Claude's monthly recap, with a headline for the month, most active day, and peak hour]

You can now open your monthly recap in the iPhone and Android apps, as well as on the web. The recap shows how you work with Claude each month.

The recap is available on Free, Pro, Max, and Ultra plans when memory is turned on. It isn't available on Team or Enterprise plans. It's still rolling out, so it may not be on every account yet. On the web, in the new Settings layout, find it under Settings > Wellbeing > Reflect.

Work that runs only on your own computer, such as local Claude Code sessions, isn't included in the recap. Some conversations are also left out, including incognito chats and conversations that used a health integration or your linked accounts in Personal Finance.