Beta · Dec 17, 2026

More voice and dictation languages

Voice mode and dictation now work in more languages, in beta on all plans.

Product: Claude
Feature: Voice

You can now talk with Claude in voice mode, or speak your prompts with dictation, in more of the languages you use.

Voice mode and dictation in languages other than English are in beta on all plans, including Free, Pro, Max, Ultra, Team, and Enterprise. Voice mode works in Claude for iOS and Android, in Claude Desktop, and on the web. Dictation works in Claude for iOS and Android.

To pick your voice mode language on the web or in Claude Desktop, go to Settings > Capabilities > Voice > Spoken language (or Settings > General > Voice > Language). In Claude for iOS or Android, go to Settings > Voice and dictation, then select Language under Voice mode or Dictation.
