Beta · Dec 14, 2026

Move chats into projects

You can now move your own chats into your private projects, in beta on Pro, Max, and Ultra plans.

Product: Claude
Feature: Projects
Account type: Individual
