Network secrets for Claude Code

You can now store API keys as network secrets in Claude Code cloud environments, so Claude can use a key without seeing it.

[Image: Claude Code Network secrets dialog with two saved host secrets, over the Code sidebar of its session]

You can now store an API key or token as a network secret on a Claude Code cloud environment. From any session in that environment, Claude can call the API with the key without ever seeing it.

After a request leaves the session's virtual machine (VM), Anthropic's agent proxy adds the key if the request goes to a host you listed, so the key stays outside the VM.

Environment variables still work, but anyone who uses the environment can read them. Network secrets are a second option that keeps the key out of the VM.

Network secrets are generally available on Pro, Max, Ultra, and Team plans in Anthropic-hosted Claude Code cloud environments. On the Enterprise plan, Owners can add them.
