Dec 10, 2026

Organization settings has a new menu

On Team and Enterprise plans, the Organization settings menu now has collapsible sections, with search and a notifications bell at the top of the page.

Product: Claude
Account type: Team, Enterprise

The Organization settings menu now groups pages into collapsible sections. Search and a notifications bell are at the top of the page.

Billing and Usage now sit in a new Spend section, and History is now called Billing history. Back to app has moved to the bottom of the menu, and personal settings are in the profile menu. Your settings, permissions, and links stay the same.

The new menu is rolling out on Team and Enterprise plans. Enterprise organizations with Home keep using Home for notifications.
