Claude for Nonprofits adds a plugin for fundraising, marketing, and hiring

A set of skills and connectors built with about 30 nonprofits, installed automatically for nonprofits on Team and Enterprise at no added cost.

Product: Claude
Feature: Plugins
Department: Marketing
Account type: Team, Enterprise
[Image: Claude for Nonprofits selected in the plugin list, beside a chat drafting fundraising work]

The new Claude for Nonprofits plugin is a set of skills and connectors built with about 30 nonprofits. It helps teams set up Claude with their organization's context and policies, supports fundraising from finding funders through drafting proposals and reports, and takes on marketing, hiring, and board-support work.

Start by asking Claude to map where your organization keeps its information, since the other skills build on that map.

The plugin is installed automatically for nonprofits on Team and Enterprise plans, at no additional cost.
