Beta · Oct 14, 2026

Trace API requests and agent sessions with OpenTelemetry

OpenTelemetry export, in beta, sends spans for Messages API requests and Claude Managed Agents sessions to your own tools.

Department: Engineering
Account type: API

[Image: Claude Console OpenTelemetry page with a Healthy trace destination and an Add destination button]

You can now trace Messages API requests and Claude Managed Agents sessions in your own observability platform, alongside the rest of your systems. OpenTelemetry export is in beta and sends traces to any platform that accepts the OpenTelemetry Protocol (OTLP).
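
To give a sense of what a platform that accepts OTLP receives, here is a minimal sketch that flattens a trace export into one record per span. The sample is written in the JSON encoding of OTLP. The `flatten_spans` helper, the service name, the span name, the IDs, and the timestamps are all hypothetical and do not reflect real Claude span data.

```python
import json


def flatten_spans(body: str) -> list:
    """Hypothetical helper: one record per span in an OTLP/JSON trace export."""
    records = []
    for resource_spans in json.loads(body).get("resourceSpans", []):
        # Resource attributes arrive as a list of key/value pairs.
        attributes = resource_spans.get("resource", {}).get("attributes", [])
        service = next(
            (a["value"].get("stringValue")
             for a in attributes if a["key"] == "service.name"),
            None,
        )
        for scope_spans in resource_spans.get("scopeSpans", []):
            for span in scope_spans.get("spans", []):
                # 64-bit nanosecond timestamps are encoded as decimal strings.
                start_ns = int(span["startTimeUnixNano"])
                end_ns = int(span["endTimeUnixNano"])
                records.append({
                    "service": service,
                    "trace_id": span["traceId"],
                    "name": span["name"],
                    "duration_ms": (end_ns - start_ns) / 1_000_000,
                })
    return records


# Every value below is made up for illustration.
sample_body = json.dumps({
    "resourceSpans": [{
        "resource": {"attributes": [
            {"key": "service.name", "value": {"stringValue": "example-app"}},
        ]},
        "scopeSpans": [{
            "spans": [{
                "traceId": "5b8efff798038103d269b633813fc60c",
                "spanId": "eee19b7ec3c1b174",
                "name": "example-request",
                "startTimeUnixNano": "1000000000",
                "endTimeUnixNano": "1250000000",
            }],
        }],
    }],
})

for record in flatten_spans(sample_body):
    print(record["service"], record["name"], record["duration_ms"])
    # prints: example-app example-request 250.0
```

A platform that accepts OTLP does this decoding for you; the sketch only shows the resource, scope, and span nesting it works with.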

Spans come from two places. The Claude SDK emits them in Python, TypeScript, C#, Go, Java, PHP, and Ruby. For spans from the API itself, add an OpenTelemetry destination in the Claude Console.
