OpenTelemetry tracing is now generally available on the Claude Platform, including Claude Platform on AWS and Claude Models on Google Cloud (Anthropic managed). You can trace Message Batches API requests, follow tool use into your Model Context Protocol (MCP) servers, and track token usage and errors by end user. Tracing works with any OpenTelemetry-compatible tool, and setup guides are available from our partners.
OpenTelemetry for the Claude Platform is now generally available
OpenTelemetry for the Claude Platform is now generally available, so you can trace Claude requests in the observability platform you already use.
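
An observability platform can stitch a request together across services when every hop shares one trace ID. OpenTelemetry commonly carries that ID in the W3C Trace Context `traceparent` header. The sketch here shows the header format and how a downstream hop derives its own value; it assumes this header is the propagation mechanism in use, and the helpers `new_traceparent` and `child_traceparent` are hypothetical, not part of any Claude SDK.

```python
import re
import secrets

# W3C Trace Context, version 00: version-traceid-parentid-flags, lowercase hex.
TRACEPARENT = re.compile(r"00-([0-9a-f]{32})-([0-9a-f]{16})-([0-9a-f]{2})")


def _random_id(num_bytes):
    """Return a random hex ID, retrying because all-zero IDs are invalid."""
    while True:
        value = secrets.token_hex(num_bytes)
        if int(value, 16) != 0:
            return value


def new_traceparent(sampled=True):
    """Hypothetical helper: start a new trace with fresh trace and span IDs."""
    flags = "01" if sampled else "00"
    return f"00-{_random_id(16)}-{_random_id(8)}-{flags}"


def child_traceparent(header):
    """Hypothetical helper: keep the trace ID and flags, issue a new span ID."""
    match = TRACEPARENT.fullmatch(header)
    if match is None:
        raise ValueError("malformed traceparent header")
    trace_id, parent_id, flags = match.groups()
    if int(trace_id, 16) == 0 or int(parent_id, 16) == 0:
        raise ValueError("trace ID and parent ID must not be all zeros")
    return f"00-{trace_id}-{_random_id(8)}-{flags}"


# Assumption: the first header accompanies the original request and the
# second is what the receiving service sends on its own outgoing call.
request_header = new_traceparent()
downstream_header = child_traceparent(request_header)
```

In practice an OpenTelemetry SDK handles this propagation for you; the point is that the shared trace ID is what places both hops in the same trace.
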
Earlier updates
Rust SDK for the Claude API is now available in public beta
The Rust SDK for the Claude API is now available in public beta, so you can build with Claude in Rust using typed requests and responses.
Claude for PowerPoint now builds slides in parallel
Claude for PowerPoint now builds several slides at once, so you can get a full deck back sooner.
Security center now covers Claude for Microsoft 365
Claude Enterprise admins can now review the security controls for Claude in Excel, Word, PowerPoint, and Outlook in the security center.
MCP tunnels are now generally available on Claude Enterprise
MCP tunnels are now generally available on Claude Enterprise, so you can connect Claude to MCP servers inside your private network.
Claude for Word now lists its redlines in one place
Claude for Word now gathers its edits to a counterparty's markup into a single list of tracked changes, so you can accept or reject each one.
You can now send and save files with managed MCP servers
In Claude Desktop on third-party (3P), you can now send files to your managed Model Context Protocol (MCP) servers that use HTTP, and save the files they return.
Design and Slides are now generally available in Claude Desktop on 3P
Design and Slides are now generally available in Claude Desktop on third-party (3P), so you can make designs and slide decks with Claude.
Voice conversations in Claude Code
You can now have a voice conversation with Claude in Claude Code on web and desktop. The feature is in beta on Pro, Max, Ultra, and Team plans.
