Oct 8, 2026

OSS Scanner is now available for open-source projects

OSS Scanner is an opt-in service that scans eligible open-source projects with our strongest models, at no cost.

OSS Scanner, a new opt-in service for open-source maintainers, is now available. Projects that join pay nothing and are scanned regularly and in depth by our strongest models, including Claude Mythos.

Each report includes a self-contained reproducer, an explanation of the vulnerability, and, when one is available, a candidate patch. Reports come straight from the model, with no human review or triage. That makes scans faster and more frequent, but it also means a report can be wrong.

Core maintainers of eligible projects enroll by opening a pull request against the OSS Scanner repository on GitHub. The service is for projects with a critical impact on infrastructure and user security, and eligibility is decided case by case.
