Beta · Nov 5, 2026

Personal Finance in Claude is now available in beta

Connect your bank and card accounts and ask about your money in your own words. Read-only, on Pro, Max, and Ultra in the US.

Product: Claude
Account type: Individual
[Image: Three phones showing Personal Finance in Claude: top merchants, cash flow, and spending this month]

Personal Finance in Claude is now available in beta, letting you connect your bank and card accounts and ask about your money in your own words. Claude answers from your balances and transactions, in everyday language, and can explain any term that's new to you.

It can add up spending across accounts, point to charges that hit twice or a bill that has crept up, and build a spending chart or a calendar of what's due.
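
As a rough illustration of the first three checks (a spending total, a charge that hit twice, a bill that has crept up), here is a minimal sketch over a list of transactions. It is not how Personal Finance works internally. The Transaction record, the function names, the two-day duplicate window, the 10% threshold, and the sample data are all hypothetical.

```python
from collections import defaultdict
from dataclasses import dataclass
from datetime import date
from decimal import Decimal


@dataclass(frozen=True)
class Transaction:
    """Hypothetical record; amount is money spent, as a positive number."""
    account: str
    merchant: str
    amount: Decimal
    posted: date


def total_spending(txns):
    """Add up spending across every account in the list."""
    return sum((t.amount for t in txns), Decimal("0"))


def possible_duplicates(txns, window_days=2):
    """Pair consecutive charges with the same merchant and amount posted
    within window_days of each other (the window is an assumption)."""
    groups = defaultdict(list)
    for t in txns:
        groups[(t.merchant, t.amount)].append(t)
    pairs = []
    for group in groups.values():
        group.sort(key=lambda t: t.posted)
        for earlier, later in zip(group, group[1:]):
            if (later.posted - earlier.posted).days <= window_days:
                pairs.append((earlier, later))
    return pairs


def has_crept_up(bills, threshold=Decimal("0.10")):
    """True if the latest bill exceeds the earliest by more than threshold
    (10% is an assumption)."""
    ordered = sorted(bills, key=lambda t: t.posted)
    if len(ordered) < 2:
        return False
    return ordered[-1].amount > ordered[0].amount * (1 + threshold)


# Made-up sample data, for illustration only.
sample = [
    Transaction("card", "Coffee Shop", Decimal("4.50"), date(2026, 10, 1)),
    Transaction("card", "Coffee Shop", Decimal("4.50"), date(2026, 10, 2)),
    Transaction("checking", "Internet", Decimal("60.00"), date(2026, 8, 5)),
    Transaction("checking", "Internet", Decimal("63.00"), date(2026, 9, 5)),
    Transaction("checking", "Internet", Decimal("68.00"), date(2026, 10, 5)),
]
internet_bills = [t for t in sample if t.merchant == "Internet"]

print(total_spending(sample))            # 200.00
print(len(possible_duplicates(sample)))  # 1
print(has_crept_up(internet_bills))      # True
```

A match on merchant and amount is only a possible duplicate, since two identical coffees on consecutive days can both be real purchases.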

Access is read-only, so Personal Finance can't move, manage, or invest your money. You connect an account by signing in to your bank yourself, and Claude doesn't ask for or see your bank password. You can unlink an account at any time.

Personal Finance starts rolling out in beta this week on the Pro, Max, and Ultra plans in the US. When you see it in the sidebar, open it and connect one account.

Earlier updates

Nov 4, 2026
Nov 3, 2026

Plugins auto-connect at Claude login

In beta, plugins that an admin sets up now connect automatically on eligible plans when members with a matching email log in to Claude, with no sign-in page or re-authorization. This works only if the plugin's MCP server accepts Claude as a trusted issuer.
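
Four conditions have to hold at once for a plugin to auto-connect, and a minimal sketch makes that explicit. It models the conditions only, not the actual login flow. The Plugin record and the auto_connects function are the sketch's own names, and the issuer URL is a placeholder.

```python
from dataclasses import dataclass

ISSUER_URL = "https://issuer.example.com"  # placeholder for your issuer URL


@dataclass(frozen=True)
class Plugin:
    """Hypothetical view of a plugin's setup."""
    set_up_by_admin: bool
    trusted_issuers: frozenset  # issuers the plugin's MCP server accepts


def auto_connects(plugin, email_matches, plan_is_eligible):
    """True only when all four conditions hold at login."""
    return (
        plan_is_eligible
        and plugin.set_up_by_admin
        and email_matches
        and ISSUER_URL in plugin.trusted_issuers
    )


trusting = Plugin(True, frozenset({ISSUER_URL}))
not_trusting = Plugin(True, frozenset())

print(auto_connects(trusting, True, True))      # True
print(auto_connects(not_trusting, True, True))  # False
```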

Nov 2, 2026
Oct 30, 2026