Beta · Dec 18, 2026

Privacy mode for Personal Finance is now available

You can now open Personal Finance (in beta) without showing your balances to everyone nearby.

Product: Claude
Account type: Individual
[Image: A Personal Finance screen in beta with its widgets hidden behind a privacy banner]

Privacy mode hides your balances in Personal Finance, but it doesn't hide your chats.

On the web or desktop, go to Personal Finance > three-dot menu > Turn on privacy mode.

On iPhone or Android, go to Personal Finance > Settings > Privacy mode and turn it on. While it's on, you can show your balances again by unlocking with Face ID or your passcode on iPhone, or with your fingerprint or passcode on Android.

Privacy mode is part of Personal Finance, which is in beta on the Pro, Max, and Ultra plans in the US. It works on the web, on desktop, on Android 13 or later, and on iPhone with the latest version of the app.
