Plugins API is now generally available

Claude Enterprise admins can now use the Plugins API to manage their organization's plugins from their own tools and release pipelines.

Product: Claude
Department: IT and admins

The Plugins API is now generally available, so you can manage your organization's plugins from your own tools. You can list the plugins in your organization, publish new plugins and versions, choose which version members get, and set who can use each plugin.

You can also download a version's files to review them, and check a Git marketplace's contents before you connect it.

To get started, have your primary owner create an Enterprise Admin API key in Organization settings > API. Give the key read:plugins to view plugins, and write:plugins to publish, set versions, or change access.
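
If you plan to create keys for several tools, it can help to work out which permissions each one needs. Here is a minimal sketch in Python. Only the read:plugins and write:plugins names come from this announcement. The task names and the required_scopes helper are hypothetical.

```python
# Permission names from the announcement.
READ = "read:plugins"
WRITE = "write:plugins"

# Hypothetical task labels for planning; these are not API operation names.
SCOPE_FOR_TASK = {
    "view_plugins": READ,
    "publish": WRITE,
    "set_version": WRITE,
    "change_access": WRITE,
}


def required_scopes(tasks: list[str]) -> list[str]:
    """Hypothetical helper: return the permissions that cover the given tasks."""
    unknown = set(tasks) - set(SCOPE_FOR_TASK)
    if unknown:
        # Fail loudly instead of guessing a permission for an unlisted task.
        raise ValueError(f"no known permission for: {sorted(unknown)}")
    return sorted({SCOPE_FOR_TASK[task] for task in tasks})


print(required_scopes(["view_plugins"]))  # ['read:plugins']
print(required_scopes(["view_plugins", "publish"]))  # ['read:plugins', 'write:plugins']
```

A tool that only reports on plugins can then use a read-only key, and write access stays limited to the tools that change what members get.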

With write:plugins, for example, your release pipeline can upload a new version of a plugin and, if something breaks, switch members back to the previous version.
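
That release-and-rollback flow might look like the minimal sketch below. It does not call the real Plugins API: FakePluginsClient, its method names, the plugin name, and the health check are all hypothetical stand-ins that you would replace with real API calls.

```python
from typing import Callable, Optional


class FakePluginsClient:
    """Hypothetical in-memory stand-in; not the real Plugins API."""

    def __init__(self) -> None:
        self.published: dict[str, list[str]] = {}  # plugin -> uploaded versions
        self.active: dict[str, str] = {}  # plugin -> version members get

    def get_member_version(self, plugin: str) -> Optional[str]:
        return self.active.get(plugin)

    def publish_version(self, plugin: str, version: str) -> None:
        self.published.setdefault(plugin, []).append(version)

    def set_member_version(self, plugin: str, version: str) -> None:
        if version not in self.published.get(plugin, []):
            raise ValueError(f"{plugin} {version} has not been published")
        self.active[plugin] = version


def release(
    client: FakePluginsClient,
    plugin: str,
    version: str,
    healthy: Callable[[str, str], bool],
) -> Optional[str]:
    """Roll out a version, roll back on failure, return the active version."""
    # Record the current version first so there is something to return to.
    previous = client.get_member_version(plugin)
    client.publish_version(plugin, version)
    client.set_member_version(plugin, version)

    ok = False
    try:
        ok = healthy(plugin, version)  # hypothetical post-release check
    finally:
        # Roll back if the check failed or raised. A first release has no
        # earlier version, so it is left in place.
        if not ok and previous is not None:
            client.set_member_version(plugin, previous)
    return client.get_member_version(plugin)


client = FakePluginsClient()
print(release(client, "example-plugin", "1.0.0", lambda p, v: True))  # 1.0.0
print(release(client, "example-plugin", "1.1.0", lambda p, v: False))  # 1.0.0
```

The rollback sits in a finally block, so members go back to the earlier version even when the check itself crashes. In this sketch the failed version stays published, which leaves it available for review.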

The Plugins API is available to eligible Claude Enterprise organizations.
