Beta · Nov 3, 2026

Plugins auto-connect at Claude login

In beta on eligible plans, plugins an admin sets up now connect automatically when members with a matching email log in to Claude, with no sign-in page or re-authorization. This works only if the plugin's MCP server accepts Claude as a trusted issuer.

Product: Claude
Department: IT and admins
Account type: Team, Enterprise

Admins on eligible Team and Enterprise plans can now set up a plugin once, even without an identity provider, and members with a matching email connect automatically when they log in to Claude. Auto-connect is in beta and works with connectors whose provider supports it.

When Claude connects a member, it checks organization membership and matches the member by email. It does not check SSO, MFA, or the app's own sign-in rules. When someone leaves the organization, Claude stops signing them in, but any access a service already granted lasts until it expires. Remove them from that service too, before their email address is reused.
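
To see why offboarding takes two steps, here is a toy model of these rules, not Claude's implementation. Every name (Service, auto_connect, remove_user), the one-hour grant length, and the example email address are hypothetical, as is the assumption that the service keys its accounts by email.

```python
from dataclasses import dataclass, field
from typing import Optional

GRANT_SECONDS = 3600


@dataclass
class Service:
    """Hypothetical connected app that keys accounts and grants by email."""
    accounts: dict[str, str] = field(default_factory=dict)  # email -> account name
    grants: dict[str, int] = field(default_factory=dict)    # email -> expiry time

    def has_access(self, email: str, now: int) -> bool:
        # A grant stays valid until it expires, regardless of org membership.
        return now < self.grants.get(email, 0)

    def remove_user(self, email: str) -> None:
        # Deleting the account and its grant is the second offboarding step.
        self.accounts.pop(email, None)
        self.grants.pop(email, None)


def auto_connect(members: set[str], service: Service,
                 email: str, now: int) -> Optional[str]:
    """Hypothetical login step: check membership, match by email, issue a grant."""
    if email not in members or email not in service.accounts:
        return None
    service.grants[email] = now + GRANT_SECONDS
    return service.accounts[email]


email = "sam@example.com"  # Hypothetical address.
members = {email}
service = Service(accounts={email: "Sam's account"})

print(auto_connect(members, service, email, now=0))    # Sam's account
members.discard(email)                                 # Sam leaves the organization.
print(auto_connect(members, service, email, now=60))   # None
print(service.has_access(email, now=60))               # True

members.add(email)                                     # A new hire reuses the address.
print(auto_connect(members, service, email, now=120))  # Sam's account

service.remove_user(email)                             # Cleanup closes both gaps.
print(service.has_access(email, now=180))              # False
```

In this model, leaving the organization blocks new sign-ins but not the existing grant, and a reused address matches the old account until the service removes it.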

To start, open a connector in Organization settings > Connectors, choose Set up next to Managed authorization, and pick Claude-issued. Then have someone who runs the connected app add your issuer URL as a trusted issuer. If you're building plugins, you can add support for auto-connect.
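
On the connected app's side, trusting an issuer could look roughly like this minimal sketch. It checks some of the claims (iss, aud, exp, email) in a Claude-issued identity assertion, which is a JWT. It leaves out the signature check and the other required checks, such as the type, client, subject, replay, and resource checks. The issuer ID, the authorization server URL, and the accept_claims function are placeholders for illustration.

```python
import time
from typing import Any, Optional

# Placeholder values: use your own issuer URL and your authorization server's issuer.
TRUSTED_ISSUERS = {"https://identity.anthropic.com/issuers/<issuer-id>"}
AUDIENCE = "https://auth.example.com"


def accept_claims(claims: dict[str, Any], now: Optional[float] = None) -> str:
    """Return the email to match, or raise PermissionError.

    This function does not verify signatures. Check the issuer before you
    fetch any keys, and verify the signature against the issuer's keys.
    """
    now = time.time() if now is None else now

    # Compare the issuer as an exact string, never by prefix or substring.
    issuer = claims.get("iss")
    if not isinstance(issuer, str) or issuer not in TRUSTED_ISSUERS:
        raise PermissionError("untrusted issuer")

    # aud may be a single string or a list with one element.
    aud = claims.get("aud")
    if aud not in (AUDIENCE, [AUDIENCE]):
        raise PermissionError("token meant for another audience")

    # Treat a missing exp as already expired.
    if claims.get("exp", 0) <= now:
        raise PermissionError("token expired")

    email = claims.get("email")
    if not email:
        raise PermissionError("no email to match")
    return email


claims = {"iss": "https://identity.anthropic.com/issuers/<issuer-id>", "aud": [AUDIENCE],
          "exp": 2000, "email": "sam@example.com"}
print(accept_claims(claims, now=1000))  # sam@example.com
```

Exact matching matters because Claude issuer URLs differ only in the path, so a prefix or host check would also admit other customers' users.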
