
You can now install and use plugins in chat. Type / or click + to see their skills. Hooks and subagents still run in Cowork, so they appear grayed out in chat.
Plugins in chat are generally available on Pro, Max, Team, and Enterprise plans.
Plugins now appear in chat on the web and in the Chat tab of Claude Desktop.

You can send system messages after a user turn, so instructions can change partway through a long session without losing prompt cache hits.
A refusal response includes a category and an explanation, so your app can route each kind of refusal differently.
Enterprise admins can decide which connectors, and which tools within those connectors, each custom role can use.
In fast mode, Claude Opus 4.8 runs at 2.5x speed for a third of what fast mode cost on earlier models.
Claude writes its own orchestration script, fans a big job out to parallel subagents, and checks the work before returning it.
Claude Opus 4.8 improves on Opus 4.7 in coding, agentic work, reasoning, and knowledge work, at the same price.
Messages API responses now show how many of the output tokens you are billed for were thinking tokens.
New Compliance API integrations let IT and security teams govern Claude like the rest of their stack.
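
To see why a system message sent after a user turn can keep cache hits, here is a minimal offline sketch. It assumes the cache matches on an unchanged prefix of the request and that the later instruction is sent as a message with role "system". The helpers flatten and shared_prefix_len are hypothetical, and they compare whole messages, which is a simplification of how a real cache works.

```python
def flatten(request):
    """Hypothetical helper: list the request's parts in the order they are sent."""
    parts = [("system", request["system"])]
    parts += [(m["role"], m["content"]) for m in request["messages"]]
    return parts


def shared_prefix_len(a, b):
    """Hypothetical helper: count leading parts that are identical in both lists."""
    count = 0
    for left, right in zip(a, b):
        if left != right:
            break
        count += 1
    return count


previous = {
    "system": "You are a code reviewer.",
    "messages": [
        {"role": "user", "content": "Review file A."},
        {"role": "assistant", "content": "File A looks fine."},
        {"role": "user", "content": "Review file B."},
    ],
}

# Option 1: edit the opening system prompt, which changes the very first part.
rewritten = {**previous, "system": "You are a code reviewer. Be brief."}

# Option 2: append the new instruction after the last user turn.
# Assumption: the later instruction is a message with role "system".
appended = {
    **previous,
    "messages": previous["messages"] + [{"role": "system", "content": "Be brief."}],
}

reused_after_rewrite = shared_prefix_len(flatten(previous), flatten(rewritten))
reused_after_append = shared_prefix_len(flatten(previous), flatten(appended))
print(reused_after_rewrite)  # 0
print(reused_after_append)  # 4
```

Under these assumptions, editing the opening prompt leaves no reusable prefix, while appending the instruction leaves all four earlier parts intact.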
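
Routing refusals by category could look like this minimal sketch. It assumes your app has already copied the category and explanation out of the response. The Refusal class, the category names, and the route names are all hypothetical placeholders, not values taken from the API.

```python
from dataclasses import dataclass


@dataclass(frozen=True)
class Refusal:
    """Hypothetical container for the two values a refusal carries."""
    category: str
    explanation: str


# Hypothetical categories and routes; replace them with the documented values.
ROUTES = {
    "category_a": "human_review",
    "category_b": "show_policy_notice",
}
DEFAULT_ROUTE = "log_and_show_explanation"


def route_refusal(refusal):
    """Return (route, explanation), using the default for unknown categories."""
    return ROUTES.get(refusal.category, DEFAULT_ROUTE), refusal.explanation


print(route_refusal(Refusal("category_a", "Example explanation.")))
# ('human_review', 'Example explanation.')
```

The default route keeps the app working if a response carries a category the table does not list.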
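
The per-role connector controls amount to a two-level check: first the connector, then the tool. This minimal sketch models that idea only and is not the admin configuration format. The role, connector, and tool names are hypothetical.

```python
# Hypothetical policy: role -> connector -> set of allowed tools.
POLICY = {
    "analyst": {"tickets": {"search", "read"}},
    "support_lead": {"tickets": {"search", "read", "update"}, "wiki": {"read"}},
}


def can_use(role, connector, tool):
    """Allow a tool only if the role lists both the connector and the tool."""
    return tool in POLICY.get(role, {}).get(connector, set())


print(can_use("analyst", "tickets", "read"))  # True
print(can_use("analyst", "tickets", "update"))  # False: tool not granted
print(can_use("analyst", "wiki", "read"))  # False: connector not granted
```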
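
The fast mode figures can be read as a rough calculation. This sketch assumes 2.5x is measured against the same model outside fast mode and applies evenly across a response. The symbols are introduced here for illustration: t is generation time for a fixed output, and c is the fast mode price for a fixed amount of usage.

```latex
t_{\text{fast}} = \frac{t_{\text{standard}}}{2.5} = 0.4\, t_{\text{standard}},
\qquad
c_{\text{fast, Opus 4.8}} = \frac{1}{3}\, c_{\text{fast, earlier}}
```

Under these assumptions, a response that takes 10 seconds to generate outside fast mode would take about 4 seconds in fast mode.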
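
The fan-out-and-check pattern behind the orchestration note can be sketched as follows. This is not the script Claude writes: threads stand in for subagents, sorting stands in for the job, and run_subagent, check, and orchestrate are hypothetical names.

```python
import heapq
from collections import Counter
from concurrent.futures import ThreadPoolExecutor


def run_subagent(chunk):
    """Hypothetical stand-in for a subagent: sort one slice of the job."""
    return sorted(chunk)


def check(chunk, result):
    """Confirm the result is ordered and holds exactly the input items."""
    ordered = all(a <= b for a, b in zip(result, result[1:]))
    return ordered and Counter(chunk) == Counter(result)


def orchestrate(job, n_subagents=3):
    """Split the job, run the slices concurrently, check them, then merge."""
    chunks = [job[i::n_subagents] for i in range(n_subagents)]
    with ThreadPoolExecutor(max_workers=n_subagents) as pool:
        results = list(pool.map(run_subagent, chunks))
    # Reject the whole job if any slice fails its check.
    for chunk, result in zip(chunks, results):
        if not check(chunk, result):
            raise ValueError("subagent result failed its check")
    return list(heapq.merge(*results))


print(orchestrate([5, 3, 8, 1, 9, 2, 7]))  # [1, 2, 3, 5, 7, 8, 9]
```

The check runs before the merge, so a bad slice raises an error instead of reaching the final result.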
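
One possible use of the thinking token breakdown is tracking how much billed output went to thinking. This minimal sketch assumes thinking tokens are counted within the billed output total. The function name, its parameters, and the sample counts are hypothetical, so check the API reference for the actual response fields.

```python
def split_output_tokens(output_tokens, thinking_tokens):
    """Hypothetical helper: return (non-thinking tokens, thinking share)."""
    # Assumption: thinking tokens are a subset of the billed output tokens.
    if not 0 <= thinking_tokens <= output_tokens:
        raise ValueError("thinking tokens must lie within the output total")
    other = output_tokens - thinking_tokens
    share = thinking_tokens / output_tokens if output_tokens else 0.0
    return other, share


# Sample counts chosen for illustration only.
print(split_output_tokens(1200, 900))  # (300, 0.75)
```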