Plugins, skills, and connectors move to one Plugins page

One Plugins page now replaces the separate Skills, Connectors, and Plugins tabs on Free, Pro, Max, and Ultra plans.

Product: Claude
Feature: Plugins
[Image: Claude sidebar with Plugins selected, beside the Plugins page with filters and your plugins]

One Plugins page now replaces the separate Skills, Connectors, and Plugins tabs, and the Customize item in the sidebar is now Plugins. On the page, your own plugins are listed first, quick filters narrow the list to skills or connectors, and public plugins are labeled Verified or Community. Anything you've already installed stays installed.

The page is available on Free, Pro, Max, and Ultra plans.
