Dec 7, 2026

The Plugins page is now available on Enterprise plans

Enterprise plans now get one Plugins page for everything you add to Claude, with your own plugins listed first.

Product: Claude
Account type: Enterprise

Enterprise members now find skills and connectors listed as plugins on a single Plugins page, which replaces Customize in the sidebar.

The page is rolling out to Enterprise plans in the web and desktop apps, and it's on by default. See how the Plugins page works for more details.

Since November 30, Enterprise organizations with the "Plugins and skills" switch turned off have had synced plugins blocked in Cowork and in the Code tab in Claude Desktop, as they already were in chat. The switch was previously called "Skills", so the block also applies to organizations that turned Skills off before the rename.

Owners can restore plugins in Claude Desktop by turning on two switches: "Plugins and skills" and "Cloud code execution and file creation".
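For admins checking their settings, here is a minimal sketch of that rule: owners get synced plugins back in Claude Desktop (Cowork and the Code tab) by turning both switches on. The class, field, and function names are hypothetical and are not part of any Claude API.

```python
from dataclasses import dataclass


@dataclass(frozen=True)
class OrgSettings:
    """Hypothetical model of the two switches; not a real Claude API."""

    # Formerly "Skills", so an earlier "off" setting carries over.
    plugins_and_skills: bool
    cloud_code_execution_and_file_creation: bool


def desktop_plugins_available(settings: OrgSettings) -> bool:
    """Hypothetical helper: are synced plugins usable in Claude Desktop?"""
    # Owners get plugins back by turning on both switches.
    return (
        settings.plugins_and_skills
        and settings.cloud_code_execution_and_file_creation
    )


# An organization that turned Skills off before the rename stays blocked.
legacy_org = OrgSettings(
    plugins_and_skills=False,
    cloud_code_execution_and_file_creation=True,
)
print(desktop_plugins_available(legacy_org))  # False
```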
