Plugins page starts rolling out to Team plans

The Plugins page, one place to find, add, and manage skills, connectors, and plugins in Claude, is now rolling out to Team plans, with Enterprise plans to follow.

Product: Claude
Feature: Plugins
Department: IT and admins
Account type: Team, Enterprise

[Image: The Plugins page in Claude with search, Add, and tabs for all, connectors, skills, and other]

Team plans are starting to get one page to find, add, and manage skills, connectors, and plugins, on the web and in the desktop app. Enterprise plans follow in the coming weeks.

On both plans, if Skills are turned off for your organization, plugins are now blocked in the desktop app too, including in Cowork and the Code tab. To keep plugins working, an owner needs to turn on Skills in Organization settings. The Help Center article has the steps.
