A team can now share one monthly budget

Pooled budgets give a group one shared monthly amount, so heavy users are less likely to hit an individual limit early.

Product: Claude
Account type: Enterprise
[Image: Spend limits dialog for a group, with a monthly pooled budget shared by the whole group]

A pooled budget now gives a group one shared monthly amount, so people who use Claude heavily are less likely to hit an individual limit early in the month while others leave budget unspent.

Every request counts against both the member's own limit and the pool. A member is stopped when their own limit runs out, or when every pooled budget available to them is exhausted. Anyone who hits a limit can ask for more from inside Claude, and the request goes to admins.
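The stopping rule can be sketched in a few lines of Python. This is an illustration, not Claude's implementation: all names and amounts are hypothetical.

```python
from dataclasses import dataclass


# Hypothetical model; names and units (cents) are for illustration.
@dataclass
class Budget:
    limit_cents: int
    spent_cents: int = 0

    @property
    def exhausted(self) -> bool:
        return self.spent_cents >= self.limit_cents


@dataclass
class Member:
    own: Budget
    pools: list[Budget]


def is_stopped(member: Member) -> bool:
    """True if the own limit is spent, or every available pool is spent."""
    if member.own.exhausted:
        return True
    return all(p.exhausted for p in member.pools)


def record_request(member: Member, pool: Budget, cost_cents: int) -> bool:
    """Charge the member's own limit and the pool; return False if stopped."""
    if is_stopped(member):
        return False
    member.own.spent_cents += cost_cents
    pool.spent_cents += cost_cents
    return True


# Two members share one pool; the amounts are made up for illustration.
team_pool = Budget(limit_cents=10_000)
heavy = Member(own=Budget(8_000), pools=[team_pool])
light = Member(own=Budget(8_000), pools=[team_pool])

record_request(heavy, team_pool, 7_000)
record_request(light, team_pool, 3_000)
print(is_stopped(heavy), is_stopped(light))  # True True
```

In this example both members still have room under their own limits, but both are stopped because their only pool is spent.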

Setup suggests an amount based on the group's recent usage, and admins with billing permissions get email alerts at 50%, 75%, 95%, and 100% of a budget. Pooled budgets are available on usage-based Enterprise plans and on Standard or Premium seat plans with usage credits enabled; on seat plans, they apply only to usage credits.
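As a rough sketch of how the alert thresholds map to spend, the snippet below finds which percentages a change in spend passes. The function name and amounts are hypothetical, and it assumes an alert is due when spend first reaches or passes a threshold; the actual timing and batching of emails may differ.

```python
ALERT_THRESHOLDS = (50, 75, 95, 100)  # percent of the budget


# Hypothetical helper; assumes an alert is due when spend first reaches a threshold.
def crossed_thresholds(before_cents: int, after_cents: int, budget_cents: int) -> list[int]:
    """Return thresholds that were not met before but are met now."""
    # Cross-multiply to compare percentages using integers only.
    return [
        pct
        for pct in ALERT_THRESHOLDS
        if before_cents * 100 < pct * budget_cents <= after_cents * 100
    ]


# Made-up amounts against a 10,000-cent budget.
print(crossed_thresholds(4_000, 8_000, 10_000))   # [50, 75]
print(crossed_thresholds(9_600, 10_000, 10_000))  # [100]
```

Under these assumptions, one large jump in spend can pass more than one threshold at once.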
