Beta · Nov 6, 2026

Project tags show Claude Enterprise spend by cost code

Tag projects with your charge codes or client-matter numbers and see most project spend grouped by tag. In beta.

Account type: Enterprise

[Image: Spend by project grouped by cost_code, each cost code with its share of spend]

Claude Enterprise can now report spend against the codes your finance team already uses, like a charge code or a client-matter number. An Owner creates a tag in Organization settings, and anyone who can edit a project sets the tag's value for that project. Spend is then grouped by tag under Usage > Spend by project.
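
To picture what grouping by tag means, here's a minimal sketch, assuming each project carries a spend total and its tag values. The record layout, the share_by_tag helper, the "(no value)" bucket, and all names and amounts are hypothetical; this isn't how the report is computed or an export format it offers.

```python
from collections import defaultdict
from decimal import Decimal


def share_by_tag(projects, tag):
    """Hypothetical helper: map each tag value to (total spend, percent share)."""
    totals = defaultdict(Decimal)
    for project in projects:
        # Assumption: projects with no value for this tag share one bucket.
        value = project["tags"].get(tag, "(no value)")
        totals[value] += project["spend"]

    grand_total = sum(totals.values())
    return {
        # Guard against dividing by zero when nothing has been spent.
        value: (total, total * 100 / grand_total if grand_total else Decimal(0))
        for value, total in totals.items()
    }


# Made-up records: two projects bill to the same cost code.
projects = [
    {"name": "Audit prep", "spend": Decimal("60"), "tags": {"cost_code": "ENG-100"}},
    {"name": "Tooling", "spend": Decimal("20"), "tags": {"cost_code": "ENG-100"}},
    {"name": "Client memo", "spend": Decimal("20"), "tags": {"cost_code": "CM-2041"}},
]

for code, (total, percent) in share_by_tag(projects, "cost_code").items():
    print(f"{code}: {total} ({percent:.0f}%)")
# ENG-100: 80 (80%)
# CM-2041: 20 (20%)
```

In this sketch, projects that share a value roll up into one line per code.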

Tags cover chat and Cowork in a project, plus Claude Code in the terminal or on desktop once you add your project ID to settings.json as attributionProject.
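
One way to make that settings.json change without losing your other settings is sketched here, assuming attributionProject is a top-level key that takes the project ID as a string. The set_attribution_project helper, the existingSetting key, and the YOUR_PROJECT_ID placeholder are hypothetical, and the example writes to a temporary file rather than your real settings.

```python
import json
import tempfile
from pathlib import Path


def set_attribution_project(settings_path, project_id):
    """Hypothetical helper: add or update attributionProject in a settings file."""
    path = Path(settings_path)
    # Load what's already there so other keys survive the rewrite.
    settings = json.loads(path.read_text(encoding="utf-8")) if path.exists() else {}
    # Assumption: a top-level key holding the project ID as a string.
    settings["attributionProject"] = project_id
    path.parent.mkdir(parents=True, exist_ok=True)
    path.write_text(json.dumps(settings, indent=2) + "\n", encoding="utf-8")
    return settings


# Try it on a throwaway file that already has one (made-up) setting.
with tempfile.TemporaryDirectory() as tmp:
    demo = Path(tmp) / "settings.json"
    demo.write_text('{"existingSetting": true}', encoding="utf-8")
    set_attribution_project(demo, "YOUR_PROJECT_ID")
    print(demo.read_text(encoding="utf-8"), end="")
# {
#   "existingSetting": true,
#   "attributionProject": "YOUR_PROJECT_ID"
# }
```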

Some products aren't covered, including Claude Code on the web, Claude in Slack, Claude in Chrome, and the Claude API. Work done outside a project and spend from before a tag is set aren't tagged, so set tags before the work starts.
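
These coverage rules can be read as three checks, sketched here as a rough mental model rather than the actual attribution logic. The is_tagged helper, the product identifiers, and the timestamps are hypothetical. The sketch assumes the cutoff is the moment the tag value is set, and that Claude Code work counts as inside a project once attributionProject is configured.

```python
from datetime import datetime

# Hypothetical identifiers for the covered products named in this update.
COVERED = {"chat", "cowork", "claude_code_terminal", "claude_code_desktop"}


def is_tagged(product, in_project, spent_at, tag_set_at):
    """Hypothetical helper: would this spend carry the project's tag value?"""
    if product not in COVERED:
        return False  # e.g. Claude in Slack or the Claude API
    if not in_project or tag_set_at is None:
        return False  # outside a project, or no tag value set yet
    # Assumption: spend before the value was set is not tagged retroactively.
    return spent_at >= tag_set_at


tag_set_at = datetime(2026, 11, 10, 9, 0)  # made-up timestamp
print(is_tagged("chat", True, datetime(2026, 11, 11), tag_set_at))        # True
print(is_tagged("chat", True, datetime(2026, 11, 9), tag_set_at))         # False
print(is_tagged("claude_api", True, datetime(2026, 11, 11), tag_set_at))  # False
```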

Project tags are in beta and already on for eligible organizations. Some organizations aren't currently eligible, including those with a HIPAA configuration, customer-managed keys, zero or minimal data retention, or data stored outside the US.
