Beta · Dec 10, 2026

Admin API for project tags is now available

Now in beta, Claude Enterprise organizations can set project tags from their own systems, so usage and cost reports group by the codes they already track.

Product: Claude
Department: IT and admins
Account type: Enterprise
[Image: code card of an Admin API response tagging a project with cost_code CC-4410]

You can now manage project tags through the Admin API. If you charge Claude spend back to cost centers or client-matter numbers, your own systems can tag claude.ai projects without anyone doing it by hand.

To start, an organization owner creates a tag key (a reporting category, such as cost code) in claude.ai. With the API, you can then list tag keys, add values to a key, and set tags on a project. Your Claude Enterprise usage and cost reports then group by those tags.
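Here's a rough sketch of that flow, using an in-memory stand-in rather than real API calls. The cost_code key and the CC-4410 value come from this update. Everything else is hypothetical: the FakeTagStore class and its method names, the project IDs, and the cost figures. None of these reflect the Admin API's actual endpoints or fields.

```python
from collections import defaultdict


class FakeTagStore:
    """Hypothetical in-memory stand-in, not the real Admin API client."""

    def __init__(self, keys):
        # Keys are created by an organization owner in claude.ai,
        # so this sketch treats them as fixed up front.
        self._values = {key: set() for key in keys}
        self._project_tags = defaultdict(dict)

    def list_tag_keys(self):
        return sorted(self._values)

    def add_value(self, key, value):
        self._values[key].add(value)

    def set_project_tag(self, project, key, value):
        self._project_tags[project][key] = value

    def get_project_tag(self, project, key):
        # Returns None when the project has no tag for this key.
        return self._project_tags.get(project, {}).get(key)


def sync_tags(store, key, assignments):
    """Push a project -> code mapping from your own system into the store."""
    if key not in store.list_tag_keys():
        raise LookupError(f"ask an organization owner to create {key!r} first")
    # Add every distinct value first, then tag the projects.
    for value in set(assignments.values()):
        store.add_value(key, value)
    for project, value in assignments.items():
        store.set_project_tag(project, key, value)


def group_cost(store, key, cost_rows):
    """Illustrate grouping by tag: sum (project, cents) rows per tag value."""
    totals = defaultdict(int)
    for project, cents in cost_rows:
        # Reports mark usage with no value as null, which is None here.
        totals[store.get_project_tag(project, key)] += cents
    return dict(totals)


# Hypothetical project IDs and placeholder amounts, in cents.
store = FakeTagStore(["cost_code"])
sync_tags(store, "cost_code", {"proj-a": "CC-4410", "proj-b": "CC-4410"})
rows = [("proj-a", 1200), ("proj-b", 800), ("proj-c", 500)]
totals = group_cost(store, "cost_code", rows)
print(totals)  # {'CC-4410': 2000, None: 500}
```

Checking the key list first lets a sync job stop early with a clear message if the owner hasn't created the key yet. The grouping function is only there to show the effect of the tags, since your usage and cost reports do that grouping for you.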

The Admin API for project tags is in beta for eligible Claude Enterprise organizations.
