Project tags is now generally available

Project tags is now generally available for eligible Claude Enterprise organizations, so you can tag projects, chats, and sessions with codes your organization already uses and see most of their spend by tag.

Product: Claude
Account type: Enterprise
[Image: Diagram of three projects tagged with cost codes adding up in a spend-by-tag panel]

Project tags is now generally available for eligible Claude Enterprise organizations. You can tag projects, chats, and sessions with a code your organization already uses, such as a charge code or client-matter number, and see most of their spend broken down by tag in organization settings or through the API.
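
To illustrate what "spend by tag" means in practice, here is a minimal sketch that adds up spend for items sharing the same code. The record shape, field names (item, tag, spend_usd), tag values, amounts, and the "(untagged)" bucket are all hypothetical; they are not the actual API response format, and the sketch assumes one tag per item.

```python
from collections import defaultdict
from decimal import Decimal

# Hypothetical records: field names, codes, and amounts are made up
# for illustration and do not reflect the real API response.
records = [
    {"item": "project-a", "tag": "CC-1001", "spend_usd": Decimal("120.50")},
    {"item": "project-b", "tag": "CC-1001", "spend_usd": Decimal("79.50")},
    {"item": "project-c", "tag": "CM-2002", "spend_usd": Decimal("45.25")},
    {"item": "chat-d", "tag": None, "spend_usd": Decimal("10.00")},
]


def spend_by_tag(rows):
    """Hypothetical helper: sum spend per tag, assuming one tag per row."""
    totals = defaultdict(Decimal)  # Decimal() starts each total at 0
    for row in rows:
        # Rows without a tag go into an assumed "(untagged)" bucket.
        totals[row["tag"] or "(untagged)"] += row["spend_usd"]
    return dict(totals)


totals = spend_by_tag(records)
for tag, amount in totals.items():
    print(f"{tag}: {amount}")
# CC-1001: 200.00
# CM-2002: 45.25
# (untagged): 10.00
```

Decimal is used instead of float so that currency amounts add up without binary rounding error.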

Project tags is turned on automatically for eligible organizations, but nothing changes until an Owner selects Create tag in Organization settings > Organization > Tags. An Owner can also allow people to tag chats and sessions outside of projects. Everyone in your organization can see tag names and values.

Earlier updates

Dec 17, 2026

Dictate with quick write

Quick write, now rolling out in beta, lets you dictate with Claude in other apps on macOS, Windows, and Linux (X11). What you say is typed wherever your cursor is.

[Image: A dictation bar listening below an email draft, with typed words ending at a blue text cursor]