Beta · Dec 22, 2026

Projects can now message each other

You can now let one project message your other projects, in beta on Pro, Max, and Ultra plans.

Feature: Projects
Account type: Individual
[Image: Project chat where Website launch asks Newsletter a question and gets its answer back, on a peach background]

If you run more than one project, you can now let one of them message the others.

The first time one project messages another, you're asked for permission and can choose Allow once or Always allow. You can turn off messaging for a project in its settings.

Messaging between projects is in beta on Pro, Max, and Ultra plans in the Claude apps, and it may change during the beta.
