Beta · Dec 18, 2026

The self-hosted Agent Proxy for Claude Code is now available in beta

Now in beta, the self-hosted Agent Proxy for Claude Code lets sessions on your self-hosted runners use your internal APIs and tools without receiving your services' credentials.

Account type: Team, Enterprise
[Image: Diagram of a proxy in your network that adds your credentials and sends request checks and session data to Anthropic.]

You can now run the self-hosted Agent Proxy, a Linux program, in your network between self-hosted Claude Code sessions and the services they call. It checks each request with Anthropic's servers and adds your credentials to allowed requests.
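
The check-then-add-credentials order can be sketched in a few lines of Python. This is a minimal illustration, not the proxy's implementation: the Request shape, the prepare and is_allowed names, and the example host are placeholders. The is_allowed callback stands in for the check against Anthropic's servers.

```python
from dataclasses import dataclass, replace
from typing import Callable, Optional


@dataclass(frozen=True)
class Request:
    """Hypothetical request shape; not the proxy's real data model."""
    method: str
    host: str
    path: str
    credential: Optional[str] = None


class Denied(Exception):
    """Raised when the check rejects a request (hypothetical name)."""


def prepare(
    request: Request,
    is_allowed: Callable[[Request], bool],
    credential: str,
) -> Request:
    """Return the request to forward, with the credential added."""
    # Step 1: check first. A denied request never gets a credential.
    if not is_allowed(request):
        raise Denied(f"{request.method} {request.host}{request.path}")

    # Step 2: build a copy with the credential,
    # leaving the session's original request unchanged.
    return replace(request, credential=credential)


# Hypothetical host, credential, and policy for illustration only.
credential = "example-credential"
incoming = Request("GET", "api.internal.example", "/v1/items")
outgoing = prepare(incoming, lambda r: r.method == "GET", credential)
print(outgoing.credential)  # example-credential
```

In this sketch the credential lives only on the proxy side, so the session builds its request without it and only the forwarded copy carries it.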

The proxy runs in your network, but some session data still reaches Anthropic, including request details that can contain cookies or API keys. See what the proxy sends. Unless network rules limit your runners to the proxy, sessions can bypass it and connect to other hosts directly.
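
One way to spot-check those network rules is to try plain TCP connections from a runner to hosts it should reach only through the proxy. The sketch below is not part of the Agent Proxy: the direct_routes helper, its parameters, and the 3-second timeout are assumptions for illustration.

```python
import socket
from typing import Callable, Iterable, List, Tuple

Target = Tuple[str, int]


def direct_routes(
    targets: Iterable[Target],
    connect: Callable = socket.create_connection,
    timeout: float = 3.0,  # assumed value; tune for your network
) -> List[Target]:
    """Hypothetical helper: list the targets reachable without the proxy."""
    reachable = []
    for host, port in targets:
        try:
            # A raw TCP connection ignores any HTTP proxy settings.
            conn = connect((host, port), timeout=timeout)
        except OSError:
            # Refused, timed out, or unresolvable: no direct route found.
            continue
        conn.close()
        reachable.append((host, port))
    return reachable
```

Run from a runner with your own host and port pairs, such as the placeholder direct_routes([("api.internal.example", 443)]), any target it returns can be reached directly. An empty result covers only the listed targets over TCP, and a host that is simply down looks the same as a blocked one.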

The proxy is in beta for eligible Team and Enterprise organizations that run Claude Code on self-hosted runners, and it requires Claude Tag to be set up. To get started, follow the setup docs.