Publish skills and plugins to your organization's library

Members on the Team plan can now publish a skill or plugin they built to their organization's library, and the Enterprise plan follows on September 18.

Product: Claude
Department: IT and admins
Account type: Team, Enterprise
[Image: Claude with Customize selected, on a skill page that says v1 is live for your organization]

Members can now publish a skill or plugin they built to the organization's library, where everyone in the organization can find and use it. No Git is required.

In admin settings on claude.ai, Owners choose whether publishing is Open, Requires review, or Off. The same setting applies to new versions of a published skill or plugin. Under Requires review, requests go to a single queue.
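As a rough mental model, the sketch here shows how one setting could govern both first-time publishes and new versions. It is an illustration, not Claude's implementation or API. The names `PublishingSetting`, `Library`, and `submit`, along with the example skill name, are hypothetical.

```python
from dataclasses import dataclass, field
from enum import Enum


class PublishingSetting(Enum):
    """Hypothetical enum for the three options an Owner can choose."""
    OPEN = "Open"
    REQUIRES_REVIEW = "Requires review"
    OFF = "Off"


@dataclass
class Library:
    """Hypothetical model of an organization's library (not a real API)."""
    setting: PublishingSetting
    # Maps each published skill or plugin name to its live version.
    live: dict[str, int] = field(default_factory=dict)
    # One shared queue holds every request that is waiting for review.
    review_queue: list[tuple[str, int]] = field(default_factory=list)

    def submit(self, name: str, version: int) -> str:
        """Apply the current setting to a first publish or a new version."""
        if self.setting is PublishingSetting.OFF:
            # Publishing is Off.
            return "blocked"
        if self.setting is PublishingSetting.REQUIRES_REVIEW:
            # Under Requires review, requests go to one queue.
            self.review_queue.append((name, version))
            return "queued"
        # Publishing is Open.
        self.live[name] = version
        return "published"


# Hypothetical usage: v1 is published under Open, then v2 goes to the review queue.
library = Library(PublishingSetting.OPEN)
first = library.submit("expense-report", 1)
library.setting = PublishingSetting.REQUIRES_REVIEW
second = library.submit("expense-report", 2)
print(first, second)  # prints: published queued
```

In this sketch, `submit` never checks whether the item is already published, so a new version goes through the same setting as a first publish.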

Publishing to the library is now generally available on the Team plan, where the setting defaults to Open. It comes to the Enterprise plan on September 18.
