Python SDK 1.0

The SDK's HTTP layer moves from httpx to httpx2, a maintained, API-compatible fork.

Department: Engineering
Account type: API

Python SDK 1.0 is a breaking release, so check your code against these changes before you upgrade.

It requires Python 3.10 or later and moves the HTTP layer from httpx to httpx2, a maintained, API-compatible fork. It also removes three long-deprecated features: the legacy Text Completions API; the temperature, top_p, and top_k parameters on Messages methods; and the tool runner's client-side compaction_control.
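
One way to check before upgrading is to scan your source for the removed names. This is a minimal sketch using only the standard library. The helpers attribute_path and find_removed_usage are hypothetical, and the sketch assumes your code calls the SDK through attribute chains like client.messages.create and client.completions.create, and passes compaction_control as a keyword argument.

```python
import ast
import sys

MIN_PYTHON = (3, 10)
REMOVED_SAMPLING = {"temperature", "top_p", "top_k"}


def attribute_path(node):
    """Hypothetical helper: client.messages.create -> ['messages', 'create']."""
    parts = []
    while isinstance(node, ast.Attribute):
        parts.append(node.attr)
        node = node.value
    return parts[::-1]


def find_removed_usage(source):
    """Hypothetical helper: return sorted (line, name) pairs to review."""
    findings = []
    for node in ast.walk(ast.parse(source)):
        if not isinstance(node, ast.Call):
            continue
        path = attribute_path(node.func)
        # kw.arg is None for **kwargs, which a static scan cannot inspect.
        keywords = {kw.arg for kw in node.keywords if kw.arg}
        # Assumption: Text Completions calls go through a .completions attribute.
        if "completions" in path:
            findings.append((node.lineno, "Text Completions API"))
        # Assumption: Messages methods are reached through a .messages attribute.
        if "messages" in path:
            for name in keywords & REMOVED_SAMPLING:
                findings.append((node.lineno, name))
        # Assumption: compaction_control is passed as a keyword argument.
        if "compaction_control" in keywords:
            findings.append((node.lineno, "compaction_control"))
    return sorted(findings)


# Hypothetical code to scan; in practice, read each .py file instead.
SAMPLE = (
    "client.messages.create(model=m, messages=msgs, temperature=0.2, top_k=5)\n"
    "client.completions.create(model=m, prompt=p)\n"
)

print("Python version supported:", sys.version_info >= MIN_PYTHON)
for line, name in find_removed_usage(SAMPLE):
    print(f"line {line}: {name}")
```

The scan is a heuristic. It misses parameters passed through **kwargs and can flag other libraries that use the same attribute names, so treat each hit as something to review.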

If you rely on httpx-based tracing or mocking tools, such as OpenTelemetry (OTel), Sentry, or respx, call httpx2.alias_httpx() at startup. Without that call, those tools silently stop seeing SDK traffic: no error is raised.
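
A minimal sketch of that startup step, plus a check that makes the silent failure visible. Only httpx2.alias_httpx() comes from this release note. The helpers load_after_alias and require_observed are hypothetical, and the alias has to run before anything imports httpx (it raises a RuntimeError otherwise).

```python
import importlib


def load_after_alias(module_names):
    """Hypothetical helper: alias httpx first, then import httpx-based tools."""
    httpx2 = importlib.import_module("httpx2")
    # Must run before anything imports httpx: it makes `import httpx`
    # resolve to httpx2 for the whole process.
    httpx2.alias_httpx()
    return [importlib.import_module(name) for name in module_names]


def require_observed(send_request, observed_count):
    """Hypothetical helper: raise if a request goes unseen by the tool.

    send_request makes one SDK call; observed_count returns how many
    requests the tracing or mocking tool has recorded so far.
    """
    before = observed_count()
    send_request()
    if observed_count() == before:
        raise RuntimeError("SDK traffic was not observed; check alias_httpx()")
```

For example, call load_after_alias(["respx"]) in a module of your own and load that module first with python -m pytest -p <module> (a call in conftest.py runs too late, because the respx plugin imports httpx first), then run require_observed once so a missing alias fails the suite instead of going unnoticed.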

On the async client, with_raw_response results must now be parsed with await response.parse(). Separately, AnthropicBedrock now raises an error when no AWS region is configured, instead of defaulting to us-east-1. The migration guide has before-and-after snippets for every change.
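
Both changes can be sketched without network access. The stub classes below are hypothetical stand-ins for the async client, create_message and bedrock_region are hypothetical helpers, and reading the region from the AWS_REGION environment variable is an assumption about your deployment.

```python
import asyncio
import os
from types import SimpleNamespace


async def create_message(client, **params):
    """Hypothetical helper: send a raw request and return the parsed body."""
    response = await client.messages.with_raw_response.create(**params)
    # In 1.0, parse() on the async client must be awaited.
    return await response.parse()


def bedrock_region(env=os.environ):
    """Hypothetical helper: fail early with a clear message if no region is set."""
    # Assumption: this deployment sets its region through AWS_REGION.
    region = env.get("AWS_REGION")
    if not region:
        raise RuntimeError("Set AWS_REGION; us-east-1 is no longer the default")
    return region


class StubResponse:
    """Hypothetical stand-in for a raw response with an async parse()."""

    async def parse(self):
        return {"text": "ok"}


class StubRawMessages:
    """Hypothetical stand-in for client.messages.with_raw_response."""

    async def create(self, **params):
        return StubResponse()


stub_client = SimpleNamespace(
    messages=SimpleNamespace(with_raw_response=StubRawMessages())
)
message = asyncio.run(create_message(stub_client, max_tokens=16))
print(message)
```

If your code relied on the old default, set the region to us-east-1 explicitly, for example AnthropicBedrock(aws_region=bedrock_region()), assuming the aws_region argument carries over unchanged from earlier releases.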
