Record a skill in Claude Cowork

You can now record your screen in Claude Cowork while you do a task, and Claude turns the recording into a skill that repeats your steps.

Product: Claude
Feature: Plugins
Surface: Desktop
Account type: Individual, Team
[Image: Cowork sidebar beside the composer's + menu with Record a skill highlighted]

You can now record your screen in Claude Cowork while you walk Claude through a task, and Claude turns the recording into a skill it can run again. You don't need to write a skill file or a prompt yourself.

If you narrate while you record, Claude gets extra context on what you're doing and why. As it builds the skill from your recording, Claude works out which tools and integrations the skill uses.

You can make a new skill or update an existing one. To start, open the composer's + menu in Claude for Mac and choose Record a skill. The feature is available on Pro, Max, and Team plans.
