Request full Microsoft 365 files

In Claude apps that can save files, Claude can now ask for the full file from Microsoft 365, not just its text.

Product: Claude
Feature: Plugins

In Claude apps that can save files, Claude can now ask the Microsoft 365 connector for the full file instead of only its extracted text. A copy of the file is saved in the session, and Claude works from that copy.

This feature is rolling out through the Microsoft 365 connector on Pro, Max, and Ultra plans, and to eligible organizations on Team and Enterprise plans.
