Beta · Dec 11, 2026

Give Claude tasks in voice mode

In voice mode, you can now ask Claude to make or update documents, presentations, and spreadsheets, and keep talking while it works.

Product: Claude
Feature: Voice
Account type: Individual, Team

In voice mode, you can now give Claude a task, like making a presentation, writing a document, or updating a spreadsheet, and keep talking while it works. Claude tells you about the results during the conversation, and you can open the finished work in the same chat.

To get started, turn on voice mode in a chat and say what you need. Giving Claude tasks in voice mode is in beta on Pro, Max, Ultra, and Team plans in Claude for iOS and Android, Claude Desktop, the web, and CarPlay. Tasks count toward your usage limits.
