Dec 8, 2026

Custom data retention now covers most Cowork scheduled task runs

Most Claude Cowork scheduled task runs now follow your chat retention period, or your retention period for all data if that's shorter.

Product: Claude
Department: IT and admins
Account type: Enterprise
[Image: Data retention settings with separate periods on and chats kept Unlimited]

On Enterprise plans, custom data retention periods now cover most Claude Cowork scheduled task runs. Covered runs are deleted based on your chat retention period, or on your retention period for all data if that's shorter. Owners and Primary Owners can set either period in Organization settings > Data and Privacy.

The retention period is counted from each run's last activity. After it ends, a covered run is permanently deleted along with its transcript and workspace files.
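
To estimate when a covered run's retention period ends, the rule can be sketched as a short calculation: take the shorter of the two periods and add it to the run's last activity. This is a minimal illustration, not Claude's implementation or API. The function and parameter names, the sample dates and periods, and the use of None for a period that never expires are all assumptions.

```python
from datetime import datetime, timedelta
from typing import Optional


# Hypothetical helper. Assumption: None means a period that never expires.
def effective_retention(
    chat: Optional[timedelta], all_data: Optional[timedelta]
) -> Optional[timedelta]:
    """Return the shorter finite period, or None if neither is finite."""
    finite = [p for p in (chat, all_data) if p is not None]
    return min(finite) if finite else None


# Hypothetical helper: the period is counted from the run's last activity.
def retention_end(
    last_activity: datetime,
    chat: Optional[timedelta],
    all_data: Optional[timedelta],
) -> Optional[datetime]:
    """Return when the run's retention period ends, or None if it never does."""
    period = effective_retention(chat, all_data)
    return None if period is None else last_activity + period


# Illustrative values only: chats kept 90 days, all data kept 30 days.
end = retention_end(datetime(2026, 12, 8), timedelta(days=90), timedelta(days=30))
print(end.date())  # 2027-01-07, because the 30-day period is shorter
```

The result marks the end of the retention period, not necessarily the exact moment of deletion, which happens after that point.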

See the Help Center for details on what's deleted.
