Beta · Dec 16, 2026

Rust SDK for the Claude API is now available

The Rust SDK for the Claude API is now available in public beta, so you can build with Claude in Rust using typed requests and responses.

Department: Engineering
Account type: API

You can now build with the Claude API in Rust using the new Rust SDK, which is in public beta. To get started, run cargo add anthropic to install it from crates.io. Requests and responses are typed, and the SDK also supports streaming, structured outputs, retries, pagination, and tracing with OpenTelemetry.
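
To show how typed requests and retries can fit together in Rust, here is a minimal sketch that uses only the standard library. It is not the SDK's API: Request, Response, ApiError, send_with_retries, and their fields and parameters are all hypothetical names. The exponential backoff policy is also an assumption, and the SDK's own retry behavior may differ.

```rust
use std::thread::sleep;
use std::time::Duration;

// Hypothetical types for illustration only; these are not the SDK's types.
#[derive(Debug, Clone, PartialEq)]
pub struct Request {
    pub prompt: String,
    pub max_tokens: u32,
}

#[derive(Debug, PartialEq)]
pub struct Response {
    pub text: String,
}

#[derive(Debug, PartialEq)]
pub enum ApiError {
    /// Assumed to be transient, so worth retrying.
    RateLimited,
    /// Assumed to be permanent, so returned immediately.
    InvalidRequest(String),
}

/// Hypothetical helper: calls `send`, retrying rate-limited attempts up to
/// `max_retries` times. Exponential backoff is an assumed policy.
pub fn send_with_retries<F>(
    request: &Request,
    max_retries: u32,
    base_delay: Duration,
    mut send: F,
) -> Result<Response, ApiError>
where
    F: FnMut(&Request) -> Result<Response, ApiError>,
{
    let mut delay = base_delay;
    let mut retries = 0;
    loop {
        match send(request) {
            // Transient failure with retries left: wait, then double the delay.
            Err(ApiError::RateLimited) if retries < max_retries => {
                sleep(delay);
                delay = delay.saturating_mul(2);
                retries += 1;
            }
            // Success, a permanent error, or no retries left.
            result => return result,
        }
    }
}
```

Because the error is an enum, the retry decision is a pattern match on a variant rather than a check against an error string.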

The Rust SDK works with the Claude API, Amazon Bedrock, Claude Platform on AWS, Claude Models on Google Cloud (Anthropic managed and Google managed), and Microsoft Foundry. Before version 1.0, minor releases may include breaking changes.
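
Cargo's default (caret) version requirements treat the leftmost non-zero component as the compatibility boundary, so a 0.x dependency does not move to a new minor release unless you change the requirement. The following is a simplified sketch of that rule, assuming full three-part versions with no pre-release tags. Version and caret_allows are hypothetical names, not part of Cargo or the SDK.

```rust
/// Hypothetical alias: (major, minor, patch). Pre-release tags are not modeled.
pub type Version = (u64, u64, u64);

/// Hypothetical helper: does a caret requirement on `required` accept `candidate`?
pub fn caret_allows(required: Version, candidate: Version) -> bool {
    // Tuples compare lexicographically, so this rejects older versions.
    if candidate < required {
        return false;
    }
    match required {
        // 0.0.z: only that exact version is compatible.
        (0, 0, _) => candidate == required,
        // 0.y.z: patch updates are accepted, a new minor version is not.
        (0, minor, _) => candidate.0 == 0 && candidate.1 == minor,
        // 1.0.0 and later: minor and patch updates are accepted.
        (major, _, _) => candidate.0 == major,
    }
}
```

With illustrative version numbers (not actual SDK releases), a requirement of 0.3.1 accepts 0.3.7 but rejects 0.4.0, while a requirement of 1.2.0 accepts 1.3.0.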
