Beta · Sep 15, 2026

Salesforce in Claude is now available in beta

A plugin built with Salesforce brings a seller's accounts, opportunities, and pipeline into Claude.

Product: Claude
Feature: Plugins
Department: Sales
[Image: Salesforce in Claude selected in the plugin list, beside a pipeline review by stage]

Salesforce in Claude is now available in beta. It's a plugin built with Salesforce that brings a seller's accounts, opportunities, and pipeline into Claude under their existing Salesforce permissions.

Its 37 skills cover a seller's daily work: account research, call prep, deal reviews, pipeline dashboards, and CRM updates. By default, Claude asks the seller to approve each change before it's written.

The beta is available on all paid plans to organizations that Salesforce approves through its beta sign-up. Admins connect Salesforce once for the organization and choose which groups get the plugin.
