Salesforce in Claude is now generally available

Salesforce in Claude is now generally available on Team and Enterprise plans, with new skills for Marketing, Revenue Cloud, and B2B Commerce.

Product: Claude
Feature: Plugins
Department: Sales
Account type: Team, Enterprise

Salesforce in Claude is now generally available. This release adds skills for Marketing, Revenue Cloud, and B2B Commerce alongside the sales skills built by Salesforce. From Claude, you can research accounts, prepare for calls, check your pipeline, and update Salesforce.

The plugin is available on Team and Enterprise plans. First, your admin connects Salesforce for your organization. You then add the plugin from Customize > Plugins and sign in with your own Salesforce account. The plugin works within your existing Salesforce permissions.
