Beta · Dec 18, 2026

Saved logins for Claude's browser tasks

You can now save a login once, and on later visits Claude's cloud browser can sign in to that site for you.

Product: Claude
Account type: Individual
[Image: A chat request to reorder from a site, then a card asking to let Claude sign in with a saved login]

You can now save a login so Claude can sign in for you next time. The browser enters your password, and password fields are hidden from Claude.

To start, select "Save for next time" when you sign in to a site during a browser task.

By default, saved passwords are locked with your passkey, and you approve each sign-in. You can also set a login to "Always allow," so Claude can sign in without asking in most cases. For those logins, Anthropic holds the encryption key and can decrypt the password. Some logins can't be saved, including those for many banks and single sign-on providers.
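The trade-off between the two settings can be sketched as a small decision rule. This is an illustration of the behavior described here, not a real API. `Setting` and `asks_first` are hypothetical names. The `exception` flag is a placeholder for the unlisted cases where an Always allow login still asks.

```python
from enum import Enum


class Setting(Enum):
    """Hypothetical names for the two per-login settings."""
    DEFAULT = "locked with your passkey"
    ALWAYS_ALLOW = "always allow"


def asks_first(setting: Setting, exception: bool = False) -> bool:
    """Return True if you approve this sign-in before it happens."""
    if setting is Setting.DEFAULT:
        return True  # every sign-in needs your approval
    # `exception` stands in for whatever falls outside "most cases".
    return exception


for s in Setting:
    print(s.name, asks_first(s))
# DEFAULT True
# ALWAYS_ALLOW False
```

Read this way, the setting that skips most approval prompts is also one where Anthropic holds the key.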

Saved logins are in beta and rolling out gradually on Pro, Max, and Ultra plans in the US. They work in the cloud browser (beta) on web, Mac, and iOS, in Claude and Claude Duet. Learn more in the Help Center.
