Beta · Oct 7, 2026

The Python and TypeScript SDKs now run the tool loop for browser and computer use

The Python and TypeScript SDKs now run the tool loop, apply your URL and file policies, and call your approval callback. In beta.

Department: Engineering
Account type: API

If you build on the browser use tool or the computer use tool, the Python and TypeScript SDKs now have a class for each, in beta. Subclass the one you need, then add one method per tool to drive your own browser or desktop automation.

You write only the part that's specific to your setup. The SDK runs the tool loop, applies the URL and file policies you set for the browser, and calls your approval callback.
