Dec 18, 2026

You can now enter PINs and API keys in a secure form

During a browser task, you can now enter PINs and API keys in a secure form instead of in the chat.

Product: Claude
[Image: An API key card with Dismiss and Enter API key buttons above a reply box, on sage green]

When you use the built-in browser in Claude Cowork, Claude in Chrome, or the cloud browser, you can now type PINs and API keys into a secure form rather than pasting them into your chat. Once you've typed them into the form, the browser fills them in on the page.

The secure form for PINs and API keys is rolling out on Pro, Max, and Ultra plans, and on eligible Team and Enterprise plans. Team and Enterprise plans don't include the cloud browser.
