Dec 16, 2026

Security center now covers Claude for Microsoft 365

Claude Enterprise admins can now review the security controls for Claude in Excel, Word, PowerPoint, and Outlook in the security center.

Product: Claude
Account type: Enterprise

The security center in Claude Enterprise compares your organization's Claude settings with Anthropic's recommended configuration. It now includes the Claude for Microsoft 365 security controls for Excel, Word, PowerPoint, and Outlook, so you can review them alongside your organization's other Claude settings.

Go to Organization settings > Security posture to see the Claude for Microsoft 365 controls. They cover four areas: access to Claude for Microsoft 365, Claude's ability to work across Office apps, code execution, and Microsoft Purview sensitivity labels.
