Security Center is now generally available

Security Center is now generally available, so Claude Enterprise Owners and members they choose can review chat, Cowork, and Claude Code security settings.

Product: Claude
Account type: Enterprise
[Image: Organization settings page showing user inventory and 13 of 16 security controls passed]

Security Center is now generally available on Claude Enterprise, giving you one page that shows where your organization's security settings stand.

Each control shows its current value and, where one configuration is clearly better, a recommended value. If a control fails, you can see why that control matters and where to change the setting.

Security Center is guidance based on Anthropic's configuration best practices, not a certification or a guarantee of compliance with any law or standard. It's off by default for HIPAA-ready organizations.

Owners, the Primary Owner, and members whose custom role includes Security posture access can open Security Center on the web in Organization settings > Security posture.
