Block files and email by sensitivity label, now generally available

Sensitivity label blocking is now generally available. On a best-effort basis, Claude won't read content that carries a Microsoft Purview label your organization blocks, either in the Microsoft 365 connector or in Claude for Word, Excel, PowerPoint, and Outlook.

Product: Claude
Account type: Enterprise

Sensitivity label blocking is now generally available on the Enterprise plan. Your organization picks the Microsoft Purview sensitivity labels to block, and Claude won't read files and email with those labels in the Microsoft 365 connector. The same applies in Claude for Word, Excel, PowerPoint, and Outlook when members sign in with an account in your Claude organization.

Label blocking is a best-effort filter that depends on the labels Microsoft reports. Not all files or surfaces are covered, so this setting shouldn't replace your organization's own access controls.
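
To show what "best-effort" can mean in practice, here is a minimal sketch of a filter that sees only reported labels. It is not Claude's implementation. The names `Item`, `is_blocked`, and `covered`, the label strings, and the one-label-per-item model are all hypothetical. It also assumes that content with no reported label, or content the check doesn't cover, passes through.

```python
from dataclasses import dataclass
from typing import Optional


@dataclass(frozen=True)
class Item:
    """Hypothetical stand-in for a file or email."""

    name: str
    reported_label: Optional[str]  # None when no label is reported
    covered: bool = True  # False when the file or surface isn't checked


def is_blocked(item: Item, blocked_labels: set) -> bool:
    """Hypothetical check: block only on a reported, matching label."""
    if not item.covered:
        # Assumption: content outside the check's coverage passes through.
        return False
    # Assumption: a missing label (None) matches nothing, so it passes too.
    return item.reported_label in blocked_labels


# Example label names, chosen only for illustration.
blocked = {"Highly Confidential"}
items = [
    Item("a", "Highly Confidential"),
    Item("b", "General"),
    Item("c", None),
    Item("d", "Highly Confidential", covered=False),
]

readable = [item.name for item in items if not is_blocked(item, blocked)]
print(readable)  # ['b', 'c', 'd']
```

In this sketch, items "c" and "d" stay readable even if their contents are sensitive. That gap is what your own access controls need to close.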

The setting is off by default. An Owner turns it on under Organization settings > Data and privacy > Blocked sensitivity labels. Once on, it applies to everyone who uses the connector with an account from your Microsoft tenant, including people outside your Claude organization. It isn't available to some organizations, including those that have enabled HIPAA. The Help Center article covers setup, what isn't checked, and who can't use it.
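
Because the connector and the Office apps appear to be scoped by different accounts, the following sketch spells out one reading of who the setting applies to. `Surface`, `blocking_applies`, and its parameters are hypothetical names, not a real API. It assumes the connector depends only on the Microsoft tenant and the Office apps depend only on the Claude organization; the Help Center article is the place to confirm the exact rules.

```python
from enum import Enum


class Surface(Enum):
    """Hypothetical names for the places the setting can apply."""

    CONNECTOR = "Microsoft 365 connector"
    OFFICE_APP = "Claude for Word, Excel, PowerPoint, or Outlook"


def blocking_applies(
    surface: Surface,
    in_microsoft_tenant: bool,
    in_claude_org: bool,
    enabled: bool = False,  # off by default until an Owner turns it on
) -> bool:
    """Hypothetical helper: does label blocking apply to this user?"""
    if not enabled:
        return False
    if surface is Surface.CONNECTOR:
        # Assumption: only the Microsoft tenant matters for the connector.
        return in_microsoft_tenant
    # Assumption: only Claude organization membership matters for Office apps.
    return in_claude_org


# A user in your Microsoft tenant who is outside your Claude organization.
via_connector = blocking_applies(Surface.CONNECTOR, True, False, enabled=True)
via_office_app = blocking_applies(Surface.OFFICE_APP, True, False, enabled=True)
print(via_connector, via_office_app)  # True False
```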
