You can now share plugins

On Team and Enterprise plans, you can now share a plugin with specific colleagues the way you share skills, or with groups on Enterprise plans once an admin allows it.

Product: Claude
Feature: Plugins
Account type: Team, Enterprise
[Image: Claude Plugins page listing two plugins under "Shared with you", shared by Theo and Mila]

If you uploaded or created a plugin, you can now share it with specific people in your organization, the same way you share skills. Plugin sharing is generally available on Team and Enterprise plans in Claude apps. On Enterprise plans, you can also share with groups once an admin turns on group sharing.

Sharing plugins with people follows your skill sharing setting, so turning on skill sharing also turns on plugin sharing with people. Skill sharing is off by default for organizations with HIPAA readiness or other regulated configurations.
