Beta | Aug 13, 2026

Share skills with groups

Claude Enterprise organizations can now share skills with a whole group, once an admin turns on group sharing for skills and allows sharing with that group.

Product: Claude
Department: IT and admins
Account type: Enterprise

[Image: Share dialog listing Mila as owner and the Store Operations group with Can view access]

On Claude Enterprise, you can now share a skill with a whole group, as you already could with projects. Group sharing for skills is in beta.

The groups you can share with are the ones your organization already uses, and access follows each group's membership as it changes. Only direct members count, so nested groups from your identity provider are ignored.
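
One way to picture these two rules is the small model below. It is a minimal sketch, not Claude's implementation or API: the Group and Skill classes, the can_view function, and the users ana and ben are hypothetical, and it assumes that membership is read each time access is checked and that the owner always has access.

```python
from dataclasses import dataclass, field


# Hypothetical data model, for illustration only.
@dataclass
class Group:
    name: str
    members: set[str] = field(default_factory=set)        # direct members
    nested: list["Group"] = field(default_factory=list)   # nested identity provider groups


@dataclass
class Skill:
    owner: str
    shared_with: list[Group] = field(default_factory=list)


def can_view(user: str, skill: Skill) -> bool:
    """Return True if the user owns the skill or is a direct member of a shared group."""
    if user == skill.owner:  # assumption: the owner always has access
        return True
    # Only `members` is consulted; `nested` is deliberately never traversed.
    return any(user in group.members for group in skill.shared_with)


# "ana", "ben", and "Night Shift" are hypothetical names.
night_shift = Group("Night Shift", members={"ben"})
store_ops = Group("Store Operations", members={"ana"}, nested=[night_shift])
skill = Skill(owner="mila", shared_with=[store_ops])

print(can_view("ana", skill))  # True: direct member
print(can_view("ben", skill))  # False: member only through a nested group

store_ops.members.add("ben")   # membership changes; the skill is not shared again
print(can_view("ben", skill))  # True: now a direct member
```

Because the skill in this sketch points to the group rather than to a copy of its member list, adding or removing a member changes access without sharing the skill again.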

By default, groups are visible only to admins. To change that, an admin opens a group in Organization settings > Groups and chooses who can discover it, share with it, and see its members.

To allow skill sharing with groups, an admin also turns on Share with groups in Organization settings > Plugins & skills. If your organization uses custom roles, a member's role must also allow sharing skills with groups.
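
Taken together, these settings act as conditions that all have to hold before a member can share a skill with a group. The sketch below is an illustration under assumptions, not Claude's actual permission logic: every class, field, and function name is hypothetical, and it assumes the group's "share with it" setting can be modeled as a set of allowed members.

```python
from dataclasses import dataclass, field


# Hypothetical settings model, for illustration only.
@dataclass
class OrgSettings:
    share_with_groups: bool   # the toggle under Plugins & skills
    uses_custom_roles: bool


@dataclass
class GroupSettings:
    # Assumption: the members an admin allowed to share with this group.
    allowed_sharers: set[str] = field(default_factory=set)


@dataclass
class Member:
    name: str
    role_allows_group_sharing: bool = False  # relevant only with custom roles


def can_share_skill(org: OrgSettings, group: GroupSettings, member: Member) -> bool:
    """Return True only if the organization, group, and role checks all pass."""
    if not org.share_with_groups:
        return False
    if member.name not in group.allowed_sharers:
        return False
    # The role check applies only when the organization uses custom roles.
    if org.uses_custom_roles and not member.role_allows_group_sharing:
        return False
    return True


store_ops = GroupSettings(allowed_sharers={"mila"})
mila = Member("mila")  # her role does not grant group sharing in this example

print(can_share_skill(OrgSettings(True, False), store_ops, mila))  # True
print(can_share_skill(OrgSettings(True, True), store_ops, mila))   # False: role blocks it
```

If a member can't share a skill with a group, the same three checks make a reasonable troubleshooting order: the organization toggle, the group's settings, then the member's role.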
