Beta · Nov 13, 2026

Share project threads by link

In beta, you can share a thread from a personal project by link, and signed-in viewers can read it.

Feature
Projects

You can now share a thread from a personal project by link. Sharing is in beta on Pro and Max plans.

A thread stays private until you share it. Anyone who opens the link must be signed in and gets read-only access to the thread. Viewers can't see attachments.
