Beta | Dec 16, 2026

Sign in to plugins with your Claude account

Now in beta: sign up for or sign in to supported plugins with your Claude account, so you have one less login to manage.

Feature: Plugins
Account type: Individual, Team

You can now use your Claude account to sign up for or sign in to supported plugins, which lets you add a plugin without creating a separate login.

Signing in with Claude is in beta on Free, Pro, Max, Ultra, and Team plans, and it covers account creation and login only.

Developers can add Claude as a sign-in option for their plugin, app, or website by creating an app in the Claude Console and following the steps in the docs.
