Beta | Nov 5, 2026

Sign a member out of Claude by API

A new Admin API endpoint ends a member's sessions and trusted devices without removing the member from your organization. In beta.

Product: Claude
Account type: Enterprise
[Image: Admin API code card showing a curl POST to a member's sign_out endpoint with the beta header]

You can now sign a member of your Claude Enterprise organization out of Claude with one Admin API call.

If a laptop goes missing or an account looks suspicious, call POST /v1/organizations/users/{user_id}/sign_out. It ends the member's sign-in sessions and trusted devices on every browser and device, along with their OAuth tokens for your organization.

The member stays in the organization and can sign in again right away. The call doesn't end API keys, cloud sessions that are already running, or scheduled routines, so check those separately. The endpoint is in beta and requires the admin-user-sign-out-2026-10-08 beta header.
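
Here is a minimal sketch of the call in Python. The HTTP method, the path, and the beta value come from this update. The base URL, the header names (x-api-key, anthropic-version, anthropic-beta), and the version string come from the Claude API docs. The function names are hypothetical.

```python
import urllib.parse
import urllib.request

BASE_URL = "https://api.anthropic.com"
# Beta value named in this update.
SIGN_OUT_BETA = "admin-user-sign-out-2026-10-08"


def build_sign_out_request(user_id: str, admin_key: str) -> urllib.request.Request:
    """Hypothetical helper: build the sign_out POST without sending it."""
    # Percent-encode the ID so it stays a single path segment.
    safe_id = urllib.parse.quote(user_id, safe="")
    url = f"{BASE_URL}/v1/organizations/users/{safe_id}/sign_out"
    headers = {
        "x-api-key": admin_key,
        "anthropic-version": "2026-10-21",
        "anthropic-beta": SIGN_OUT_BETA,
    }
    return urllib.request.Request(url, headers=headers, method="POST")


def sign_out(user_id: str, admin_key: str) -> int:
    """Hypothetical helper: send the request and return the HTTP status.

    urlopen raises urllib.error.HTTPError on 4xx and 5xx responses.
    """
    request = build_sign_out_request(user_id, admin_key)
    with urllib.request.urlopen(request, timeout=30) as response:
        return response.status
```

Building the request separately from sending it lets you check the URL and headers before you sign anyone out. A successful response covers only what the endpoint ends, so API keys, running cloud sessions, and scheduled routines still need their own review.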

Earlier updates

Nov 5, 2026
Nov 4, 2026
Nov 3, 2026

Plugins auto-connect at Claude login

In beta on eligible plans, plugins an admin sets up now connect automatically when members with a matching email log in to Claude, with no sign-in page or re-authorization. This requires the plugin's MCP server to accept Claude as a trusted issuer.
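
The conditions for auto-connect can be sketched as a single check. This is an illustration, not Claude's implementation or API: the class, field, and function names are hypothetical, and each condition is reduced to a boolean because the update doesn't say how plan eligibility or email matching is determined.

```python
from dataclasses import dataclass


@dataclass(frozen=True)
class PluginLogin:
    """Hypothetical model of one member logging in, for one plugin."""

    plan_is_eligible: bool      # the organization's plan is eligible
    set_up_by_admin: bool       # an admin set up the plugin
    email_matches: bool         # the member's email matches
    server_trusts_claude: bool  # MCP server accepts Claude as a trusted issuer


def auto_connects(login: PluginLogin) -> bool:
    """Hypothetical check: True only when all four conditions hold."""
    return (
        login.plan_is_eligible
        and login.set_up_by_admin
        and login.email_matches
        and login.server_trusts_claude
    )
```

Read this way, the four fields double as a troubleshooting checklist: if a plugin doesn't connect at login, any one unmet condition is enough to explain it.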

Nov 2, 2026