Beta | Aug 6, 2026

Scan skills and plugins for malicious content on Enterprise plans

Enterprise plans can automatically check third-party skills and plugins for malicious content on upload or edit.

Product: Claude
Department: Security
Account type: Enterprise
[Image: Skill page under Customize with a security scan caution, the Claude sidebar panel behind it]

Enterprise plans can now automatically scan third-party skills and plugins for malicious content when someone uploads or edits them, before they can run in your organization. Scanning is only one layer of protection, so continue to install only from sources you trust.

Scanning is in beta in Claude, Claude Cowork, and Enterprise plugin marketplaces, and it is off by default.
