Skills from MCP servers are now generally available

Skills that MCP servers deliver alongside their tools are now generally available and on by default for Pro, Max, and Ultra plans.

Feature: Plugins
Department: Engineering

Skills over MCP is out of beta. When you connect an MCP server, it can provide skills (instructions for doing a task well) to Claude alongside its tools. The feature is on for Pro, Max, and Ultra plans, with no setting to change.

On Team and Enterprise plans, the feature is off by default, and your organization can turn it on. On January 21, 2027, it turns on by default for eligible Team and Enterprise members. Admins can keep it off by changing two settings before that date.
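
Whether the feature is on depends on the plan, the date, and what an organization has chosen. Here is a minimal sketch of the default rules as one function, for illustration only. The function and parameter names are hypothetical, not real settings or API fields. `admin_kept_off` stands in for both admin settings being changed, and `eligible` is taken as an input because this update doesn't define eligibility. Team and Enterprise organizations can also turn the feature on themselves, which the function leaves out.

```python
from datetime import date
from enum import Enum


class Plan(Enum):
    """Plans named in this update."""
    PRO = "Pro"
    MAX = "Max"
    ULTRA = "Ultra"
    TEAM = "Team"
    ENTERPRISE = "Enterprise"


# Date the default flips for eligible Team and Enterprise members.
DEFAULT_ON_DATE = date(2027, 1, 21)


def mcp_skills_on_by_default(
    plan: Plan,
    today: date,
    *,
    eligible: bool = True,         # hypothetical: criteria not defined here
    admin_kept_off: bool = False,  # hypothetical: both admin settings changed
) -> bool:
    """Hypothetical helper that mirrors the default availability rules."""
    # Pro, Max, and Ultra: on, with nothing to configure.
    if plan in (Plan.PRO, Plan.MAX, Plan.ULTRA):
        return True
    # Team and Enterprise: before the cutover date, the default is off.
    if today < DEFAULT_ON_DATE:
        return False
    # From the cutover date, on for eligible members unless admins kept it off.
    return eligible and not admin_kept_off


print(mcp_skills_on_by_default(Plan.TEAM, date(2027, 1, 20)))  # False
print(mcp_skills_on_by_default(Plan.TEAM, date(2027, 1, 21)))  # True
```

An eligible Team member whose organization changes nothing goes from off to on at the cutover date.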

Earlier updates

Dec 17, 2026

Dictate with quick write

Quick write, now rolling out in beta, lets you dictate with Claude in other apps on macOS, Windows, and Linux (X11). What you say is typed wherever your cursor is.

[Image: A dictation bar listening below an email draft, with typed words ending at a blue text cursor]