Beta · Sep 10, 2026

Smart reports are now available in beta

Smart reports show the work getting done with Claude, what it costs, and where sessions run into friction.

Department: IT and admins
Account type: Enterprise
[Image: Smart Reports picked in the Analytics sidebar, listing two reports marked Ready]

Smart reports are now available in beta. They cover the work getting done with Claude, what it costs, where sessions run into friction, and which repeated patterns are worth packaging as shared skills.

An admin picks a team, a time range of up to 28 days, the products to include (chat, Claude Code, or Cowork), and any questions to answer. The report arrives in a few hours. Reports are for understanding adoption. They aren't designed for evaluating individual performance or making employment decisions, and they should not be used for either purpose.

Smart reports are in beta on Enterprise plans and off until an Owner turns them on. During the beta, each organization can run up to 10 reports a month at no charge. They aren't currently available with customer-managed encryption keys, HIPAA configurations, or Access Transparency, or for Claude Code in organizations with zero data retention.
