Smart reports show what a team gets done with Claude and what it costs

Now generally available for Claude Enterprise. Reports group a team's work into workstreams, with spend, deliverables, and points of friction.

Department: IT and admins
Account type: Enterprise

Smart reports are now generally available for Claude Enterprise. Pick a team, a date range, and the products to include. Claude then reads a sample of the team's transcripts and groups the work into workstreams, showing the spend for each, the deliverables produced, and the most common points of friction.

A single list of recommendations identifies recurring workflows to turn into skills, along with rules to add to your code repository.

Reports are off by default, and each organization can run up to 10 a month at no charge. They're meant to help you understand adoption and plan investment, not to evaluate individual performance or make employment decisions.

Smart reports aren't currently available with customer-managed encryption keys, a HIPAA configuration, or a hybrid deployment. If your organization has zero data retention for Claude Code, reports can cover chat and Cowork, but not Claude Code.
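
These availability rules can be sketched as a small check, which may help admins see which products a report could cover for a given setup. This is only an illustration, not a Claude API: the names `OrgConfig` and `reportable_products`, the field names, and the product identifiers are hypothetical, and it covers the three products named above: chat, Cowork, and Claude Code.

```python
from dataclasses import dataclass

# The three products named above; identifiers are hypothetical.
NAMED_PRODUCTS = frozenset({"chat", "cowork", "claude_code"})


@dataclass(frozen=True)
class OrgConfig:
    """Hypothetical summary of an organization's settings."""
    customer_managed_keys: bool = False
    hipaa: bool = False
    hybrid_deployment: bool = False
    claude_code_zero_retention: bool = False


def reportable_products(org: OrgConfig) -> frozenset:
    """Return the products a report could cover (hypothetical helper)."""
    # Any one of these settings makes reports unavailable altogether.
    if org.customer_managed_keys or org.hipaa or org.hybrid_deployment:
        return frozenset()
    # Zero data retention for Claude Code excludes only that product.
    if org.claude_code_zero_retention:
        return NAMED_PRODUCTS - {"claude_code"}
    return NAMED_PRODUCTS


print(sorted(reportable_products(OrgConfig(claude_code_zero_retention=True))))
# prints ['chat', 'cowork']
```

The three blocking settings are checked first because each rules out reports entirely, while zero data retention only narrows what a report covers.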
