Beta, Dec 17, 2026

Smart Reports MCP is now available in beta

Smart Reports MCP lets Claude Enterprise admins ask Claude in a chat how their organization uses Claude.

Product: Claude
Account type: Enterprise

Admins on Claude Enterprise can now ask in a regular chat how their organization uses Claude, then compare the answers with data from their own connectors, such as a CRM.

To start, an Owner turns on Smart Reports MCP under Organization settings > Organization > Capabilities > Analytics. Each person who wants to use it then turns it on under their own Settings > Capabilities. Once it is on, your organization's usage data can take a few days to appear.

Smart Reports MCP is in beta for eligible Claude Enterprise organizations and is off by default. Owners, admins, and custom roles with Analytics access can use it.
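Access depends on several conditions holding at once, so it can help to see them as a single check. The following is a minimal sketch of those conditions, not Claude's implementation or API. Every class, field, and function name is hypothetical, and it assumes that "with Analytics access" qualifies only custom roles.

```python
from dataclasses import dataclass


# Hypothetical model: these names are illustrative, not part of any Claude API.
@dataclass(frozen=True)
class Organization:
    eligible_enterprise: bool    # eligible Claude Enterprise organization
    owner_enabled: bool = False  # organization-level setting, off by default


@dataclass(frozen=True)
class Member:
    role: str                           # e.g. "owner", "admin", "custom"
    has_analytics_access: bool = False  # only consulted for custom roles
    personally_enabled: bool = False    # the person's own Capabilities setting


def can_use_smart_reports(org: Organization, member: Member) -> bool:
    """Return True only if the organization, role, and personal checks all pass."""
    # The organization must be eligible, and an Owner must have turned it on.
    if not (org.eligible_enterprise and org.owner_enabled):
        return False

    # Assumption: the Analytics access requirement applies to custom roles only.
    role_allowed = member.role in {"owner", "admin"} or (
        member.role == "custom" and member.has_analytics_access
    )

    # Each person also has to turn the feature on for themselves.
    return role_allowed and member.personally_enabled


org = Organization(eligible_enterprise=True, owner_enabled=True)
print(can_use_smart_reports(org, Member("admin")))  # False
print(can_use_smart_reports(org, Member("admin", personally_enabled=True)))  # True
```

Under these assumptions, the Owner's setting is necessary but not sufficient: an admin who skips the personal setting still does not have the feature.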

Earlier updates

Dec 17, 2026

Dictate with quick write

Quick write, now rolling out in beta, lets you dictate with Claude in other apps on macOS, Windows, and Linux (X11). What you say is typed at your cursor.

[Image: A dictation bar listening below an email draft, with typed words ending at a blue text cursor]

Dec 16, 2026