Deprecated | Jun 15, 2026

Claude Sonnet 4 and Claude Opus 4 are now retired

Requests to Claude Sonnet 4 and Claude Opus 4 on the Claude API now return an error.

Department: Engineering
Account type: API

Claude Sonnet 4 (claude-sonnet-4-20250514) and Claude Opus 4 (claude-opus-4-20250514) are now retired, and all requests to them on the Claude API return an error. Any application still calling them needs a different model ID.

We recommend Claude Sonnet 4.6 and Claude Opus 4.8 as replacements. Researchers can request continued access through the External Researcher Access Program.
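
One way to catch a retired model ID before a request fails is to check it in a single place in your application. The following is a minimal sketch, assuming your code picks its model ID from configuration. Only the two retired IDs come from this notice. The function name resolve_model_id, the replacements mapping, and the placeholder values are hypothetical, so substitute the actual IDs of the models you migrate to.

```python
# The two retired model IDs named in this notice.
RETIRED_MODEL_IDS = frozenset({
    "claude-sonnet-4-20250514",
    "claude-opus-4-20250514",
})


def resolve_model_id(model_id: str, replacements: dict) -> str:
    """Hypothetical helper: return a model ID that is not in the retired set."""
    # IDs outside the retired set pass through unchanged.
    if model_id not in RETIRED_MODEL_IDS:
        return model_id

    replacement = replacements.get(model_id)
    # Fail early if no replacement is configured, or if it is also retired.
    if replacement is None or replacement in RETIRED_MODEL_IDS:
        raise ValueError(f"{model_id} is retired; configure a replacement model ID")
    return replacement


# Assumption: these values are placeholders, not real model IDs.
REPLACEMENTS = {
    "claude-sonnet-4-20250514": "YOUR_SONNET_REPLACEMENT_ID",
    "claude-opus-4-20250514": "YOUR_OPUS_REPLACEMENT_ID",
}

print(resolve_model_id("claude-opus-4-20250514", REPLACEMENTS))
# prints YOUR_OPUS_REPLACEMENT_ID
```

Raising an error when no replacement is configured, rather than silently choosing a default, keeps the choice of model explicit and surfaces a leftover retired ID before any request is sent.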
