Cache reads on Claude Sonnet 5.5 now cost $0.10 per million tokens, down from $0.20. Long agent conversations read from the cache on every turn, so Sonnet 5.5 runs around 20% cheaper on most agentic work.
Cache reads on Claude Sonnet 5.5 now cost half as much
Prompt cache reads drop from $0.20 to $0.10 per million tokens, so Claude Sonnet 5.5 runs about 20% cheaper on most agentic work.
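
The link between a 50% price cut and a roughly 20% total saving comes down to how much of the bill was cache reads. Here is a minimal sketch of that arithmetic, assuming every other cost (uncached input, cache writes, output) stays the same. The two prices come from the announcement; the function names and the sample workload are hypothetical.

```python
# Announced cache read prices, in dollars per million tokens.
OLD_READ_PRICE = 0.20
NEW_READ_PRICE = 0.10


def savings_fraction(read_tokens_millions: float, other_cost: float) -> float:
    """Fraction of the old bill saved, assuming other_cost is unchanged."""
    old_total = read_tokens_millions * OLD_READ_PRICE + other_cost
    new_total = read_tokens_millions * NEW_READ_PRICE + other_cost
    return (old_total - new_total) / old_total


def implied_read_share(total_savings: float) -> float:
    """Share of the old bill spent on cache reads for a given total saving."""
    return total_savings / (1 - NEW_READ_PRICE / OLD_READ_PRICE)


# Hypothetical workload: 10M cache read tokens plus $3.00 of other charges.
print(f"{savings_fraction(10, 3.00):.0%}")  # prints 20%
print(f"{implied_read_share(0.20):.0%}")  # prints 40%
```

Under that assumption, a 20% saving corresponds to cache reads making up about 40% of the old bill, and workloads that read less from the cache would save less.
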
Earlier updates
The Python and TypeScript SDKs now run the tool loop for browser and computer use
The Python and TypeScript SDKs now run the tool loop for you, apply your URL and file policies, and call your approval callback. In beta.
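
To show the kind of work such a loop handles, here is a minimal hand-written sketch with a URL policy, a file policy, and an approval callback. It is not the SDK's API: every name (ToolCall, run_tool_loop, the callbacks), the host allowlist, the root-directory rule, and the order of checks are assumptions, and a scripted list stands in for the model.

```python
import posixpath
from dataclasses import dataclass
from pathlib import PurePosixPath
from typing import Callable, List, Optional, Set
from urllib.parse import urlparse


@dataclass
class ToolCall:
    """Hypothetical tool request; not an SDK type."""
    kind: str  # "open_url" or "read_file"
    target: str


def allowed(call: ToolCall, hosts: Set[str], root: str) -> bool:
    """Assumed policies: a host allowlist for URLs, a root directory for files."""
    if call.kind == "open_url":
        return urlparse(call.target).hostname in hosts
    if call.kind == "read_file":
        # normpath collapses ".." segments; symlinks are not resolved here.
        path = PurePosixPath(posixpath.normpath(call.target))
        return PurePosixPath(root) in path.parents
    return False  # Unknown tools are rejected by default.


def run_tool_loop(
    next_call: Callable[[List[str]], Optional[ToolCall]],
    execute: Callable[[ToolCall], str],
    approve: Callable[[ToolCall], bool],
    hosts: Set[str],
    root: str,
    max_steps: int = 20,
) -> List[str]:
    """Hypothetical loop: get a call, check policy, ask for approval, run it."""
    results: List[str] = []
    for _ in range(max_steps):
        call = next_call(results)  # The model would see prior results here.
        if call is None:
            break  # No more tool calls requested.
        if not allowed(call, hosts, root):
            results.append("blocked")
        elif not approve(call):
            results.append("denied")
        else:
            results.append(execute(call))
    return results


# Scripted stand-in for the model's tool requests (illustrative values).
script = iter([
    ToolCall("open_url", "https://example.com/docs"),
    ToolCall("read_file", "/work/../etc/passwd"),
    ToolCall("read_file", "/work/secret.txt"),
])
outcome = run_tool_loop(
    next_call=lambda history: next(script, None),
    execute=lambda call: f"ran {call.kind}",
    approve=lambda call: "secret" not in call.target,
    hosts={"example.com"},
    root="/work",
)
print(outcome)  # prints ['ran open_url', 'blocked', 'denied']
```

Checking policy before the approval callback means a person is only asked about actions that could be allowed at all.
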
Claude Haiku 5.5
Our cheapest, fastest, and most capable small model costs around 75% less to run than Claude Haiku 4.5.
Claude Startups expands member benefits
Claude Startups members can now get a free year of the Claude Team plan, API credit, partner offers, and office hours.
The Cyber Verification Program now has three access tiers
Security teams can apply for Defense, Red Team, or Specialized Access, each of which includes our most capable models.
Claude now works inside Google Docs, Sheets, and Slides
The Claude for Google Workspace add-on is now in public beta on paid plans, with connectors that let you edit files from Claude.

HIPAA coverage for local Claude Code and Claude Cowork
On request, Claude Code and Claude Cowork running locally can now be covered under Anthropic's business associate agreement on HIPAA-ready Enterprise plans.
Claude for Intune is now available
Organizations that manage iPhones and iPads with Microsoft Intune can now give employees a managed Claude app on both company and personal devices.
Claude Tag now works in group DMs
You can now add Claude to a Slack group DM and share a task with a few people without creating a channel.
