Manage spend limits through the Claude Enterprise Admin API

Spend limits in the Claude Enterprise Admin API are now generally available, so admins can set member limits and approve or deny requests to raise them.

Product: Claude
Account type: Enterprise

Claude Enterprise admins can use the Admin API to manage member spend limits and to approve or deny requests for higher limits, which lets them connect their own approval tools. These features were previously in public beta and are now generally available.
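
As a rough illustration of how an approval tool might plug in, here is a minimal sketch of a policy that approves small increases, denies very large ones, and leaves the rest for a person to review. Every name in it (IncreaseRequest, its fields, decide, process_requests, the thresholds) is hypothetical and not part of the Admin API. An increase request doesn't carry a requested amount: the admin supplies the new limit on approval, as a non-negative integer decimal string in minor units (cents for USD), so the proposed limit here comes from your own tool. The approve and deny callbacks stand in for whatever real API calls your integration makes.

```python
from dataclasses import dataclass
from typing import Callable, Iterable, List


# Your tool's own record: the request ID plus the new limit your tool proposes.
@dataclass(frozen=True)
class IncreaseRequest:
    request_id: str
    proposed_limit_cents: int  # new per-user limit in minor units (cents for USD)


def decide(request: IncreaseRequest, auto_approve_cents: int, hard_cap_cents: int) -> str:
    """Apply an example policy and return "approve", "deny", or "review"."""
    if request.proposed_limit_cents > hard_cap_cents:
        return "deny"
    if request.proposed_limit_cents <= auto_approve_cents:
        return "approve"
    return "review"


def process_requests(
    requests: Iterable[IncreaseRequest],
    approve: Callable[[str, str], None],  # placeholder for your approve call (request ID, amount)
    deny: Callable[[str], None],  # placeholder for your deny call
    auto_approve_cents: int,
    hard_cap_cents: int,
) -> List[IncreaseRequest]:
    """Act on clear-cut requests and return those that need human review."""
    needs_review = []
    for request in requests:
        decision = decide(request, auto_approve_cents, hard_cap_cents)
        if decision == "approve":
            approve(request.request_id, str(request.proposed_limit_cents))
        elif decision == "deny":
            deny(request.request_id)
        else:
            needs_review.append(request)
    return needs_review
```

Passing the API calls in as callbacks keeps the policy separate from the HTTP code, so the policy can be tested without touching a live organization.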

For each member, admins can read the effective limit, where that limit comes from, and spend so far this month. They can also set or clear a per-user override and approve or deny increase requests.
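
One way to picture how these values relate is the small local model sketched here. A per-user override takes precedence over a limit the member otherwise inherits. The API gives a per-user limit amount as a non-negative integer decimal string in the minor unit of the limit's currency; this model stores amounts as integer cents, the minor unit for USD. The class, its fields and methods, and the source labels are hypothetical and do not reflect the API's actual schema.

```python
from dataclasses import dataclass
from typing import Optional, Tuple


# Hypothetical local model; names and labels are not from the Admin API.
@dataclass
class MemberSpend:
    inherited_limit_cents: int  # the limit used when no override is set
    spent_this_month_cents: int = 0
    override_cents: Optional[int] = None

    def effective_limit(self) -> Tuple[int, str]:
        """Return the limit in force and a label for where it comes from."""
        # An override, when present, wins over the inherited limit.
        if self.override_cents is not None:
            return self.override_cents, "override"
        return self.inherited_limit_cents, "inherited"

    def remaining_cents(self) -> int:
        """Return the budget left this month, floored at zero."""
        limit, _source = self.effective_limit()
        return max(limit - self.spent_this_month_cents, 0)

    def set_override(self, limit_cents: int) -> None:
        """Set a per-user override, rejecting negative amounts."""
        if limit_cents < 0:
            raise ValueError("limit must not be negative")
        self.override_cents = limit_cents

    def clear_override(self) -> None:
        """Remove the override so the inherited limit applies again."""
        self.override_cents = None
```

The check uses "is not None" rather than truthiness so that an override of zero counts as a real limit instead of a missing one.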

The API is available to Claude Enterprise organizations. To use these features, the Primary Owner creates an Admin API key with the spend limits scopes.
