SSH sessions in Claude Desktop are now generally available

SSH sessions in Claude Desktop's Code tab are now generally available, so you can run Claude Code on a remote machine you manage.

Surface: Desktop
Department: Engineering

SSH sessions in the Code tab of Claude Desktop are now generally available. An SSH session runs Claude Code on a remote machine you manage.

To start, open the environment selector under the prompt box and select "Add SSH connection" (the option may be listed under "Other machines"). Then pick a folder on the remote machine.
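Before adding the connection, you may want to confirm that the machine is reachable and that the folder exists. Here is a minimal sketch, assuming a local OpenSSH client, key-based login, and a POSIX shell on the remote side (Linux or macOS). The helper names are hypothetical, and this is a standalone check rather than part of Claude Desktop.

```python
import shlex
import subprocess


# Hypothetical helper, not part of Claude Desktop.
def folder_check_argv(host: str, folder: str) -> list[str]:
    # BatchMode=yes makes ssh fail instead of prompting for a password.
    # shlex.quote protects the path from the remote POSIX shell (assumed),
    # so pass an absolute path: a quoted "~" is not expanded.
    return ["ssh", "-o", "BatchMode=yes", host, f"test -d {shlex.quote(folder)}"]


# Hypothetical helper: True only if ssh connects and the folder exists.
def remote_folder_exists(host: str, folder: str) -> bool:
    return subprocess.run(folder_check_argv(host, folder)).returncode == 0
```

For example, `remote_folder_exists("devbox", "/srv/app")` (placeholder host and path) returns False if the connection fails or the folder is missing.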

SSH sessions are available on Pro, Max, Ultra, Team, and Enterprise plans, and the remote machine can run Linux, macOS, or Windows.

On the remote machine, Claude Code signs in and runs commands as you, so use SSH sessions only with machines you trust. See the docs for details.
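One way to see which remote account an SSH login resolves to, while refusing any host whose key you have not already accepted, is sketched here. It assumes a local OpenSSH client and key-based login. The helper names are hypothetical, and the sketch does not describe how Claude Desktop itself connects.

```python
import subprocess


# Hypothetical helper, not part of Claude Desktop.
def identity_argv(host: str) -> list[str]:
    return [
        "ssh",
        "-o", "BatchMode=yes",              # fail instead of prompting
        "-o", "StrictHostKeyChecking=yes",  # reject unknown or changed host keys
        host,
        "whoami",                           # prints the remote account name
    ]


# Hypothetical helper: raises CalledProcessError if ssh or whoami fails.
def remote_user(host: str) -> str:
    result = subprocess.run(
        identity_argv(host), capture_output=True, text=True, check=True
    )
    return result.stdout.strip()
```

Calling `remote_user("devbox")` (placeholder host) returns the account that commands sent over that SSH login run as.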
