Dec 11, 2026

Claude status page uptime now measured by successful requests

Uptime on the Claude status page is now calculated from the share of requests that succeed, reported separately for each Claude API model class, claude.ai, and Claude Code.

[Image: Claude status page with its logo and the Nov 11 – Dec 11 range, showing Opus-class at 99.97% and Fable-class at 99.8% with two amber days]

We're rolling out a new way of measuring uptime on the Claude status page. Uptime is now calculated from the share of requests that succeed in each five-minute window, rather than from posted incidents.

Uptime is reported separately for each Claude API model class, claude.ai, and Claude Code. Server errors, including 529 (overloaded), count as failures. Client errors (4xx), including 429 (rate limited), are excluded from the calculation.
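
Here's a minimal sketch of those counting rules, not the status page's actual implementation. It works out the share of requests that succeed in each five-minute window. The names `Request` and `window_success_rates`, along with the sample requests, are hypothetical.

```python
from collections import defaultdict
from typing import NamedTuple


class Request(NamedTuple):
    """Hypothetical record of one request."""
    surface: str    # a model class, claude.ai, or Claude Code
    window: int     # which five-minute window the request falls in
    status: int     # HTTP status code


def window_success_rates(requests):
    """Map (surface, window index) to the share of counted requests that succeeded."""
    counts = defaultdict(lambda: [0, 0])  # [successes, counted requests]
    for request in requests:
        if 400 <= request.status < 500:
            continue  # client errors, including 429, are left out entirely
        key = (request.surface, request.window)
        counts[key][1] += 1
        # Server errors, including 529, count as failures.
        if request.status < 500:
            counts[key][0] += 1
    return {key: ok / total for key, (ok, total) in counts.items()}


# Made-up requests, for illustration only.
sample = [
    Request("Opus-class", 0, 200),
    Request("Opus-class", 0, 200),
    Request("Opus-class", 0, 200),
    Request("Opus-class", 0, 529),   # failure: first window is 3 of 4
    Request("Opus-class", 0, 429),   # excluded: changes nothing
    Request("Opus-class", 1, 200),
    Request("Opus-class", 1, 200),   # second window is 2 of 2
    Request("Claude Code", 0, 200),
]

print(window_success_rates(sample))
# {('Opus-class', 0): 0.75, ('Opus-class', 1): 1.0, ('Claude Code', 0): 1.0}
```

In this sketch, a 429 is neither a success nor a failure, so it can't move the number in either direction.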

Incident-based uptime is still available on the page, and you can download the daily ranges and monthly numbers. Customer service level agreements (SLAs) don't change.
