Dec 21, 2026

Structured outputs change on Claude Opus 5.6 and Claude Sonnet 5.6

Structured outputs no longer guarantee a schema match on Claude Opus 5.6 and Claude Sonnet 5.6, so update your app before you switch models.

Department: Engineering
Account type: API
[Image: Python code that checks for the new stop reason and raises an error on a schema mismatch]

Claude Opus 5.6 and Claude Sonnet 5.6 use Structured Outputs v2, a breaking change: the API no longer guarantees that a response matches your schema. This applies to JSON outputs and strict tool use.

If a response can't match your schema, it ends with a new stop reason, schema_enforcement_failed. On Amazon Bedrock, you get a 400 error instead for now, so apps need to handle both cases.
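
One way to handle both cases for JSON outputs is to map them to a single exception, as in this minimal sketch. Only the stop reason value and the 400 status come from this update. The names SchemaMismatchError, ApiError, get_structured_output, send_request, and on_bedrock are hypothetical, and the code reads the response as a dict with stop_reason and a content list, taking the JSON from the last text block, so adapt these to your client library.

```python
import json
from typing import Any, Callable


class SchemaMismatchError(Exception):
    """Hypothetical: raised when the output may not match the schema."""


class ApiError(Exception):
    """Hypothetical stand-in for the HTTP error your client raises."""

    def __init__(self, status_code: int, message: str) -> None:
        super().__init__(message)
        self.status_code = status_code


def get_structured_output(
    send_request: Callable[[], dict], on_bedrock: bool = False
) -> Any:
    """Call the hypothetical send_request and return the parsed JSON."""
    try:
        response = send_request()
    except ApiError as err:
        # Assumption: any 400 on Bedrock is treated as a possible mismatch.
        # A 400 can have other causes, so keep the original error attached.
        if on_bedrock and err.status_code == 400:
            raise SchemaMismatchError(
                f"possible schema mismatch (HTTP 400): {err}"
            ) from err
        raise  # Every other ApiError propagates unchanged.

    # Check the stop reason before parsing any of the output.
    if response.get("stop_reason") == "schema_enforcement_failed":
        raise SchemaMismatchError("response did not match the schema")

    # Read by block type, because the first block isn't always the answer.
    texts = [block["text"] for block in response["content"] if block["type"] == "text"]
    return json.loads(texts[-1])
```

With one exception type, calling code can retry or fall back in the same place on either platform. If the Bedrock error body identifies the cause, narrow the 400 check so unrelated bad requests aren't reported as mismatches.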

Earlier updates

Dec 19, 2026

Also shipped this week: December 14–18

Developers can now use the keyboard to select text and open links in Claude Code's fullscreen mode, and they can bring back older messages in VS Code. Admins can set up company sign-in for Claude Code through their LLM gateway.

Dec 18, 2026