Deprecated · Nov 3, 2026

Suspend session deletion ends December 17

The Suspend session deletion setting in Claude Desktop on third-party clouds stops working on December 17. To keep the idle sessions it has preserved, set all three retention periods to 3,650 days before then.

Product: Claude
Surface: Desktop
Department: IT and admins

If you administer Claude Desktop on a third-party cloud and use Suspend session deletion (sessionRetentionHold), act before 12 pm PT on December 17, 2026, or the idle sessions it has preserved will be permanently deleted. From that time, versions 4.16336.0 and later ignore the setting, and your retention periods apply.
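
The rule combines a time condition and a version condition, which a minimal sketch can make explicit. The function name hold_is_ignored and both constants are hypothetical, not part of Claude Desktop. The sketch assumes purely numeric, three-part version strings and that 12 pm PT in December is UTC-8.

```python
from datetime import datetime, timedelta, timezone

# Assumption: 12 pm PT on December 17, 2026 falls in standard time (UTC-8).
CUTOFF = datetime(2026, 12, 17, 12, 0, tzinfo=timezone(timedelta(hours=-8)))

# The first version that ignores sessionRetentionHold after the cutoff.
FIRST_IGNORING_VERSION = (4, 16336, 0)


def hold_is_ignored(version: str, now: datetime) -> bool:
    """Hypothetical helper: True if both the time and version conditions hold.

    `now` must be timezone-aware so it can be compared with CUTOFF.
    """
    # Assumption: versions look like "4.16336.0". Integer tuples compare
    # part by part, so "4.9999.0" correctly sorts before "4.16336.0".
    parsed = tuple(int(part) for part in version.split("."))
    return now >= CUTOFF and parsed >= FIRST_IGNORING_VERSION
```

A False result for an older version only means the stated rule doesn't match yet. The same device would match once it updates to 4.16336.0 or later after the cutoff.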

Chats are deleted with their files, Cowork tasks with their uploads and outputs, and Code sessions with their conversation. Projects, memory, and uncommitted work in a chosen folder are not deleted. Users see no warning in the app.

To keep the sessions, update your configuration in this order:

  1. Set chatSessionRetentionDays, coworkSessionRetentionDays, and codeSessionRetentionDays to 3,650 days in the configuration that sets them, and in each per-group policy that sets any of them.
  2. Once devices have received the new retention periods, remove sessionRetentionHold.
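
The two steps can be sketched as follows, to show why the order matters. Only the four setting names and the 3,650-day value come from this notice. The functions extend_retention and remove_hold are hypothetical, and the sketch uses flat dictionaries holding integer day counts as stand-ins for configurations, per-group policies, and your own record of each device's periods. It also reads step 1 as setting all three periods in any policy that sets at least one.

```python
RETENTION_KEYS = (
    "chatSessionRetentionDays",
    "coworkSessionRetentionDays",
    "codeSessionRetentionDays",
)
TARGET_DAYS = 3650  # Assumption: the value is stored as an integer.


def extend_retention(config: dict, policies: list) -> tuple:
    """Hypothetical step 1: return copies with the longer periods applied."""
    periods = {key: TARGET_DAYS for key in RETENTION_KEYS}
    new_config = {**config, **periods}  # The hold is left in place here.
    new_policies = [
        # Assumption: a policy that sets any period gets all three;
        # other policies are copied unchanged.
        {**policy, **periods}
        if any(key in policy for key in RETENTION_KEYS)
        else dict(policy)
        for policy in policies
    ]
    return new_config, new_policies


def remove_hold(config: dict, devices: list) -> dict:
    """Hypothetical step 2: drop the hold once every device is up to date."""
    # `devices` is your own record of the periods on each device.
    # An empty list is treated as "not confirmed" rather than "all done".
    confirmed = bool(devices) and all(
        device.get(key) == TARGET_DAYS
        for device in devices
        for key in RETENTION_KEYS
    )
    if not confirmed:
        raise RuntimeError("Some devices don't have the new periods yet")
    return {k: v for k, v in config.items() if k != "sessionRetentionHold"}
```

Keeping the steps separate means the hold is not removed while a device still has a shorter period, which could expose its idle sessions to deletion.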
