Beta · Oct 26, 2026

Claude Tag analytics show which skills get used

A new Skills view shows how often Claude runs each attached skill in Slack channels, so you can see which skills are earning their place in your spend.

Surface: Slack
Department: IT and admins
Account type: Team, Enterprise
[Image: Claude Tag analytics Skills view, showing the Skill health table with runs and Active, Rarely used, Unused]

Claude Tag analytics now show how often Claude runs each skill attached in your Slack channels and which skills go unused. Use and spend sit side by side, so you can see which skills are earning their place in your spend and remove the ones that aren't.

You'll find the Skills view in Analytics, or through the Usage links in admin settings. Anyone who can view your organization's Analytics dashboard can open it, and it refreshes once a day.
