Beta · Dec 11, 2026

Tags on chats and sessions are now in beta

Claude Enterprise users can now tag a chat, Claude Code session, or Cowork task with a cost code, in beta.

[Image: Claude's message box with its + menu open on Tags, and a Cost code list with CC-1042 highlighted]

You can now tag a chat, a Claude Code session, or a Cowork task with a cost code such as CC-1042, and admins can see the spend for that work by tag.

To add a tag, choose + > Tags in the message box or type /tags, then pick a value. Until now, only projects could take tags.

The beta is available to eligible organizations on Claude Enterprise.

Tagging chats and sessions is off by default. To turn it on, an Owner opens a tag in Organization settings > Organization > Tags and sets Chats and sessions to Optional. Admins can then find the results on the Spend by tag page.
