Aug 27, 2026

10,000 free or discounted Claude seats for scientists

The new Claude Team plan for scientists gives verified labs free Standard seats and $15-per-month Premium seats for one year.

Product: Claude
Account type: Team

If you run a lab, you can now give your whole team access to Claude through a new plan for scientists. We're opening 10,000 seats for one year: Standard seats are free, and Premium seats, which come with 5x usage limits, cost $15 per month.

To qualify, you must be a principal investigator or equivalent at an academic or nonprofit research institution. Once you're verified, you can add the researchers in your lab.
