Jul 16, 2026

Team plans start at two seats

You can now buy a new Team plan with as few as two seats, down from five, so a small team can get a business plan.

Product: Claude
Account type: Team
[Image: Team checkout saying Team plans have a minimum of 2 seats, with 2 Standard seats ordered]

New Team plans now have a two-seat minimum, so a small team can sign up without paying for five seats. The new minimum applies when you buy a Team plan on claude.ai, in the locations where the Team plan is available.

To start, go to claude.ai/upgrade from a Free, Pro, or Max account that uses your work email. Alternatively, sign up at claude.ai/login with your work email and choose the Team plan.
