Dec 21, 2026

Thinking summaries no longer stream on Claude Opus 5.6 and Claude Sonnet 5.6

On Claude Opus 5.6 and Claude Sonnet 5.6, each summary of Claude's thinking now arrives all at once.

Department: Engineering
Account type: API
[Image: Streaming Messages API call, with a comment that each thinking summary arrives all at once]

Thinking summaries are no longer streamed on Claude Opus 5.6 and Claude Sonnet 5.6. Each summary now arrives in full when its thinking block finishes. Response text still streams.
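
Here's a minimal sketch of one way to handle this, assuming summaries still come through the Messages API's usual streaming events (`content_block_start`, `content_block_delta` with `thinking_delta` or `text_delta`, and `content_block_stop`). The exact event sequence on these models is an assumption, and `render_stream` and the sample events are hypothetical.

```python
def render_stream(events):
    """Hypothetical helper: yield (kind, text) pairs in display order."""
    pending = {}  # block index -> thinking text collected so far
    for event in events:
        kind = event["type"]
        if kind == "content_block_start":
            block = event["content_block"]
            if block["type"] == "thinking":
                pending[event["index"]] = [block.get("thinking", "")]
        elif kind == "content_block_delta":
            delta = event["delta"]
            if delta["type"] == "thinking_delta":
                # Assumption: the summary text arrives in thinking_delta events.
                pending.setdefault(event["index"], []).append(delta["thinking"])
            elif delta["type"] == "text_delta":
                # Response text still streams, so pass each piece on right away.
                yield ("text", delta["text"])
        elif kind == "content_block_stop" and event["index"] in pending:
            # The thinking block finished: emit its whole summary once.
            summary = "".join(pending.pop(event["index"]))
            if summary:
                yield ("thinking", summary)


# Made-up events for illustration, not captured API output.
sample_events = [
    {"type": "content_block_start", "index": 0,
     "content_block": {"type": "thinking", "thinking": ""}},
    {"type": "content_block_delta", "index": 0,
     "delta": {"type": "thinking_delta", "thinking": "Add the two numbers."}},
    {"type": "content_block_stop", "index": 0},
    {"type": "content_block_start", "index": 1,
     "content_block": {"type": "text", "text": ""}},
    {"type": "content_block_delta", "index": 1,
     "delta": {"type": "text_delta", "text": "The answer "}},
    {"type": "content_block_delta", "index": 1,
     "delta": {"type": "text_delta", "text": "is 4."}},
    {"type": "content_block_stop", "index": 1},
]

for kind, text in render_stream(sample_events):
    print(f"{kind}: {text}")
```

Because it buffers until the block stops, the same handler works whether a summary arrives in one piece or several.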

If your app streams thinking summaries to show progress, you can display a streamed token count (beta) instead. Earlier models aren't affected.

Earlier updates

Dec 19, 2026

Also shipped this week: December 14–18

Developers can now use the keyboard to select text and open links in Claude Code's fullscreen mode, and they can bring back older messages in VS Code. Admins can set up company sign-in for Claude Code through their LLM gateway.

Dec 18, 2026