See how many output tokens went to thinking

Messages API responses now report thinking tokens as a separate count within the output tokens you are billed for.

Department: Engineering
Account type: API

Messages API responses include usage.output_tokens_details.thinking_tokens, which tells you how many of the billed output tokens were thinking tokens. Use it to see what thinking costs on real traffic and tune your budget accordingly.
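
Here is a minimal sketch of how you might measure that share across a batch of responses you have already parsed from JSON. It assumes the billed total is in usage.output_tokens and counts a missing breakdown as zero. The thinking_share helper is hypothetical, and the sample numbers are made up.

```python
def thinking_share(responses):
    """Hypothetical helper: return (thinking, output, share) summed over responses."""
    thinking = 0
    output = 0
    for response in responses:
        usage = response["usage"]
        # Assumption: usage.output_tokens holds the billed output total.
        output += usage["output_tokens"]
        # Assumption: a missing breakdown is counted as zero thinking tokens.
        details = usage.get("output_tokens_details") or {}
        thinking += details.get("thinking_tokens", 0)
    # Avoid dividing by zero when the batch is empty.
    share = thinking / output if output else 0.0
    return thinking, output, share


# Made-up usage values, trimmed to the fields this sketch reads.
sample_responses = [
    {"usage": {"output_tokens": 1000, "output_tokens_details": {"thinking_tokens": 600}}},
    {"usage": {"output_tokens": 500, "output_tokens_details": {"thinking_tokens": 150}}},
]

thinking, output, share = thinking_share(sample_responses)
print(f"{thinking} of {output} output tokens were thinking ({share:.0%})")
# prints "750 of 1500 output tokens were thinking (50%)"
```

Summing tokens before dividing weights each response by its size, so a few short responses don't skew the result the way an average of per-response percentages would.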

When you stream, the breakdown arrives only on the final message_delta event.
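
One way to handle this, sketched over stream events already parsed into dictionaries, is to keep the usage from the most recent message_delta and read it once the stream ends. It assumes each event has a type field and that message_delta carries usage at the top level. The final_thinking_tokens helper is hypothetical, and the sample events are trimmed and made up.

```python
def final_thinking_tokens(events):
    """Hypothetical helper: return thinking tokens from the last message_delta, or None."""
    last_usage = None
    for event in events:
        # Assumption: events have a "type" field, and message_delta has top-level "usage".
        if event.get("type") == "message_delta":
            last_usage = event.get("usage")  # later deltas overwrite earlier ones
    details = (last_usage or {}).get("output_tokens_details") or {}
    # None means the breakdown never arrived, which is different from zero.
    return details.get("thinking_tokens")


# Made-up events, trimmed to the fields this sketch reads.
sample_events = [
    {"type": "message_start"},
    {"type": "content_block_delta"},
    {
        "type": "message_delta",
        "usage": {"output_tokens": 800, "output_tokens_details": {"thinking_tokens": 320}},
    },
    {"type": "message_stop"},
]

print(final_thinking_tokens(sample_events))  # prints 320
```

If a stream is cut off before the final message_delta, the helper returns None, so you can leave that request out of your totals instead of counting it as zero thinking.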
