Beta · Sep 22, 2026

Change a tool's definition mid-conversation and keep your cache

A mid-conversation system message can now carry a tool's full definition.

Department: Engineering
Account type: API

You can now add a tool, change its schema, or move a server tool to a newer version partway through a conversation without invalidating the prompt cache.

A tool_addition block in a mid-conversation system message can carry the tool's full definition. The change arrives as a new message instead of an edit to earlier content, so a long-running agent keeps the savings on everything already cached.
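
Here is a minimal sketch of why appending a definition preserves the cache while editing the top-level tool list does not. The tool_addition block's "tool" key holds a tool_definition object with the full tool under "definition", and the mid-conversation system message is appended at the end of the history. The helper functions and the two example tools are hypothetical, and shared_prefix is a toy model of prefix matching (tools, then system, then messages), not the API's cache logic.

```python
import copy
import json


def add_tool_inline(request, tool):
    """Hypothetical helper: copy the request and append a system message."""
    updated = copy.deepcopy(request)
    updated["messages"].append({
        "role": "system",
        # The full definition is wrapped in a tool_definition object.
        "content": [{
            "type": "tool_addition",
            "tool": {"type": "tool_definition", "definition": tool},
        }],
    })
    return updated


def shared_prefix(before, after):
    """Toy model: count the leading segments two requests have in common."""
    def segments(request):
        parts = [request["tools"], request["system"], *request["messages"]]
        return [json.dumps(part, sort_keys=True) for part in parts]

    count = 0
    for old, new in zip(segments(before), segments(after)):
        if old != new:
            break  # everything from the first difference onward is a miss
        count += 1
    return count


def order_tool(name, description):
    """Hypothetical tool definition that takes a single order_id."""
    return {
        "name": name,
        "description": description,
        "input_schema": {
            "type": "object",
            "properties": {"order_id": {"type": "string"}},
            "required": ["order_id"],
        },
    }


# Five segments: tools, system, and three messages.
request = {
    "tools": [order_tool("lookup_order", "Look up an order.")],
    "system": "You are a support agent.",
    "messages": [
        {"role": "user", "content": "Where is order A1?"},
        {"role": "assistant", "content": "Let me check on that."},
        {"role": "user", "content": "Actually, please refund it."},
    ],
}
refund = order_tool("refund_order", "Refund an order.")

# Option 1: edit the top-level list, which changes the very first segment.
edited = {**request, "tools": request["tools"] + [refund]}
# Option 2: append the definition, leaving earlier segments untouched.
inline = add_tool_inline(request, refund)

print(shared_prefix(request, edited))  # 0
print(shared_prefix(request, inline))  # 5
```

In this model, editing the tool list shares nothing with the earlier request, while the inline addition keeps all five original segments intact.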

It's in beta on the Claude API with the inline-tools-2026-09-15 header. If you also send the MCP connector's mcp-client-2026-09-15 header, the definition can be an MCP toolset.
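
A small sketch of opting in over raw HTTP. The two beta names come from this update. They are sent the usual way, as a comma-separated anthropic-beta header alongside the x-api-key and anthropic-version headers. The build_headers helper and its parameters are hypothetical.

```python
def build_headers(api_key, use_mcp_toolset=False):
    """Hypothetical helper: request headers with the inline tools beta enabled."""
    betas = ["inline-tools-2026-09-15"]
    if use_mcp_toolset:
        # Needed in addition when the definition is an MCP toolset.
        betas.append("mcp-client-2026-09-15")
    return {
        "x-api-key": api_key,
        "anthropic-version": "2026-10-21",
        "content-type": "application/json",
        # Multiple betas go in one comma-separated header value.
        "anthropic-beta": ",".join(betas),
    }


headers = build_headers("YOUR_API_KEY", use_mcp_toolset=True)
print(headers["anthropic-beta"])  # inline-tools-2026-09-15,mcp-client-2026-09-15
```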
