Beta · Jun 25, 2026

Admins can now require a verified device for Remote Control in Claude Code

Team and Enterprise admins can now require members to verify a device before they view or steer local Claude Code sessions remotely.

Account type: Team, Enterprise
[Image: the Remote sessions row in Organization settings, with Require trusted devices switched on for Code]

Admins on Team and Enterprise plans can now require a verified device for Remote Control in Claude Code. The feature is in beta. To enable it, an Owner turns on Require trusted devices in Organization settings > Capabilities > Remote sessions.

With Trusted Devices on, members have to verify their device before they can view or steer local Claude Code sessions remotely.

Once your organization requires trusted devices, any member who has the DISABLE_TELEMETRY or DO_NOT_TRACK environment variable set will need to unset it to use Remote Control.
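
A member who wants to check for these variables could use something like the sketch below. Both are environment variables. The names BLOCKING_VARS and find_blocking_vars are hypothetical and are not part of Claude Code.

```python
import os
from collections.abc import Mapping

# Hypothetical constant holding the two variable names from this update.
BLOCKING_VARS = ("DISABLE_TELEMETRY", "DO_NOT_TRACK")


def find_blocking_vars(env: Mapping[str, str]) -> list[str]:
    """Hypothetical helper: list which of BLOCKING_VARS appear in env."""
    return [name for name in BLOCKING_VARS if name in env]


if __name__ == "__main__":
    found = find_blocking_vars(os.environ)
    if found:
        # A script can't change its parent shell's environment, so print
        # the POSIX shell command for the member to run instead.
        print("unset " + " ".join(found))
    else:
        print("Neither variable is set in this environment.")
```

Running unset only affects the current shell session. If a variable is exported from a shell profile, it will come back in new sessions until it is removed there too.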
