Oct 30, 2026

The Max 20x plan is now called Ultra

Max 20x moves to Ultra automatically with no price change. The Max plan includes five times Pro's usage.

Product: Claude
[Image: Plan picker with Ultra selected beside Max, each with its Pro usage line]

If you're on Max 20x, you move to Ultra automatically, with no price change.

Ultra costs $200 a month on the web, includes 10 times the Pro plan's weekly usage, and has no five-hour limit for verified accounts. If your account isn't verified yet, a temporary limit applies. Additional usage limits may apply.

The Max plan costs $100 a month and includes five times Pro's usage, both every five hours and every week. Ultra and Max both include Claude Code, priority access to new models and features, and monthly API credits.
