Unified Claude on by default on third-party clouds

Unified Claude, which combines chat and Claude Cowork, is now on by default in current versions of Claude Desktop used through Amazon Bedrock, Google Cloud, and Microsoft Foundry.

Product: Claude
Surface: Desktop
Department: IT and admins
Account type: API

Unified Claude is now generally available and on by default in current versions of Claude Desktop for organizations that use Amazon Bedrock, Google Cloud, or Microsoft Foundry. You type into one message box without first picking chat or Claude Cowork.

On a device that can run Cowork, your message starts a Cowork session that follows your Cowork settings. On other devices, it starts a chat. Earlier chats and Cowork tasks stay in the sidebar.

For admins: an unset desktopHome setting is now treated as standard, which turns unified Claude on. If your configuration had chat on and Cowork off, your users now get Cowork too.
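
If you manage several configurations, a minimal sketch like this one can flag those whose users may gain Cowork. It assumes the change applies when desktopHome is unset or standard. The Deployment record, its fields, and the gains_cowork function are hypothetical names for your own inventory, not Claude Desktop settings.

```python
from dataclasses import dataclass
from typing import Optional


@dataclass
class Deployment:
    """Hypothetical inventory record; not a Claude Desktop schema."""
    name: str
    desktop_home: Optional[str]  # value of desktopHome, None if unset
    chat_was_on: bool            # hypothetical: chat state before the change
    cowork_was_on: bool          # hypothetical: Cowork state before the change


def gains_cowork(deployment: Deployment) -> bool:
    """Return True if a chat-only deployment likely gets Cowork now."""
    # An unset desktopHome is treated as "standard".
    # Assumption: the change applies only when the effective value is "standard".
    unified_on = deployment.desktop_home in (None, "standard")
    return unified_on and deployment.chat_was_on and not deployment.cowork_was_on


# Illustrative inventory with made-up names.
fleet = [
    Deployment("chat-only", None, chat_was_on=True, cowork_was_on=False),
    Deployment("both-on", None, chat_was_on=True, cowork_was_on=True),
    Deployment("turned-off", "off", chat_was_on=True, cowork_was_on=False),
]
affected = [d.name for d in fleet if gains_cowork(d)]
print(affected)  # ['chat-only']
```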

You can control unified Claude with the Unified Claude switch in the Enterprise Admin Console, or by setting desktopHome through mobile device management (MDM) or a bootstrap server. Setting desktopHome to off turns off both chat and Cowork and leaves Claude Code available.
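
The way desktopHome and device support combine can be sketched as a small function. This is a rough model of the behavior described in this update, not Claude Desktop's implementation. The function name, its parameters, and its return values are hypothetical, and it covers the unset, standard, off, and unrecognized-value cases.

```python
from typing import Optional


def new_message_starts(
    desktop_home: Optional[str], device_can_run_cowork: bool
) -> Optional[str]:
    """Hypothetical model: what a new message starts, or None if nothing."""
    # An unset desktopHome is treated as "standard".
    value = "standard" if desktop_home is None else desktop_home

    if value == "off":
        # Chat and Cowork are both off; Claude Code stays available.
        return None
    if value == "standard":
        # Unified Claude: Cowork where the device supports it, otherwise chat.
        return "cowork" if device_can_run_cowork else "chat"

    # A non-empty value the app does not recognize, such as "Standard", is read as "off".
    return None


print(new_message_starts(None, True))         # cowork
print(new_message_starts("standard", False))  # chat
print(new_message_starts("off", True))        # None
```

Leaving desktopHome unset gives the same result as setting it to standard.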

If you set chatSessionRetentionDays, set coworkSessionRetentionDays too.
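
A quick check can catch a configuration that sets one retention key but misses the other. This is a minimal sketch, assuming your settings are available as a flat JSON object with these keys at the top level; your MDM or bootstrap format may differ. The missing_cowork_retention function and the 30-day value are hypothetical.

```python
import json


def missing_cowork_retention(config_text: str) -> bool:
    """Hypothetical check: True if only the chat retention key is set."""
    # Assumption: settings are a flat JSON object keyed by setting name.
    config = json.loads(config_text)
    return (
        "chatSessionRetentionDays" in config
        and "coworkSessionRetentionDays" not in config
    )


# The value 30 is illustrative, not a recommended or default retention period.
chat_only = '{"chatSessionRetentionDays": 30}'
both = '{"chatSessionRetentionDays": 30, "coworkSessionRetentionDays": 30}'

print(missing_cowork_retention(chat_only))  # True
print(missing_cowork_retention(both))       # False
```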
