Beta · Oct 8, 2026

Unified Claude is now available in beta

Admins on Team and Enterprise plans can now opt in to the public beta of unified Claude, one place for chat and Cowork.

Product: Claude
Department: IT and admins
Account type: Team, Enterprise

Unified Claude brings chat and Cowork together in one place to work, so members no longer have to choose between them before they start. The beta is available on web, desktop, and mobile for Team and Enterprise organizations.

Every conversation starts as a chat, and when a task needs to run code or work with files, Claude continues the same conversation in an Anthropic-managed cloud environment.

Unified Claude is off by default. An Owner or Primary Owner can enable it for the whole organization by turning on "Chat and Cowork unified (beta)" in Organization settings > Capabilities. On Enterprise plans, access can also be set for custom roles in Organization settings > Roles.

The beta isn't yet available to organizations that use a HIPAA configuration, customer-managed encryption keys (CMEK), or zero data retention (ZDR).
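
For admins checking whether their organization can opt in, the availability rules above can be restated as a minimal sketch. It is an illustration only, not a Claude API: the `Organization` class, its fields, both functions, and the exception types are hypothetical names introduced here.

```python
from dataclasses import dataclass, replace

ELIGIBLE_PLANS = {"Team", "Enterprise"}
ROLES_THAT_CAN_ENABLE = {"Owner", "Primary Owner"}


@dataclass(frozen=True)
class Organization:
    """Hypothetical model of the settings that affect the beta (not a real API)."""

    plan: str
    hipaa: bool = False
    cmek: bool = False  # customer-managed encryption keys
    zdr: bool = False  # zero data retention
    unified_enabled: bool = False  # unified Claude is off by default


def is_eligible(org: Organization) -> bool:
    """Hypothetical helper: Team or Enterprise plan, with no HIPAA, CMEK, or ZDR."""
    excluded = org.hipaa or org.cmek or org.zdr
    return org.plan in ELIGIBLE_PLANS and not excluded


def turn_on_beta(org: Organization, role: str) -> Organization:
    """Hypothetical helper: return a copy of org with the org-wide setting on."""
    # Assumption: the exception types below are illustrative choices.
    if role not in ROLES_THAT_CAN_ENABLE:
        raise PermissionError("An Owner or Primary Owner must turn on the beta")
    if not is_eligible(org):
        raise ValueError("The beta isn't available to this organization")
    return replace(org, unified_enabled=True)
```

The sketch covers only the organization-wide setting. It leaves out access for custom roles on Enterprise plans, which is configured separately in Organization settings > Roles.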
