Unified Claude is now generally available

Unified Claude, one experience for chat and Cowork, is now generally available for Claude Enterprise organizations after a public beta.

Product: Claude
Department: IT and admins
Account type: Enterprise

[Image: Organization settings Capabilities page with Chat and Cowork unified on by default]

Unified Claude, one experience for chat and Cowork, is now generally available for Claude Enterprise organizations on web, desktop, and mobile.

With Unified Claude on, members don't have to choose between chat and Cowork before starting a task. Every conversation starts as a chat, and when a task needs code or files, Claude continues it in an Anthropic-managed cloud sandbox.

New Enterprise organizations have Unified Claude on by default. Existing organizations get it on by default on November 16, unless an admin opts out for now by selecting "Keep disabled". An Owner or Primary Owner can turn it on sooner in Organization settings > Capabilities.

Organizations with zero data retention for Claude Code, HIPAA, or customer-managed keys stay on their current setup.
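
For admins working out which rule applies to them, the rollout rules above can be sketched as a small decision function. This is only a minimal illustration, not an Anthropic API: the Org class, its fields, and unified_claude_state are hypothetical names. It also assumes the year is 2026 (the announcement says only November 16) and that the zero data retention, HIPAA, and customer-managed key cases take precedence over every other rule.

```python
from dataclasses import dataclass
from datetime import date
from typing import Optional

# Assumption: the year is 2026; the announcement gives only November 16.
DEFAULT_ON_DATE = date(2026, 11, 16)


@dataclass
class Org:
    """Hypothetical summary of an Enterprise organization's settings."""
    is_new: bool = False
    zdr_claude_code: bool = False  # zero data retention for Claude Code
    hipaa: bool = False
    customer_managed_keys: bool = False
    # Hypothetical values: None (no action), "enabled", or "keep_disabled".
    admin_choice: Optional[str] = None


def unified_claude_state(org: Org, today: date) -> str:
    """Return "on", "off", or "unchanged" (hypothetical labels)."""
    # Assumption: these cases override every other rule.
    if org.zdr_claude_code or org.hipaa or org.customer_managed_keys:
        return "unchanged"
    # New organizations have it on by default.
    if org.is_new:
        return "on"
    # An Owner or Primary Owner turned it on ahead of the default date.
    if org.admin_choice == "enabled":
        return "on"
    # An admin opted out for now with "Keep disabled".
    if org.admin_choice == "keep_disabled":
        return "off"
    # With no admin action, existing organizations switch on at the default date.
    return "on" if today >= DEFAULT_ON_DATE else "off"
```

Under these assumptions, an existing organization that takes no action is "off" on November 15 and "on" from November 16.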
