Unified Claude default-on for Enterprise

Unified Claude, which brings chat and Claude Cowork together, is now on by default for eligible existing Claude Enterprise organizations.

Product: Claude
Department: IT and admins
Account type: Enterprise

Unified Claude, generally available since October 23, is now on by default for eligible existing Enterprise organizations whose admins haven't already turned it on or off. On web, desktop, and mobile, members no longer choose between chat and Claude Cowork.

Organizations with HIPAA, customer-managed encryption keys, or zero data retention for Claude Code keep their current experience. Custom roles that have unified Claude turned off also don't get it today.

Admins can turn unified Claude off for the whole organization or for a specific role.
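
The conditions above can be summarized as a minimal sketch of when the new default applies. The `Org` type, its fields, and `default_on_applies` are hypothetical names used only for illustration, not a Claude API or admin setting, and the sketch treats eligibility as a single given flag.

```python
from dataclasses import dataclass
from typing import Optional


@dataclass
class Org:
    """Hypothetical model of an organization; all field names are assumptions."""
    eligible_existing_enterprise: bool
    admin_setting: Optional[bool] = None  # None: admins haven't turned it on or off
    hipaa: bool = False
    customer_managed_keys: bool = False
    zero_retention_claude_code: bool = False


def default_on_applies(org: Org, role_turned_off: bool = False) -> bool:
    """Hypothetical check: does the default-on change reach a member in this role?"""
    if not org.eligible_existing_enterprise:
        return False
    # An explicit admin choice (on or off) means the default is not used.
    if org.admin_setting is not None:
        return False
    # These organizations keep their current experience.
    if org.hipaa or org.customer_managed_keys or org.zero_retention_claude_code:
        return False
    # Custom roles with unified Claude turned off don't get it today.
    return not role_turned_off
```

A `False` result here means only that the default-on change doesn't apply. For example, an organization whose admins already turned unified Claude on returns `False` because its setting came from the admins, not from the default.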
