Unified Claude is now available on Team plans

Unified Claude, which brings chat and Claude Cowork together in one conversation, is now generally available on Team plans.

Product: Claude
Account type: Team

Unified Claude is now generally available on Team plans. Once it's turned on, members start conversations as a chat and no longer have to choose between chat and Claude Cowork.

When a task needs to run code or work with files, Claude continues the same conversation in the cloud and returns the finished work, so a task started on the web can be picked up on desktop or mobile.

Admins can turn on "Chat and Cowork unified" in Organization settings > Capabilities. The setting turns on by default on December 1, 2026, unless an admin selects "Keep disabled" before then.
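
To see how an admin's choice interacts with the December 1 default, here is a minimal sketch of the rule. The function and parameter names are hypothetical and not part of any Claude API.

```python
from datetime import date
from typing import Optional

# The date the setting turns on by default, per the announcement.
DEFAULT_ON_DATE = date(2026, 12, 1)


def unified_enabled(today: date, admin_choice: Optional[str]) -> bool:
    """Hypothetical helper: is "Chat and Cowork unified" on for this organization?

    admin_choice is "turn_on", "keep_disabled" (an admin selected "Keep disabled"
    before DEFAULT_ON_DATE), or None if no admin has acted.
    """
    # An admin turned the setting on.
    if admin_choice == "turn_on":
        return True
    # Opting out before the deadline blocks the automatic switch.
    if admin_choice == "keep_disabled":
        return False
    # No admin action: off until the default date, on from that date onward.
    return today >= DEFAULT_ON_DATE


print(unified_enabled(date(2026, 11, 30), None))            # False
print(unified_enabled(date(2026, 12, 1), None))             # True
print(unified_enabled(date(2026, 12, 1), "keep_disabled"))  # False
```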

Tasks that run code or work with files can use more of a member's seat allowance than a quick chat. If your organization has turned on usage credits, work beyond that allowance is billed at standard rates, up to any organization-wide spend limit you set in Organization settings > Usage. Per-member limits are also available for some organizations.
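
As a rough illustration of how the seat allowance, usage credits, and spend limit fit together, here is a minimal sketch of the arithmetic. The function and all numbers are hypothetical rather than actual pricing or billing logic, and per-member limits are left out.

```python
from typing import Optional


def overage_charge_cents(
    overage_cents: int,
    credits_enabled: bool,
    org_spent_cents: int = 0,
    org_limit_cents: Optional[int] = None,
) -> int:
    """Hypothetical helper: billable cents for one member's work beyond the allowance.

    overage_cents is the cost of that work at standard rates.
    """
    # Work beyond the allowance is billed when usage credits are turned on.
    if not credits_enabled:
        return 0

    # No organization-wide limit set: bill the full overage.
    if org_limit_cents is None:
        return overage_cents

    # Otherwise, cap the charge at whatever remains under the limit.
    remaining = max(0, org_limit_cents - org_spent_cents)
    return min(overage_cents, remaining)


# Made-up numbers: 150 cents of work beyond the allowance.
print(overage_charge_cents(150, True))             # 150
print(overage_charge_cents(150, True, 900, 1000))  # 100
print(overage_charge_cents(150, False))            # 0
```

In the second call, only 100 cents remain under the organization's limit, so the 150-cent overage is capped at that amount.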
