Claude Enterprise adds US-only inference

Claude Enterprise organizations on usage-based plans can now keep inference in the US with a self-serve setting.

Account type: Enterprise
[Screenshot: Admin Data and privacy settings with the US-only inference switch turned on]

US-only inference is now generally available, and Claude Enterprise organizations on usage-based plans can turn it on themselves.

With the setting on, inference runs on US servers across every Claude app. The setting doesn't control where data is stored or where connectors process it, and it doesn't apply to the Claude API. While it's on, usage on Claude Opus 4.6, Claude Sonnet 4.6, and later models is billed at 1.1x standard API rates.
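
To get a feel for what the 1.1x rate could mean for a bill, here is a minimal sketch. The 1.1 multiplier, the model cutoff, and the Claude API exclusion are stated above. The function name, its parameters, and the token counts are hypothetical placeholders, not a real API. The per-million-token rates are the standard prices for Claude Opus 5.6. Earlier models are billed at the standard rate, and the setting doesn't apply to direct Claude API usage.

```python
from decimal import Decimal

# Stated rate: covered usage is billed at 1.1x standard API rates.
US_ONLY_MULTIPLIER = Decimal("1.1")
TOKENS_PER_MILLION = Decimal(1_000_000)


# Hypothetical helper for illustration only; not part of any Claude SDK.
def estimate_cost(
    input_tokens: int,
    output_tokens: int,
    input_rate: Decimal,   # standard rate per million input tokens
    output_rate: Decimal,  # standard rate per million output tokens
    us_only_on: bool,      # the organization setting is turned on
    covered_model: bool,   # Opus 4.6, Sonnet 4.6, or a later model
    via_api: bool = False, # usage goes through the Claude API, not an app
) -> Decimal:
    # Cost at standard rates: tokens times the per-million rate.
    standard = (
        input_tokens * input_rate + output_tokens * output_rate
    ) / TOKENS_PER_MILLION

    # Earlier models keep standard rates; the setting doesn't apply to the Claude API.
    if us_only_on and covered_model and not via_api:
        return standard * US_ONLY_MULTIPLIER
    return standard


# Claude Opus 5.6 standard rates: $4 input and $20 output per million.
IN_RATE, OUT_RATE = Decimal("4"), Decimal("20")

off = estimate_cost(2_000_000, 500_000, IN_RATE, OUT_RATE, False, True)
on = estimate_cost(2_000_000, 500_000, IN_RATE, OUT_RATE, True, True)
print(f"off: ${off:.2f}, on: ${on:.2f}")  # off: $18.00, on: $19.80
```

In this example, the setting adds 10% to covered usage, so $18.00 at standard rates becomes $19.80. Contract terms can change the actual figure.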

US-only inference is off by default. To turn it on, go to Organization settings > Data and privacy > US-only inference. If your contract includes US-only terms or you previously opted out of global routing, contact your account team to confirm your settings and pricing before making changes.
