Beta · Oct 29, 2026

The Usage and Cost Analytics API is now available in beta

The new beta API reports token usage and cost for Claude Console and Claude Enterprise through the same endpoints. The older reports are now legacy.

Account type: Enterprise, API
[Image: Python code card calling the beta Usage and Cost Analytics API for usage and cost by model]

The Usage and Cost Analytics API is now available in beta, reporting token usage and cost for Claude Console and Claude Enterprise organizations through the same endpoints.

Filter and group results by model, workspace, API key (Console only), or the user or service account behind each request. Results can also be split into daily, hourly, or per-minute buckets.
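
To show how filtering, grouping, and time buckets combine, here is a minimal local sketch. It does not call the API: the records, field names, bucket names, and the summarize helper are all hypothetical and do not reflect the API's actual schema or parameters.

```python
from collections import defaultdict
from datetime import datetime, timezone


def at(hour, minute):
    """Build a UTC timestamp on a fixed sample day."""
    return datetime(2026, 10, 28, hour, minute, tzinfo=timezone.utc)


# Hypothetical per-request records; field names and values are made up.
RECORDS = [
    {"ts": at(9, 5), "model": "model-a", "workspace": "ws-1", "tokens": 100},
    {"ts": at(9, 40), "model": "model-a", "workspace": "ws-1", "tokens": 50},
    {"ts": at(10, 15), "model": "model-b", "workspace": "ws-1", "tokens": 70},
    {"ts": at(10, 20), "model": "model-a", "workspace": "ws-2", "tokens": 30},
]

# Fields to zero out to find the start of each bucket (hypothetical names).
TRUNCATE = {
    "minute": {"second": 0, "microsecond": 0},
    "hour": {"minute": 0, "second": 0, "microsecond": 0},
    "day": {"hour": 0, "minute": 0, "second": 0, "microsecond": 0},
}


def summarize(records, bucket, group_by, filters=None):
    """Hypothetical helper: sum tokens per (bucket start, *group values)."""
    totals = defaultdict(int)
    for record in records:
        # Skip records that fail any equality filter.
        if any(record[f] != v for f, v in (filters or {}).items()):
            continue
        start = record["ts"].replace(**TRUNCATE[bucket])
        key = (start.isoformat(), *(record[f] for f in group_by))
        totals[key] += record["tokens"]
    return dict(totals)


# Hourly token totals by model, restricted to one workspace.
hourly = summarize(RECORDS, "hour", ["model"], {"workspace": "ws-1"})
for key, tokens in sorted(hourly.items()):
    print(key, tokens)
# ('2026-10-28T09:00:00+00:00', 'model-a') 150
# ('2026-10-28T10:00:00+00:00', 'model-b') 70
```

In this sketch, filters decide which requests are counted, while the grouping fields and bucket size decide how many rows come back.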

Requests need the analytics-usage-cost-2026-08-24 header. Data typically refreshes within 4 hours but can take up to 24 hours. The Usage and Cost API and the usage and cost report endpoints of the Claude Enterprise Analytics API are now legacy. They all remain supported, and the docs show how to migrate.
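
The header requirement and the 24-hour refresh ceiling can be sketched together as follows. The code builds a request to the usage endpoint without sending it. The identifier is passed as the value of the anthropic-beta header, and the API key goes in the x-api-key header. Both helpers are the example's own.

```python
from datetime import datetime, timedelta, timezone
from urllib.parse import urlencode
from urllib.request import Request

# Both values come from the announcement.
BETA_ID = "analytics-usage-cost-2026-08-24"
MAX_REFRESH_DELAY = timedelta(hours=24)

# The usage endpoint.
ENDPOINT = "https://api.anthropic.com/v1/organizations/analytics/usage"


def settled_window(now, days):
    """Hypothetical helper: last `days` whole days older than the refresh delay."""
    cutoff = now - MAX_REFRESH_DELAY
    # Round down to midnight so the window contains only complete days.
    end = cutoff.replace(hour=0, minute=0, second=0, microsecond=0)
    return end - timedelta(days=days), end


def build_request(api_key, start, end):
    """Hypothetical helper: build, but do not send, a GET request."""
    query = urlencode(
        {
            "starting_at": start.strftime("%Y-%m-%dT%H:%M:%SZ"),
            "ending_at": end.strftime("%Y-%m-%dT%H:%M:%SZ"),
            "group_by[]": "model",
        }
    )
    # These headers carry the API key, the API version and the beta identifier.
    headers = {
        "x-api-key": api_key,
        "anthropic-version": "2026-10-21",
        "anthropic-beta": BETA_ID,
    }
    return Request(f"{ENDPOINT}?{query}", headers=headers)


now = datetime(2026, 10, 29, 12, 0, tzinfo=timezone.utc)
start, end = settled_window(now, days=7)
request = build_request("YOUR_API_KEY", start, end)
print(start.date(), end.date())  # 2026-10-21 2026-10-28
```

Ending the window at least 24 hours in the past gives up some freshness, but the totals are less likely to change when a report is rerun.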
