Beta · Dec 8, 2026

Cowork usage tags are now in beta on third-party clouds

In beta, admins running Claude Desktop on a third-party cloud can now see usage broken down by Cowork project tag, such as client.

Product: Claude
Surface: Desktop
Department: IT and admins

If your organization runs Claude Desktop on a third-party cloud, you can now break down usage by the tags people fill in on their Cowork projects, such as client. Usage tags are in beta.
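
To illustrate what a breakdown by tag means, here is a minimal sketch that totals usage per client. The record fields (project, tags, usage), the usage_by_tag helper, the "(untagged)" bucket, and the sample values are all hypothetical; your actual usage data may be shaped differently.

```python
from collections import defaultdict


def usage_by_tag(records, tag):
    """Hypothetical helper: sum usage for each value of the given tag."""
    totals = defaultdict(int)
    for record in records:
        # Assumption: records without this tag go into an "(untagged)" bucket.
        value = record.get("tags", {}).get(tag, "(untagged)")
        totals[value] += record["usage"]
    return dict(totals)


# Hypothetical records; field names and numbers are illustrative only.
records = [
    {"project": "project-1", "tags": {"client": "client-a"}, "usage": 120},
    {"project": "project-2", "tags": {"client": "client-b"}, "usage": 50},
    {"project": "project-3", "tags": {"client": "client-a"}, "usage": 80},
    {"project": "project-4", "tags": {}, "usage": 30},
]

print(usage_by_tag(records, "client"))
# {'client-a': 200, 'client-b': 50, '(untagged)': 30}
```

Keeping untagged usage in its own bucket means the per-tag totals still add up to overall usage.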

To start, define your tags with the usageTags key in your Claude Desktop configuration. Your telemetry collector then receives each project's tag values along with its usage. You can also give a tag a list of values to pick from, and require people to fill in a tag before they can create a project.
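
The two options, a list of values and a required tag, could behave roughly like the sketch here. Each tag in usageTags has a name and can have a list of values. The check_project_tags helper and its required argument are for illustration, not Claude Desktop's own validation logic.

```python
# The tag values below are sample data.
config = {
    "usageTags": [
        {"name": "client", "values": ["client-a", "client-b"]},
        {"name": "team"},  # no fixed list of values
    ]
}


def check_project_tags(definitions, tags, required=()):
    """Hypothetical helper: list the problems with a project's tag values."""
    problems = []
    for definition in definitions:
        name = definition["name"]
        value = tags.get(name)
        if not value:
            # A missing or empty value only matters when the tag is required.
            if name in required:
                problems.append(f"{name} is required")
        elif "values" in definition and value not in definition["values"]:
            # The tag has a fixed list and this value is not on it.
            problems.append(f"{value} is not an allowed value for {name}")
    return problems


print(check_project_tags(config["usageTags"], {"client": "client-a"}, required=["client"]))  # []
print(check_project_tags(config["usageTags"], {"team": "support"}, required=["client"]))  # ['client is required']
```

A fixed list keeps spelling variants of the same value from splitting your usage totals.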
