
You can now have a voice conversation with Claude in Claude Code on the web and on desktop. To start, select "Talk to Claude" in a session. Claude Code keeps the conversation going, doing what you ask and reporting back.
Voice works in cloud and local sessions, and it's in beta on Pro, Max, Ultra, and Team plans.

