Beta · Jul 23, 2026

Voice mode now runs on Claude Opus and Claude Sonnet and reaches your tools

Pick Claude Opus, Sonnet, or Haiku in voice mode, use connected tools like Gmail and Slack, and speak in more languages.

Product: Claude
[Image: Claude voice mode on a phone using Gmail, beside the Opus, Sonnet, and Haiku model picker]

Voice mode now runs on Claude Opus and Claude Sonnet as well as Claude Haiku, and you can switch models mid-conversation from the model picker. Voice mode starts on the model you last used in text chat.

Voice mode can also reach the tools you've connected, such as Gmail and Slack, and it speaks many more languages, including French, German, Hindi, Indonesian, Italian, Japanese, Korean, Portuguese, and Spanish.

The update is in beta for all chat users on mobile, desktop, and web. The Free plan includes Claude Haiku, one connected tool, and every available language. Paid plans add Claude Opus, Claude Sonnet, and access to all of your connected tools.
