Dec 7, 2026

New Look is now available in Claude Code for VS Code

The Claude Code extension for VS Code now has a redesigned chat panel and sessions list, on by default for new installs.

Surface: IDE
Department: Engineering

You can now switch the Claude Code extension in VS Code to New Look, a redesign of its chat panel and sessions list. To try it, open VS Code settings, check New Look (claudeCode.newLook) on the User tab, then reload the window.
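
If you prefer to edit settings as text, here is a minimal sketch of the equivalent entry in your user settings.json, which you can open with the Preferences: Open User Settings (JSON) command. It assumes claudeCode.newLook is stored as a boolean, which is how VS Code normally stores checkbox settings.

```jsonc
{
  // Assumption: the New Look checkbox maps to a boolean value.
  // true = checked (New Look on), false = unchecked (New Look off).
  "claudeCode.newLook": true
}
```

If the file already has other settings, add only the claudeCode.newLook line inside the existing braces, separated from its neighbors by a comma. Then run Developer: Reload Window from the Command Palette.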

New Look requires version 2.1.333 or later of the extension. It's on by default if the first version you installed in desktop VS Code was 2.1.339 or later.

Version 2.1.339 also adds New Look features, such as commands to jump between your sessions and between your earlier prompts. To turn New Look off, uncheck the same setting.
