Dec 13, 2026

Ask about your VS Code terminal

You can now ask Claude why a build failed in VS Code without copying the terminal output into your prompt.

Surface: IDE
Department: Engineering
[Image: Dark VS Code Claude panel on lavender, showing a build question, a terminal lookup row, and Claude's one-line fix]

In the VS Code extension, you can now ask Claude about the recent commands you ran in the integrated terminal, their output, and which files you have open in tabs. Ask "why did my build fail?" in the chat panel, with no need to copy the error into the prompt.

In Auto (the default), Plan, or Bypass permissions mode, Claude might look up your terminal commands or open tabs without asking. In Manual or Accept edits mode, it asks before a lookup.
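
As a quick way to see which modes guarantee a prompt, here is a minimal sketch of that split. The mode names come from this update; `Mode`, `ASKS_FIRST`, and `always_asks` are hypothetical names for illustration and are not part of the extension.

```python
# Illustrative model only: Mode, ASKS_FIRST, and always_asks are hypothetical
# names, not the extension's API.
from enum import Enum


class Mode(Enum):
    AUTO = "Auto"  # the default mode
    PLAN = "Plan"
    BYPASS_PERMISSIONS = "Bypass permissions"
    MANUAL = "Manual"
    ACCEPT_EDITS = "Accept edits"


# Modes in which Claude asks before a lookup.
ASKS_FIRST = {Mode.MANUAL, Mode.ACCEPT_EDITS}


def always_asks(mode: Mode = Mode.AUTO) -> bool:
    """Return True if this mode guarantees a prompt before a lookup."""
    return mode in ASKS_FIRST


# Print the behavior of each mode.
for mode in Mode:
    behavior = "asks first" if always_asks(mode) else "might not ask"
    print(f"{mode.value}: {behavior}")
```

A `False` result means a prompt is not guaranteed; it does not mean Claude never asks.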

With permission rules, you can have Claude ask for your approval before each lookup in any mode, or turn off access to your recent terminal commands, your open tabs, or both.
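
The way a rule and the current mode combine might be modeled as follows. This is a sketch, not real permission rule syntax: the keys `terminal_commands` and `open_tabs`, the values `ask` and `off`, and the function `lookup_outcome` are hypothetical.

```python
# Illustrative model only: the keys, rule values, and function name are
# hypothetical, not real permission rule syntax.
from typing import Dict


def lookup_outcome(lookup: str, rules: Dict[str, str], mode_asks_first: bool) -> str:
    """Combine a rule with the current mode's behavior."""
    rule = rules.get(lookup)  # None when no rule covers this lookup
    if rule == "off":
        return "blocked"
    if rule == "ask" or mode_asks_first:
        # An "ask" rule forces a prompt even in a mode that might skip it.
        return "asks first"
    return "might not ask"


# Approve each terminal lookup and turn off access to open tabs.
rules = {"terminal_commands": "ask", "open_tabs": "off"}

# In a mode such as Auto, a prompt is not guaranteed by the mode itself.
print(lookup_outcome("terminal_commands", rules, mode_asks_first=False))  # asks first
print(lookup_outcome("open_tabs", rules, mode_asks_first=False))  # blocked
```

Permission rules let you turn off access to terminal commands, open tabs, or both.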

This feature is not available in some setups, including those that use a third-party provider or have telemetry turned off.
