Dec 16, 2026

Web search turns on by default

On January 15, 2027, web search turns on for existing Enterprise organizations that haven't saved a setting for it.

Product: Claude
Department: IT and admins
Account type: Enterprise
Image: Capabilities settings with the Web search switch on under Data sources, on a sage green background

Web search is on by default for new Enterprise organizations. On January 15, 2027, it also turns on for existing Enterprise organizations that haven't saved a setting for it. On the same date, it is added to custom roles that can use chat.

Web search lets Claude search the web and read linked pages. Search results count toward usage. Organizations with HIPAA or customer-managed encryption keys (CMEK), and those on K-12 programs, aren't affected by this change.

To keep web search off, select Keep disabled in Organization settings > Capabilities before January 15, 2027. Learn more about web search.
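To check whether the change applies to an existing Enterprise organization, the conditions above can be read as a short rule. This is a minimal sketch, in which selecting Keep disabled before January 15 keeps web search off. The Org type, its fields, and the rollout_turns_on function are hypothetical names for illustration, not a Claude API.

```python
from dataclasses import dataclass
from datetime import date
from typing import Optional

ROLLOUT_DATE = date(2027, 1, 15)


@dataclass
class Org:
    """Hypothetical model of an existing Enterprise organization."""

    # None means no setting was saved. In this sketch, False stands for keeping web search off.
    saved_setting: Optional[bool] = None
    hipaa: bool = False
    cmek: bool = False
    k12: bool = False


def rollout_turns_on(org: Org, today: date) -> bool:
    """Hypothetical helper: True if the rollout has turned web search on by `today`."""
    # HIPAA, CMEK, and K-12 organizations are excluded from the change.
    if org.hipaa or org.cmek or org.k12:
        return False
    # Any saved setting, on or off, is left as it is.
    if org.saved_setting is not None:
        return False
    # With no saved setting, the default applies from the rollout date onward.
    return today >= ROLLOUT_DATE


print(rollout_turns_on(Org(), ROLLOUT_DATE))                     # True
print(rollout_turns_on(Org(saved_setting=False), ROLLOUT_DATE))  # False
```

In this sketch, False means the rollout leaves the organization unchanged, not that web search is off: an organization that already saved the setting as on also returns False.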
