Workbench is now Playground

Playground supports every Messages API parameter and includes templates for features like code execution and web search.

Department: Engineering
Account type: API
[Screenshot: Claude Console Playground page showing templates, with Playground selected under Build]

Workbench in the Claude Console is now called Playground. It supports every Messages API parameter, with templates for features like code execution and web search.
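
For a sense of what those parameters look like, here is a minimal sketch of a Messages API request body with web search turned on. The model ID is a placeholder, the prompts are made up, and the tool's version string is an assumption that may differ from what the Playground template uses.

```python
import json

request_body = {
    "model": "your-model-id",  # placeholder: use the model you pick in Playground
    "max_tokens": 1024,  # upper bound on the tokens the model may generate
    "system": "Answer briefly and cite your sources.",  # illustrative system prompt
    "messages": [
        {"role": "user", "content": "What is the latest stable Python release?"}
    ],
    "tools": [
        {
            # Assumption: check this version string against the template's request.
            "type": "web_search_20250305",
            "name": "web_search",
            "max_uses": 3,  # cap on searches for this request
        }
    ],
}

# Serialize the body to the JSON that would be sent to the API.
payload = json.dumps(request_body, indent=2)
print(payload)
```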

You can try a model or an API feature before you write any code. Each run shows the full SDK request and the API response, so what works in Playground carries straight into your code.
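
As a rough sketch of that handoff, the script below sends a request you tried in Playground and reads the text out of the response. It uses plain HTTP from the standard library instead of the SDK code that Playground shows. The helper names and the MODEL_ID environment variable are hypothetical.

```python
import json
import os
import urllib.request

API_URL = "https://api.anthropic.com/v1/messages"
API_VERSION = "2026-10-21"


def build_request(body: dict, api_key: str) -> urllib.request.Request:
    """Hypothetical helper: wrap a Messages API body in an HTTP POST request."""
    return urllib.request.Request(
        API_URL,
        data=json.dumps(body).encode("utf-8"),
        headers={
            "x-api-key": api_key,
            "anthropic-version": API_VERSION,
            "content-type": "application/json",
        },
        method="POST",
    )


def extract_text(response: dict) -> str:
    """Hypothetical helper: join the text blocks and skip other block types."""
    return "".join(
        block["text"] for block in response["content"] if block["type"] == "text"
    )


if __name__ == "__main__":
    api_key = os.environ.get("ANTHROPIC_API_KEY")
    model = os.environ.get("MODEL_ID")  # hypothetical variable holding your model ID
    # Only call the API when both values are set.
    if api_key and model:
        # Copy these parameters from the request shown in your Playground run.
        body = {
            "model": model,
            "max_tokens": 256,
            "messages": [{"role": "user", "content": "Say hello."}],
        }
        with urllib.request.urlopen(build_request(body, api_key)) as resp:
            print(extract_text(json.load(resp)))
```

Filtering on block type matters because a response can contain non-text blocks, such as tool calls and their results, alongside the text.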

Playground doesn't currently save prompt history or evaluate prompts.
