Beta | Dec 8, 2026

Workload Authorization Grant is now available in beta

Give each agent in Claude Tag its own short-lived credential for your systems, in place of a shared API key.

[Image: code card of a decoded Claude Tag identity token with its agent ID line highlighted]

You can now give each agent its own short-lived credential through Workload Authorization Grant (WAG), an open standard built on OAuth. Because every agent holds a distinct credential, you can trace each one across your systems and cut off a single agent without replacing a shared key.
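
Here is a minimal sketch of why per-agent, short-lived credentials make tracing and single-agent cutoff possible. It is not the WAG protocol or the Claude Tag token format. It swaps in a plain HS256-signed JWT, and the agent_id claim name, the 300-second lifetime, the denylist, the audit log, and all function names are assumptions made for illustration.

```python
import base64
import hashlib
import hmac
import json
import time

# Assumption: demo-only HS256 key, held server-side and never given to agents.
SIGNING_KEY = b"demo-only-signing-key"
revoked_agents = set()  # hypothetical denylist of agent IDs
audit_log = []          # hypothetical record of (agent ID, action) pairs


def _b64(data: bytes) -> str:
    """Base64url-encode without padding, as JWT segments require."""
    return base64.urlsafe_b64encode(data).rstrip(b"=").decode()


def _sign(signing_input: str) -> str:
    """Return the base64url HMAC-SHA256 signature of 'header.payload'."""
    digest = hmac.new(SIGNING_KEY, signing_input.encode(), hashlib.sha256).digest()
    return _b64(digest)


def issue_token(agent_id, ttl=300, now=None):
    """Hypothetical issuer: mint a token for one agent, valid for ttl seconds."""
    now = int(time.time()) if now is None else now
    header = _b64(json.dumps({"alg": "HS256", "typ": "JWT"}).encode())
    # Assumption: "agent_id" is an illustrative claim name, not one taken from WAG.
    claims = {"agent_id": agent_id, "iat": now, "exp": now + ttl}
    signing_input = f"{header}.{_b64(json.dumps(claims).encode())}"
    return f"{signing_input}.{_sign(signing_input)}"


def authorize(token, action, now=None):
    """Hypothetical check: verify the token, log the action, return the agent ID."""
    now = int(time.time()) if now is None else now
    signing_input, _, signature = token.rpartition(".")
    # Constant-time comparison rejects forged or altered tokens.
    if not hmac.compare_digest(signature.encode(), _sign(signing_input).encode()):
        raise PermissionError("bad signature")
    payload = signing_input.split(".")[1]
    claims = json.loads(base64.urlsafe_b64decode(payload + "=" * (-len(payload) % 4)))
    if now >= claims["exp"]:
        raise PermissionError("token expired")
    if claims["agent_id"] in revoked_agents:
        raise PermissionError("agent revoked")
    audit_log.append((claims["agent_id"], action))  # traceable to a single agent
    return claims["agent_id"]


token_a = issue_token("agent-a")
token_b = issue_token("agent-b")
authorize(token_a, "read:tickets")
revoked_agents.add("agent-a")        # cut off one agent, no key rotation
authorize(token_b, "read:tickets")   # agent-b is unaffected
```

In this sketch, revoking an agent is one denylist entry, and a leaked token stops working once it expires. A real deployment would more likely verify asymmetric signatures against the issuer's published keys and also check the issuer and audience claims.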

To get started, connect your OAuth authorization server under Admin settings > Claude Tag > Federated agent access.

WAG is in public beta for Claude Tag and in private beta for Claude Managed Agents, where you can request access.
