Authenticate to the Claude API without static keys

Workload Identity Federation swaps long-lived API keys for short-lived tokens from your own identity provider.

Account type: API

[Image: Console Workload Identity Federation page showing successful sign-ins from GitHub Actions and Kubernetes]

You can now authenticate workloads to the Claude API with short-lived OIDC tokens from the identity provider you already run, so there's no long-lived API key to store, rotate, or leak. AWS IAM, Google Cloud, GitHub Actions, Kubernetes, Microsoft Entra ID, Okta, and SPIFFE all work.
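
To see what such a token looks like, here is a minimal sketch, assuming a GitHub Actions job with the id-token: write permission. It asks GitHub for the job's OIDC token and reads the issuer, subject, and lifetime from its claims. The helper names are hypothetical, and the sketch stops before any exchange with the Claude API.

```python
import base64
import json
import os
import urllib.parse
import urllib.request

# Must match the audience set on your federation rule.
AUDIENCE = "https://api.anthropic.com"


def build_token_request(env, audience):
    """Hypothetical helper: build the request for the job's OIDC token."""
    # GitHub sets both variables when the job has `id-token: write`.
    # The URL already has a query string, so the audience is appended with "&".
    url = env["ACTIONS_ID_TOKEN_REQUEST_URL"]
    url += "&audience=" + urllib.parse.quote(audience, safe="")
    bearer = "Bearer " + env["ACTIONS_ID_TOKEN_REQUEST_TOKEN"]
    return urllib.request.Request(url, headers={"Authorization": bearer})


def read_claims(jwt):
    """Hypothetical helper: decode a JWT payload WITHOUT checking its signature."""
    payload = jwt.split(".")[1]
    payload += "=" * (-len(payload) % 4)  # restore stripped base64 padding
    return json.loads(base64.urlsafe_b64decode(payload))


# Only runs inside a GitHub Actions job that can request an OIDC token.
if "ACTIONS_ID_TOKEN_REQUEST_URL" in os.environ:
    with urllib.request.urlopen(build_token_request(os.environ, AUDIENCE)) as resp:
        token = json.load(resp)["value"]
    claims = read_claims(token)
    # Print the claims, never the token itself.
    print(claims["iss"], claims["sub"], claims["exp"] - claims["iat"], "seconds")
```

The token is issued for the running job and expires on its own, so there is no secret to keep in the repository. Decoding without verification is only useful for inspection; whoever accepts the token has to check its signature against the issuer's published keys.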

Workload Identity Federation (WIF) covers all Claude API endpoints, including when you call them through the SDKs or Claude Code.

Set up issuers and federation rules in the Claude Console, and the SDKs handle token exchange and refresh for you.
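
You don't need to write either piece yourself, but a rough sketch shows how they might fit together. A rule matches on the standard iss, aud, and sub claims, and a client caches the exchanged token and renews it before it expires. FederationRule and TokenCache are hypothetical; they are not the Console's rule format or the SDKs' internals.

```python
import time
from dataclasses import dataclass


@dataclass(frozen=True)
class FederationRule:
    """Hypothetical rule: which already-verified identities to accept."""

    issuer: str
    audience: str
    subject_prefix: str  # exact match, or prefix match with a trailing "*"

    def matches(self, claims):
        aud = claims.get("aud")
        audiences = aud if isinstance(aud, list) else [aud]  # JWT allows both forms
        sub = claims.get("sub", "")
        if self.subject_prefix.endswith("*"):
            subject_ok = sub.startswith(self.subject_prefix[:-1])
        else:
            subject_ok = sub == self.subject_prefix
        return (
            claims.get("iss") == self.issuer
            and self.audience in audiences
            and subject_ok
        )


class TokenCache:
    """Hypothetical client-side cache that re-exchanges before expiry."""

    def __init__(self, get_identity_token, exchange, margin, clock=time.time):
        self._get_identity_token = get_identity_token  # returns a fresh OIDC token
        self._exchange = exchange  # returns (access_token, ttl_seconds)
        self._margin = margin  # renew this many seconds early
        self._clock = clock
        self._token = None
        self._expires_at = 0.0

    def get(self):
        now = self._clock()
        if self._token is None or now >= self._expires_at - self._margin:
            # Fetch a new identity token each time, since it is short-lived too.
            self._token, ttl = self._exchange(self._get_identity_token())
            self._expires_at = now + ttl
        return self._token


# Hypothetical organization and repository: accept that repository's main branch.
rule = FederationRule(
    issuer="https://token.actions.githubusercontent.com",
    audience="https://api.anthropic.com",
    subject_prefix="repo:example-org/example-repo:ref:refs/heads/main",
)
```

Renewing early keeps a request from going out with a token that expires in flight, and a narrow subject prefix keeps other workloads from the same issuer from being accepted.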
