Dec 14, 2026

Your library is now available

Your library now keeps chats and artifacts together for Free, Pro, Max, and Ultra plans, on the web and in Claude Desktop.

Product: Claude
Feature: Artifacts
Account type: Individual
[Image: Claude sidebar with the Your library row highlighted between Projects and Scheduled, on a lavender background]

The sidebar's Artifacts row is now Your library, so you can get back to older chats and your artifacts from one place. To get started, open Your library in the sidebar. Your existing chats and artifacts are all still there.

Your library is available on Free, Pro, Max, and Ultra plans on the web and in Claude Desktop. Team and Enterprise plans and the mobile apps keep the Artifacts row.